# Claude API - C#

> **Note:** This page covers the official Anthropic SDK for C#. Tool use is supported via the Messages API, with a beta `BetaToolRunner` for automatic tool execution loops. The SDK also supports Microsoft.Extensions.AI `IChatClient` integration (including function invocation) and Managed Agents (beta).

## Namespace Reference

Types are organized by namespace. If a type you need isn't shown in an example below, locate it via this table first - don't block on fetching SDK source over the network.

| `using` | Contains |
|---|---|
| `Anthropic` | `AnthropicClient`, top-level options |
| `Anthropic.Models.Messages` | non-beta request/response types - `MessageCreateParams`, `Model`, `UserMessageParam`, `AssistantMessageParam`, `ContentBlock`, `TextBlock`, `ToolUseBlock`, `ToolResultBlockParam`, `Speed`, `Tool*` (tool definition classes) |
| `Anthropic.Models.Beta.Messages` | beta-endpoint equivalents - `MessageCreateParams`, `BetaMessage`, `BetaTool*`, `Speed`, `BetaRequestMcpServerUrlDefinition`, context-editing/compaction configs |
| `Anthropic.Models.Beta` | shared beta constants |
| `Anthropic.Models.Files` | Files API types (`client.Files`) |
| `Anthropic.Models.Messages.Batches` | Batch API types |
| `Anthropic.Helpers.Beta` | `BetaToolRunner`, beta helper utilities |
| `Anthropic.Exceptions` | `AnthropicApiException`, `AnthropicRateLimitException`, `Anthropic5xxException`, etc. - see `shared/error-codes.md` |
| `Anthropic.Bedrock` / `Anthropic.Vertex` / `Anthropic.Foundry` / `Anthropic.Aws` | platform clients (separate NuGet packages): `AnthropicBedrockMantleClient`, `AnthropicVertexClient`, `AnthropicFoundryClient`, `AnthropicAwsClient` |

`client.Messages.*` uses non-beta types; `client.Beta.Messages.*` uses the `Anthropic.Models.Beta.Messages` types. Both namespaces define a `MessageCreateParams` - pick the one matching the client path you call.

### Key types per feature

Write from this table instead of reflecting over the SDK assembly. The Endpoint column tells you whether to call `client.Messages.*` (non-beta) or `client.Beta.Messages.*` (beta).

| Feature | Endpoint | Key C# types (namespace per table above) |
|---|---|---|
| User profiles | non-beta | `client.UserProfiles.Create(...)` / `.Retrieve(id)` / `.List()`. Pass the returned profile id as `UserProfileID` on `MessageCreateParams`. |
| Agent Skills | non-beta | `ContainerParams` (with `Skills = [new SkillParams { ... }]`), `CodeExecutionTool20260521`. Download the output via `client.Files.Download(fileId)`, then `ReadAsStream()` on the response (see `files-api.md`). |
| Advisor tool | beta | `BetaAdvisorTool20260301` |
| Cache diagnostics | non-beta | `Diagnostics = new() { PreviousMessageID = ... }`, `CacheControlEphemeral`, `ContentBlockParam` |
| Context editing | beta | `ContextManagement = new BetaContextManagementConfig { Edits = [new BetaClearToolUses20250919Edit { Trigger = new BetaInputTokensTrigger(30000), Keep = new BetaToolUsesKeep(3), ClearAtLeast = new BetaInputTokensClearAtLeast(5000) }] }` (the three settings are optional). `Betas = ["context-management-2025-06-27"]` (not `compact-2026-01-12` - that's for `BetaCompact20260112Edit`). |
| Memory tool | non-beta | `Tools = [new ToolUnion(new MemoryTool20250818())]` |
| Programmatic tool calling | non-beta | `CodeExecutionTool20260120`, `ToolResultBlockParam`, `ContentBlockParam`. Continuing a paused call: `tool-use.md`. |
| Vision, citations, search results, mid-conversation system messages, request and response headers | non-beta | See `content-and-headers.md`. |
| Task budgets | beta | `BetaOutputConfig` with `TaskBudget = new BetaTokenTaskBudget { ... }` |
| Tool search | non-beta | `new ToolUnion(new ToolSearchToolRegex20251119 { Type = ToolSearchToolRegex20251119Type.ToolSearchToolRegex20251119 })` - `Type` must be set explicitly. |
| Web search | non-beta | `new ToolUnion(new WebSearchTool20260318())` - a variant with dynamic filtering (Claude 4.6 and later models, Fable and Mythos included). For older models, Vertex, or Foundry deployments hosted on Azure, use `WebSearchTool20250305()` |
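To show how a table row becomes a request, here is a minimal sketch that drops the Web search entry into `Tools`. The type names come from the table; the prompt and `MaxTokens` value are illustrative assumptions.

```csharp
using System;
using System.Linq;
using Anthropic;
using Anthropic.Models.Messages;   // Web search is non-beta per the table

AnthropicClient client = new();

var parameters = new MessageCreateParams
{
    Model = "claude-opus-5-6",
    MaxTokens = 4096,   // assumption: illustrative limit
    // Each tool definition is wrapped in ToolUnion, as in the table rows
    Tools = [new ToolUnion(new WebSearchTool20260318())],
    // Assumption: placeholder prompt
    Messages = [new UserMessageParam { Content = "What is the latest stable .NET release?" }],
};
var response = await client.Messages.Create(parameters);

// Print only the text blocks; other block types are skipped
foreach (var text in response.Content.Select(b => b.Value).OfType<TextBlock>())
{
    Console.WriteLine(text.Text);
}
```

The Memory tool and Tool search rows should slot into the same `Tools` list.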

### Discovering type and member names

If a type or member you need isn't in the tables above, `strings ~/.nuget/packages/anthropic/*/lib/*/Anthropic.dll | grep -i <term>` is a fast way to locate class and property names. **Do not escalate to a `dotnet run` reflection probe** to dump exact members - in many environments the first compile is slow enough to be backgrounded, trapping you in a polling loop. Instead, write `Program.cs` using the names `strings | grep` found; if a member name is wrong, the compiler error (`error CS1061: 'X' does not contain a definition for 'Y'`) points at it in a few seconds, faster than any reflection probe.

`strings` will not surface wire-format snake_case field names (`output_tokens`, `stop_reason`) - .NET stores string literals as UTF-16, which `strings` skips by default. **C# properties are the PascalCase equivalent of the wire field** (`response.Usage.OutputTokens`, `response.StopReason`), with `id` written as `ID` in the names used on this page (`UserProfileID`, `PreviousMessageID`). If you know the wire field name from the docs, write the PascalCase property and compile; do not probe for the snake_case string.
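The naming rule can be sketched as a small function. `GuessPropertyName` is a hypothetical helper, not part of the SDK; the `id` -> `ID` case is inferred from names such as `PreviousMessageID` (wire name `previous_message_id`). Treat the result as a first guess for the compiler to confirm.

```csharp
using System;
using System.Linq;

// Hypothetical helper: snake_case wire field -> likely C# property name
static string GuessPropertyName(string wireName) =>
    string.Concat(wireName
        .Split('_', StringSplitOptions.RemoveEmptyEntries)
        // An "id" segment is fully capitalized; others get an uppercase first letter
        .Select(part => part == "id"
            ? "ID"
            : char.ToUpperInvariant(part[0]) + part.Substring(1)));

Console.WriteLine(GuessPropertyName("output_tokens"));         // OutputTokens
Console.WriteLine(GuessPropertyName("stop_reason"));           // StopReason
Console.WriteLine(GuessPropertyName("previous_message_id"));   // PreviousMessageID
```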

### Minimal working skeleton

**Write a plain `Program.cs` body** - `using` statements followed by top-level statements, as below. Do **not** add a `#!/usr/bin/env dotnet` shebang or `#:package Anthropic@*` directive: those are .NET file-based-app syntax and fail with `CS1024: Preprocessor directive expected` when the file is compiled via an existing `.csproj`. The standard project setup (per the [C# quickstart](https://platform.claude.com/docs/en/get-started): `dotnet new console` -> `dotnet add package Anthropic` -> edit `Program.cs` -> `dotnet run`) provides the `.csproj` and package reference.

Start from this - it compiles as-is. Fill in the feature-specific fields; do not spend turns running reflection or XML-doc inspection to discover type names first. These pages assume `ImplicitUsings`, which `dotnet new console` turns on. If the `.csproj` has no `<ImplicitUsings>enable</ImplicitUsings>` line, add the `using System...;` lines the code needs (`System.Linq`, `System.Collections.Generic`, `System.Threading.Tasks`, `System.IO`).

```csharp
using System;
using Anthropic;
using Anthropic.Models.Messages;       // or Anthropic.Models.Beta.Messages for beta endpoints

AnthropicClient client = new();

var message = await client.Messages.Create(new MessageCreateParams
{
    Model = "claude-opus-5-6",
    MaxTokens = 1024,
    Messages = [ new UserMessageParam { Content = "Hello, Claude" } ],
});

Console.WriteLine(message);
```

For beta features (anything behind an `anthropic-beta` header), use the beta client path and namespace - same overall shape:

```csharp
using System;
using Anthropic;
using Anthropic.Models.Beta.Messages;

AnthropicClient client = new();

var response = await client.Beta.Messages.Create(new MessageCreateParams
{
    Model = "claude-opus-5-6",
    MaxTokens = 4096,
    Betas = ["<beta-flag>"],
    Messages = [ new BetaUserMessageParam { Content = "..." } ],
    // Tools = new BetaToolUnion[] { new BetaSomeTool { ... } },   // for tool features
});

Console.WriteLine(response);
```

If a type name the feature needs isn't in this file, write it following the naming pattern in the Namespace Reference above and fix from compiler output - producing a `Program.cs` and iterating beats researching.

### Common C# compile errors

- **CS8803 (top-level statements must precede type declarations):** put any `record`/`class`/`struct` definitions **after** the last top-level statement, at the end of the file. A record defined above `var client = new AnthropicClient()` will not compile.
- **`await foreach` on a `Task<...Page>`:** `client.Models.List()` returns a `Task<ModelListPage>`, which is not directly async-enumerable. Await it first, then iterate: `var page = await client.Models.List(); foreach (var m in page.Items) {...}`. `Items` holds one page; for every page, `await foreach (var m in page.Paginate()) {...}`.
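A minimal sketch that avoids both errors: the list call is awaited before paging, and the type declaration sits at the end of the file. `ModelSummary` is a hypothetical record.

```csharp
using System;
using System.Collections.Generic;
using Anthropic;

AnthropicClient client = new();

// Await the Task first; the resulting page is what you iterate
var page = await client.Models.List();

var summaries = new List<ModelSummary>();
await foreach (var m in page.Paginate())   // walks every page, not just the first
{
    summaries.Add(new ModelSummary(m.ID));
}
Console.WriteLine($"{summaries.Count} models");

// Hypothetical type. Declared after the last top-level statement to avoid CS8803.
record ModelSummary(string Id);
```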

## Installation

```bash
dotnet add package Anthropic
```

## Client Initialization

```csharp
using Anthropic;

// Default - resolves credentials from the environment:
// ANTHROPIC_API_KEY, or ANTHROPIC_AUTH_TOKEN, or an `ant auth login` profile.
// Prefer this for local dev; don't hardcode a key.
AnthropicClient client = new();

// Explicit API key (only when you must inject a specific key; never hardcode it).
// Setting ApiKey, even to null, stops the client reading an `ant auth login` profile.
AnthropicClient client = new() {
    ApiKey = Environment.GetEnvironmentVariable("MY_API_KEY") ?? throw new Exception("MY_API_KEY is not set")
};
```

---

## Basic Message Request

```csharp
using Anthropic.Models.Messages;

var parameters = new MessageCreateParams
{
    Model = "claude-opus-5-6",
    MaxTokens = 16000,
    Messages = [new UserMessageParam { Content = "What is the capital of France?" }]
};
var response = await client.Messages.Create(parameters);

// ContentBlock is a union wrapper. .Value unwraps to the variant object,
// then OfType<T> filters to the type you want. Or use the TryPick* idiom
// shown in the Thinking section below.
foreach (var text in response.Content.Select(b => b.Value).OfType<TextBlock>())
{
    Console.WriteLine(text.Text);
}
```

---

## Thinking

**Adaptive thinking is the recommended mode for Claude 4.6+ models.** Claude decides dynamically when and how much to think.

> **Fable / Mythos 5/5.1/5.2, Opus 4.6+, and Sonnet 4.6+:** Use adaptive thinking (below). `new ThinkingConfigEnabled { BudgetTokens = N }` is removed on Fable / Mythos 5/5.1/5.2, Opus 4.7+, and Sonnet 5+ (400 if sent); deprecated on Opus 4.6 and Sonnet 4.6.
>
> **Claude Opus 5.6, Claude Sonnet 5.6, Claude Opus 5.5:** Thinking is always on - omit `Thinking` (or send `ThinkingConfigAdaptive`, which is equivalent); `ThinkingConfigDisabled` returns a 400 at every effort, as does a thinking budget. Control depth with `OutputConfig.Effort` instead - the default is `medium` on these models, whereas Claude Opus 5 defaults to `high`.
>
> **Claude Opus 5:** Thinking is on by default - omitting `Thinking` runs adaptive (`ThinkingConfigAdaptive` is equivalent), unlike Opus 4.8/4.7, where omitting it means no thinking. `ThinkingConfigDisabled` is accepted only at effort `high` or lower; pairing it with `xhigh`/`max` returns a 400.
>
> **Older models:** Use `new ThinkingConfigEnabled { BudgetTokens = N }` (the budget must be at least 1024 and less than `MaxTokens`).

```csharp
using Anthropic.Models.Messages;

var response = await client.Messages.Create(new MessageCreateParams
{
    Model = "claude-opus-5-6",
    MaxTokens = 16000,
    // ThinkingConfigParam? implicitly converts from the concrete variant classes -
    // no wrapper needed.
    // display opt-in: default is omitted (empty thinking text) on Fable 5/5.1/5.2, Mythos 5/5.1/5.2, Opus 4.7+, and Sonnet 5+
    Thinking = new ThinkingConfigAdaptive { Display = Display.Summarized },
    Messages =
    [
        new UserMessageParam { Content = "Solve: 27 * 453" },
    ],
});

// ThinkingBlock(s) precede TextBlock in Content. TryPick* narrows the union.
foreach (var block in response.Content)
{
    if (block.TryPickThinking(out ThinkingBlock? t))
    {
        Console.WriteLine($"[thinking] {t.Thinking}");
    }
    else if (block.TryPickText(out TextBlock? text))
    {
        Console.WriteLine(text.Text);
    }
}
```

Alternative to `TryPick*`: `.Select(b => b.Value).OfType<ThinkingBlock>()` (same LINQ pattern as the Basic Message example).
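For older models that take a fixed budget, a minimal sketch that checks the two budget limits locally before sending. `IsValidBudget` is a hypothetical helper, the token counts are illustrative, and `<older-model-id>` is a placeholder you must replace.

```csharp
using System;
using System.Linq;
using Anthropic;
using Anthropic.Models.Messages;

// Hypothetical helper: the budget must be >= 1024 and < MaxTokens
static bool IsValidBudget(int budget, int max) => budget >= 1024 && budget < max;

const int maxTokens = 16000;     // assumption: illustrative value
const int budgetTokens = 8000;   // assumption: illustrative value
if (!IsValidBudget(budgetTokens, maxTokens))
    throw new InvalidOperationException("thinking budget out of range");

AnthropicClient client = new();
var response = await client.Messages.Create(new MessageCreateParams
{
    Model = "<older-model-id>",   // placeholder: a model that still accepts a budget
    MaxTokens = maxTokens,
    Thinking = new ThinkingConfigEnabled { BudgetTokens = budgetTokens },
    Messages = [new UserMessageParam { Content = "Solve: 27 * 453" }],
});

// LINQ alternative to TryPickThinking
foreach (var t in response.Content.Select(b => b.Value).OfType<ThinkingBlock>())
{
    Console.WriteLine($"[thinking] {t.Thinking}");
}
```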

---

## Context Editing / Compaction (Beta)

**The `Beta` prefix is applied inconsistently in the beta namespace** (Anthropic 13.1.0). Unprefixed: `MessageCreateParams`, `MessageCountTokensParams`, `Speed`, `Display`, `Effort`, and helper unions such as `Tool` and `ContentBlock` (a beta response's blocks are `BetaContentBlock`). Prefixed: message and block types such as `BetaUserMessageParam`, `BetaMessage`, `BetaToolUseBlock`, and all block param types. Importing both namespaces makes the unprefixed names ambiguous (CS0104). Safest: import only the beta namespace; if you need both, alias the non-beta one:

```csharp
using Anthropic.Models.Beta.Messages;
using NonBeta = Anthropic.Models.Messages;  // only if you also need non-beta types
// Now: MessageCreateParams (beta's), NonBeta.MessageCreateParams (if needed)
```


`BetaMessage.Content` is `IReadOnlyList<BetaContentBlock>` - an 18-variant discriminated union. Narrow with `TryPick*`. **Response `BetaContentBlock` is NOT assignable to param `BetaContentBlockParam`** - there's no `.ToParam()` in C#. Send the reply back by wrapping each block's JSON, which keeps thinking and compaction blocks intact:

```csharp
using System.Linq;
using Anthropic.Models.Beta.Messages;

var betaParams = new MessageCreateParams   // no Beta prefix - see unprefixed list above
{
    Model = "claude-opus-5-6",
    MaxTokens = 16000,
    Betas = ["compact-2026-01-12"],
    ContextManagement = new BetaContextManagementConfig
    {
        Edits = [new BetaCompact20260112Edit()],
    },
    Messages = messages,   // your running conversation list, declared elsewhere
};
BetaMessage resp = await client.Beta.Messages.Create(betaParams);

foreach (BetaContentBlock block in resp.Content)
{
    if (block.TryPickCompaction(out BetaCompactionBlock? compaction))
    {
        // Content is null if compaction failed. Don't show or log it: it can hold secrets
        Console.WriteLine($"compacted: {compaction.Content is not null}");
    }
}

// Context-edit metadata lives on a separate nullable field
if (resp.ContextManagement is { } ctx)
{
    foreach (var edit in ctx.AppliedEdits)
        Console.WriteLine($"cleared {edit.ClearedInputTokens} tokens");
}

messages.Add(new BetaAssistantMessageParam { Content = resp.Content.Select(b => new BetaContentBlockParam(b.Json)).ToList() });
```
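Clearing old tool results uses the same `ContextManagement` field with a different edit type and beta flag. A minimal sketch using the names and thresholds from the Context editing row of the Key types table; the prompt is a placeholder, and a one-message conversation like this one is too short to trigger any clearing.

```csharp
using System;
using Anthropic;
using Anthropic.Models.Beta.Messages;

AnthropicClient client = new();

var editParams = new MessageCreateParams
{
    Model = "claude-opus-5-6",
    MaxTokens = 16000,
    Betas = ["context-management-2025-06-27"],   // not the compaction flag
    ContextManagement = new BetaContextManagementConfig
    {
        Edits =
        [
            new BetaClearToolUses20250919Edit   // all three settings are optional
            {
                Trigger = new BetaInputTokensTrigger(30000),
                Keep = new BetaToolUsesKeep(3),
                ClearAtLeast = new BetaInputTokensClearAtLeast(5000),
            },
        ],
    },
    // Assumption: placeholder; in practice, pass a long tool-using conversation
    Messages = [new BetaUserMessageParam { Content = "Hello, Claude" }],
};
BetaMessage edited = await client.Beta.Messages.Create(editParams);

// Report any edits that were applied
if (edited.ContextManagement is { } applied)
{
    foreach (var edit in applied.AppliedEdits)
        Console.WriteLine($"cleared {edit.ClearedInputTokens} tokens");
}
```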

All 18 `BetaContentBlock.TryPick*` variants: `Text`, `Thinking`, `RedactedThinking`, `ToolUse`, `ServerToolUse`, `WebSearchToolResult`, `WebFetchToolResult`, `AdvisorToolResult`, `CodeExecutionToolResult`, `BashCodeExecutionToolResult`, `TextEditorCodeExecutionToolResult`, `ToolSearchToolResult`, `McpToolUse`, `McpToolResult`, `McpToolListing`, `ContainerUpload`, `Compaction`, `Fallback`.

**`BetaToolUseBlock.Input` is `IReadOnlyDictionary<string, JsonElement>`** - index by key then call the `JsonElement` extractor:

```csharp
if (block.TryPickToolUse(out BetaToolUseBlock? tu))
{
    int a = tu.Input["a"].GetInt32();
    string s = tu.Input["name"].GetString()!;
}
```
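The indexer throws when a key is missing, and `GetInt32()` throws when the value is not a number. For optional arguments, a minimal sketch with a guarded read; `GetIntOr` is a hypothetical helper, and the JSON literal stands in for a real `tu.Input`.

```csharp
using System;
using System.Collections.Generic;
using System.Text.Json;

// Assumption: sample data with the same type as BetaToolUseBlock.Input
IReadOnlyDictionary<string, JsonElement> input =
    JsonSerializer.Deserialize<Dictionary<string, JsonElement>>("""{"a": 3, "name": "sum"}""")!;

// Hypothetical helper: returns the fallback if the key is absent or not a 32-bit integer
static int GetIntOr(IReadOnlyDictionary<string, JsonElement> fields, string key, int fallback) =>
    fields.TryGetValue(key, out var el)
        && el.ValueKind == JsonValueKind.Number   // TryGetInt32 throws on non-number kinds
        && el.TryGetInt32(out int n)
        ? n
        : fallback;

Console.WriteLine(GetIntOr(input, "a", 0));      // 3
Console.WriteLine(GetIntOr(input, "b", 10));     // 10 (missing key)
Console.WriteLine(GetIntOr(input, "name", -1));  // -1 (string, not a number)
```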

---

## Effort Parameter

Effort is nested under `OutputConfig`, NOT a top-level property. `ApiEnum<string, Effort>` has an implicit conversion from the enum, so assign `Effort.High` directly.

```csharp
OutputConfig = new OutputConfig { Effort = Effort.High },
```

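Values: `Effort.Low`, `Effort.Medium`, `Effort.High`, `Effort.Max`. The `xhigh` level mentioned under Thinking isn't in this list; look up its member name with `strings | grep` before using it. Combine with `Thinking = new ThinkingConfigAdaptive()` to trade cost against quality.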
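A minimal sketch of effort and adaptive thinking in one full request; the prompt and the choice of `Effort.Low` are illustrative assumptions.

```csharp
using System;
using Anthropic;
using Anthropic.Models.Messages;

AnthropicClient client = new();

var parameters = new MessageCreateParams
{
    Model = "claude-opus-5-6",
    MaxTokens = 16000,
    Thinking = new ThinkingConfigAdaptive(),
    // Effort lives under OutputConfig. Assumption: Low is enough for this simple prompt.
    OutputConfig = new OutputConfig { Effort = Effort.Low },
    Messages = [new UserMessageParam { Content = "What is the capital of France?" }],
};
var response = await client.Messages.Create(parameters);

// Rerun at another effort level and compare this count to gauge the cost difference
Console.WriteLine($"output tokens: {response.Usage.OutputTokens}");
```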

---

## Prompt Caching

`System` takes `MessageCreateParamsSystem?` - a union of `string` or `List<TextBlockParam>`. There is no `SystemTextBlockParam`; use plain `TextBlockParam`. The implicit conversion needs the concrete `List<TextBlockParam>` type (array literals won't convert). For placement patterns and the silent-invalidator audit checklist, see `shared/prompt-caching.md`.

```csharp
System = new List<TextBlockParam> {
    new() {
        Text = longSystemPrompt,
        CacheControl = new CacheControlEphemeral(),  // auto-sets Type = "ephemeral"
    },
},
```

Optional `Ttl` on `CacheControlEphemeral`: `new() { Ttl = Ttl.Ttl1h }` or `Ttl.Ttl5m`. `CacheControl` also exists on `Tool.CacheControl` and top-level `MessageCreateParams.CacheControl`.

Verify hits via `response.Usage.CacheCreationInputTokens` / `response.Usage.CacheReadInputTokens`.
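One way to check is to send two requests with an identical cached system prompt and compare the counters. A minimal sketch, assuming a hypothetical `system-prompt.txt` long enough to meet the model's minimum cacheable length; the questions are placeholders.

```csharp
using System;
using System.Collections.Generic;
using System.IO;
using Anthropic;
using Anthropic.Models.Messages;

AnthropicClient client = new();

// Assumption: hypothetical file holding a long, unchanging system prompt
string longSystemPrompt = await File.ReadAllTextAsync("system-prompt.txt");
string[] questions = ["First question", "Second question"];   // placeholders

foreach (var question in questions)
{
    var response = await client.Messages.Create(new MessageCreateParams
    {
        Model = "claude-opus-5-6",
        MaxTokens = 1024,
        // Identical system prefix on both calls; only the user message changes
        System = new List<TextBlockParam>
        {
            new() { Text = longSystemPrompt, CacheControl = new CacheControlEphemeral() },
        },
        Messages = [new UserMessageParam { Content = question }],
    });

    Console.WriteLine(
        $"written: {response.Usage.CacheCreationInputTokens}, read: {response.Usage.CacheReadInputTokens}");
}
```

On a cold cache, the first call should report tokens written and the second tokens read. If the read count stays at zero, check the prompt length and the invalidator checklist.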

---

## Token Counting

```csharp
MessageTokensCount result = await client.Messages.CountTokens(new MessageCountTokensParams {
    Model = "claude-opus-5-6",
    Messages = [new UserMessageParam { Content = "Hello" }],
});
long tokens = result.InputTokens;
```

`MessageCountTokensParams.Tools` uses a different union type (`MessageCountTokensTool`) than `MessageCreateParams.Tools` (`ToolUnion`), so don't expect to share one tool list between the two calls; the compiler flags any mismatch.
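A common use is to count first and send only if the input fits a budget. A minimal sketch; `inputBudget` is a hypothetical application limit, not an API value, and the prompt is a placeholder.

```csharp
using System;
using Anthropic;
using Anthropic.Models.Messages;

const long inputBudget = 50000;   // assumption: your own cap, not an API limit
string prompt = "Hello";          // placeholder input

AnthropicClient client = new();

MessageTokensCount count = await client.Messages.CountTokens(new MessageCountTokensParams
{
    Model = "claude-opus-5-6",
    Messages = [new UserMessageParam { Content = prompt }],
});

if (count.InputTokens > inputBudget)
{
    Console.WriteLine($"skipped: {count.InputTokens} tokens exceeds {inputBudget}");
}
else
{
    // Same model and content as the count, so the estimate applies to this request
    var message = await client.Messages.Create(new MessageCreateParams
    {
        Model = "claude-opus-5-6",
        MaxTokens = 1024,
        Messages = [new UserMessageParam { Content = prompt }],
    });
    Console.WriteLine(message);
}
```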

---

## PDF / Document Input

`DocumentBlockParam` takes a `DocumentBlockParamSource` union: `Base64PdfSource` / `UrlPdfSource` / `PlainTextSource` / `ContentBlockSource` / `FileDocumentSource`. `Base64PdfSource` auto-sets `MediaType = "application/pdf"` and `Type = "base64"`.

```csharp
new UserMessageParam {
    Content = new List<ContentBlockParam> {
        new DocumentBlockParam { Source = new Base64PdfSource { Data = base64String } },
        new TextBlockParam { Text = "Summarize this PDF" },
    },
}
```
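A minimal end-to-end sketch showing where `base64String` comes from; `report.pdf` is a hypothetical local file and `MaxTokens` is illustrative.

```csharp
using System;
using System.Collections.Generic;
using System.IO;
using System.Linq;
using Anthropic;
using Anthropic.Models.Messages;

AnthropicClient client = new();

// Assumption: hypothetical local file. Encode its raw bytes as base64.
string base64String = Convert.ToBase64String(await File.ReadAllBytesAsync("report.pdf"));

var response = await client.Messages.Create(new MessageCreateParams
{
    Model = "claude-opus-5-6",
    MaxTokens = 4096,   // assumption: illustrative limit
    Messages =
    [
        new UserMessageParam
        {
            Content = new List<ContentBlockParam>
            {
                new DocumentBlockParam { Source = new Base64PdfSource { Data = base64String } },
                new TextBlockParam { Text = "Summarize this PDF" },
            },
        },
    ],
});

// Print the text blocks of the reply
foreach (var text in response.Content.Select(b => b.Value).OfType<TextBlock>())
{
    Console.WriteLine(text.Text);
}
```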

---

## Fast Mode

```csharp
var response = await client.Messages.Create(new MessageCreateParams {
    Model = "claude-opus-5-5", MaxTokens = 4096,
    Speed = Speed.Fast, // models: SKILL.md -> Fast Mode
    Messages = [...],
});
```

---

## Models API

```csharp
var page = await client.Models.List();
await foreach (var m in page.Paginate()) { Console.WriteLine(m.ID); }
var one = await client.Models.Retrieve("claude-opus-5-6");
```

---

## Long Output (128k) + Prefill

Set `MaxTokens = 128000` on the `MessageCreateParams` you pass to `client.Messages`, and use the streaming path (see `streaming.md`). On Claude 4+ models, 128k output is native - no `output-128k-*` beta header or beta namespace is needed.

**Prefilling the assistant message** (putting a trailing `AssistantMessageParam` in the input) is **not supported** on Fable 5/5.1/5.2, Mythos 5/5.1/5.2, Opus 4.6+, Sonnet 4.6+, and Claude Haiku 5.5 - requests return a 400. Use `OutputConfig.Format` (structured outputs) instead.

---

## Stop Details

When `StopReason` is `"refusal"`, the response includes structured `StopDetails`:

```csharp
if (response.StopReason == "refusal" && response.StopDetails is { } details)
{
    Console.WriteLine($"Category: {details.Category?.Raw()}");
    Console.WriteLine($"Explanation: {details.Explanation}");
}
```

**Refusal fallbacks - opt in by default.** The API applies no fallback unless you ask for one: without it, a refused request simply stops.

- **Default form:** in `claude-fable-5-2`, `claude-fable-5-1`, `claude-opus-5-6`, `claude-opus-5-5`, `claude-opus-5`, `claude-sonnet-5-6`, and `claude-sonnet-5-5` code, include `Fallbacks = new Default()` (the API's `"default"` form) plus `Betas = ["server-side-fallback-2026-07-01"]` on the beta messages call by default. A decline in a category that has a recommended fallback is re-served by that model inside the same call; in other categories the refusal stands.
- **Array form:** takes the same beta: `Fallbacks = new([new("claude-opus-4-8")])` (a bare `[...]` doesn't compile on the request). For `claude-sonnet-5-5` it may name only `claude-sonnet-5`, and for `claude-sonnet-5-6` only those two.
- **Other platforms:** both forms are documented only for the Claude API and Claude Models on Google Cloud (Anthropic managed). Elsewhere, set `Handlers` on the platform's client (shown here on `AnthropicClient`): `new AnthropicClient { Handlers = [new BetaRefusalFallbackHandler { Fallbacks = [new("claude-opus-4-8")] }] }` (namespace `Anthropic.Helpers`), with per-conversation state via `BetaFallbackState.Create()` scoped with `using (fallbackState.Use()) { ... }`. A `claude-sonnet-5-5` request that sends `between_tools` can't use the handler: see `shared/model-migration.md` -> Migrating to Claude Sonnet 5.5 -> Safeguards and fallback.

Full semantics (billing, sticky routing, streaming) and a runnable example: `shared/model-migration.md` -> Migrating to Claude Fable 5.1 -> `refusal` stop reason, and the C# SDK repo's `examples/` (fetch it from `shared/live-sources.md`).
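A minimal sketch of the server-side default form and the client-side handler side by side; real code would use one or the other. It assumes `Default` resolves from `Anthropic.Models.Beta.Messages`, `BetaFallbackState` from `Anthropic.Helpers`, and that the handler applies to beta messages calls; the prompts are placeholders.

```csharp
using System;
using Anthropic;
using Anthropic.Helpers;               // assumption: also holds BetaFallbackState
using Anthropic.Models.Beta.Messages;  // assumption: holds Default

// Server-side: the API re-serves eligible declines inside the same call
AnthropicClient client = new();
var serverParams = new MessageCreateParams
{
    Model = "claude-opus-5-6",
    MaxTokens = 4096,
    Betas = ["server-side-fallback-2026-07-01"],
    Fallbacks = new Default(),
    Messages = [new BetaUserMessageParam { Content = "Hello, Claude" }],   // placeholder
};
Console.WriteLine(await client.Beta.Messages.Create(serverParams));

// Client-side: for platforms where the server-side forms aren't documented
AnthropicClient handlerClient = new()
{
    Handlers = [new BetaRefusalFallbackHandler { Fallbacks = [new("claude-opus-4-8")] }],
};
var fallbackState = BetaFallbackState.Create();   // one per conversation
using (fallbackState.Use())
{
    // Assumption: the handler covers beta messages calls made inside this scope
    var reply = await handlerClient.Beta.Messages.Create(new MessageCreateParams
    {
        Model = "claude-opus-5-6",
        MaxTokens = 4096,
        Messages = [new BetaUserMessageParam { Content = "Hello, Claude" }],   // placeholder
    });
    Console.WriteLine(reply);
}
```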

---

## Managed Agents (Beta)

The C# SDK supports Managed Agents via `client.Beta.Agents`, `client.Beta.Sessions`, `client.Beta.Environments`, and related namespaces. See `shared/managed-agents-overview.md` for the architecture and `csharp/managed-agents/README.md` for code.
