# Message Batches - C#

## Message Batches API

```csharp
using System;
using System.Linq;
using System.Threading.Tasks;
using Anthropic;
using Anthropic.Models.Messages;
using Anthropic.Models.Messages.Batches;

var client = new AnthropicClient();

// Build the batch payload; each request carries a CustomID that identifies it in the results.
var greeting = new UserMessageParam { Content = "Hello" };
BatchCreateParams createParams = new()
{
    Requests =
    [
        new()
        {
            CustomID = "req-1",
            Params = new() { Model = "claude-opus-5-6", MaxTokens = 1024, Messages = [greeting] },
        },
    ],
};

var batch = await client.Messages.Batches.Create(createParams);

// Re-fetch the batch once a minute until its processing status is "ended".
var pollInterval = TimeSpan.FromMinutes(1);
while (true)
{
    if (batch.ProcessingStatus == "ended")
    {
        break;
    }

    await Task.Delay(pollInterval);
    batch = await client.Messages.Batches.Retrieve(batch.ID);
}

// The results method is ResultsStreaming; there is no Results.
// Results can come in any order, so use CustomID to match each one to its request.
await foreach (var item in client.Messages.Batches.ResultsStreaming(batch.ID))
{
    if (item.Result.TryPickSucceeded(out var ok))
    {
        // Print only the text blocks of the response; other content block types are skipped.
        foreach (var text in ok.Message.Content.Select(b => b.Value).OfType<TextBlock>())
        {
            Console.WriteLine($"{item.CustomID}: {text.Text}");
        }
    }
    else if (item.Result.TryPickErrored(out var failed))
    {
        Console.WriteLine($"{item.CustomID}: {failed.Error.Error.Type.Raw()}");
    }
    else if (item.Result.TryPickCanceled(out _))
    {
        // Report canceled and expired requests too, so they are not dropped silently.
        Console.WriteLine($"{item.CustomID}: canceled");
    }
    else if (item.Result.TryPickExpired(out _))
    {
        Console.WriteLine($"{item.CustomID}: expired");
    }
}
```

`item.Result` has a `TryPick*` method for each result type: `TryPickSucceeded`, `TryPickErrored`, `TryPickCanceled`, and `TryPickExpired`.
