# Content Blocks and HTTP Details - C#

Each sample below is a complete `Program.cs`, except the search result snippet.

## Vision

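To send content blocks, set the message's `Content` to an explicit `new List<ContentBlockParam> { ... }`; a bare collection expression `[...]` there fails with compiler error CS9174. An image's `Source` is a `Base64ImageSource`, a `UrlImageSource`, or a `FileImageSource` (a Files API id).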

```csharp
using System;
using System.Collections.Generic;
using System.IO;
using System.Linq;
using Anthropic;
using Anthropic.Models.Messages;

AnthropicClient client = new();

string imageData = Convert.ToBase64String(File.ReadAllBytes("chart.png"));

var response = await client.Messages.Create(new MessageCreateParams
{
    Model = "claude-opus-5-6",
    MaxTokens = 1024,
    Messages =
    [
        new UserMessageParam
        {
            Content = new List<ContentBlockParam>
            {
                new ImageBlockParam { Source = new Base64ImageSource { Data = imageData, MediaType = MediaType.ImagePng } },
                new ImageBlockParam { Source = new UrlImageSource { Url = "https://example.com/chart.jpg" } },
                new TextBlockParam { Text = "What is in these images?" },
            },
        },
    ],
});

foreach (var text in response.Content.Select(b => b.Value).OfType<TextBlock>())
{
    Console.WriteLine(text.Text);
}
```
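
To see why `[...]` is rejected, here is a minimal sketch that needs no SDK. It assumes the message's `Content` is a wrapper type with implicit conversions from a string and from a list; `MessageBody` is a hypothetical stand-in for that type, not an SDK class.

```csharp
using System;
using System.Collections.Generic;

MessageBody plain = "Hello";                                // uses the string conversion
MessageBody blocks = new List<string> { "image", "text" };  // uses the list conversion

// A collection expression has no type of its own, so neither conversion applies,
// and MessageBody is not a collection the compiler can build:
// MessageBody bare = ["image", "text"];  // error CS9174

Console.WriteLine(plain.Value);                                         // Hello
Console.WriteLine(blocks.Value is List<string> list ? list.Count : 0);  // 2

// Hypothetical stand-in for a "string or list of blocks" wrapper.
sealed class MessageBody
{
    public object Value { get; }

    private MessageBody(object value) => Value = value;

    public static implicit operator MessageBody(string text) => new(text);
    public static implicit operator MessageBody(List<string> items) => new(items);
}
```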

## Citations

Turn citations on per document with `Citations = new CitationsConfigParam { Enabled = true }`. `TextBlock.Citations` is null when a block cites nothing. Each entry is a `TextCitation` union: switch on `.Value`, or call `TryPickCitationCharLocation`, `TryPickCitationPageLocation`, `TryPickCitationContentBlockLocation`, `TryPickCitationsSearchResultLocation`, or `TryPickCitationsWebSearchResultLocation`. The last two have `Citations` in the plural.

```csharp
using System;
using System.Collections.Generic;
using Anthropic;
using Anthropic.Models.Messages;

AnthropicClient client = new();

var response = await client.Messages.Create(new MessageCreateParams
{
    Model = "claude-opus-5-6",
    MaxTokens = 1024,
    Messages =
    [
        new UserMessageParam
        {
            Content = new List<ContentBlockParam>
            {
                new DocumentBlockParam
                {
                    Source = new PlainTextSource("The grass is green. The sky is blue."),
                    Title = "My Document",
                    Citations = new CitationsConfigParam { Enabled = true },
                },
                new TextBlockParam { Text = "What color is the grass?" },
            },
        },
    ],
});

foreach (var block in response.Content)
{
    if (!block.TryPickText(out var text)) continue;
    Console.WriteLine(text.Text);

    foreach (var citation in text.Citations ?? [])
    {
        switch (citation.Value)
        {
            case CitationCharLocation c:       // plain text documents
                Console.WriteLine($"{c.CitedText} (chars {c.StartCharIndex}-{c.EndCharIndex})");
                break;
            case CitationPageLocation p:       // PDFs
                Console.WriteLine($"{p.CitedText} (pages {p.StartPageNumber}-{p.EndPageNumber})");
                break;
            case CitationContentBlockLocation b:   // custom content documents
                Console.WriteLine($"{b.CitedText} (blocks {b.StartBlockIndex}-{b.EndBlockIndex})");
                break;
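            case CitationsSearchResultLocation s:  // search_result blocks
                Console.WriteLine($"{s.CitedText} ({s.Source})");
                break;
            case CitationsWebSearchResultLocation w:  // web search results
                Console.WriteLine(w.CitedText);
                break;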
        }
    }
}
```
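
When only one citation kind matters, a `TryPick` call is shorter than the switch. This sketch assumes `TryPickCitationCharLocation` has the same `out` shape as `TryPickText`, that the end index is exclusive, and that the document is ASCII, so API offsets line up with C# string offsets. `Slice` is a hypothetical helper.

```csharp
using System;
using System.Collections.Generic;
using Anthropic;
using Anthropic.Models.Messages;

AnthropicClient client = new();

const string document = "The grass is green. The sky is blue.";

var response = await client.Messages.Create(new MessageCreateParams
{
    Model = "claude-opus-5-6",
    MaxTokens = 1024,
    Messages =
    [
        new UserMessageParam
        {
            Content = new List<ContentBlockParam>
            {
                new DocumentBlockParam
                {
                    Source = new PlainTextSource(document),
                    Citations = new CitationsConfigParam { Enabled = true },
                },
                new TextBlockParam { Text = "What color is the grass?" },
            },
        },
    ],
});

foreach (var block in response.Content)
{
    if (!block.TryPickText(out var text)) continue;

    foreach (var citation in text.Citations ?? [])
    {
        // Assumed out-parameter shape; skips every citation kind except character ranges.
        if (!citation.TryPickCitationCharLocation(out var c)) continue;
        Console.WriteLine(Slice(document, c.StartCharIndex, c.EndCharIndex));
    }
}

// Hypothetical helper: returns source[start, end), assuming the end index is exclusive.
static string Slice(string source, long start, long end) => source[(int)start..(int)end];
```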

A search result goes in the same `List<ContentBlockParam>`. Unlike the message's `Content`, its own `Content` accepts a collection expression:

```csharp
new SearchResultBlockParam
{
    Source = "https://docs.example.com/api",
    Title = "API Reference",
    Content = [new() { Text = "Rate limit: 1000 requests per hour." }],
    Citations = new() { Enabled = true },
},
```
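
A minimal sketch of that block in a full request, printing the source behind each cited passage. The question text is made up for illustration.

```csharp
using System;
using System.Collections.Generic;
using Anthropic;
using Anthropic.Models.Messages;

AnthropicClient client = new();

var response = await client.Messages.Create(new MessageCreateParams
{
    Model = "claude-opus-5-6",
    MaxTokens = 1024,
    Messages =
    [
        new UserMessageParam
        {
            Content = new List<ContentBlockParam>
            {
                new SearchResultBlockParam
                {
                    Source = "https://docs.example.com/api",
                    Title = "API Reference",
                    Content = [new() { Text = "Rate limit: 1000 requests per hour." }],
                    Citations = new() { Enabled = true },
                },
                // Illustrative question.
                new TextBlockParam { Text = "What is the rate limit?" },
            },
        },
    ],
});

foreach (var block in response.Content)
{
    if (!block.TryPickText(out var text)) continue;
    Console.WriteLine(text.Text);

    foreach (var citation in text.Citations ?? [])
    {
        // Print only citations that point at a search_result block.
        if (citation.Value is CitationsSearchResultLocation s)
        {
            Console.WriteLine($"  {s.CitedText} ({s.Source})");
        }
    }
}
```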

## Mid-conversation system messages

Add a `SystemMessageParam` to `Messages` and leave the top-level `System` unchanged. The system message must come right after a user message, and it must be either the last entry or followed by an assistant turn. The beta path uses `BetaSystemMessageParam`.

```csharp
using System;
using System.Collections.Generic;
using System.Linq;
using Anthropic;
using Anthropic.Models.Messages;

AnthropicClient client = new();

List<MessageParam> messages = [new UserMessageParam { Content = "Review process() in utils.py." }];
var first = await client.Messages.Create(new MessageCreateParams
{
    Model = "claude-opus-5-6", MaxTokens = 1024, System = "You are a code reviewer.", Messages = messages,
});

// Send the reply back as an assistant turn, rebuilding each block from its JSON:
messages.Add(new AssistantMessageParam { Content = first.Content.Select(b => new ContentBlockParam(b.Json)).ToList() });
messages.Add(new UserMessageParam { Content = "Now review the calling code." });
// Right after a user message, and the last entry:
messages.Add(new SystemMessageParam { Content = "From now on, include type annotations." });

var second = await client.Messages.Create(new MessageCreateParams
{
    Model = "claude-opus-5-6", MaxTokens = 1024, System = "You are a code reviewer.", Messages = messages,
});
Console.WriteLine(second.ID);
```
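
The placement rule can be checked before sending. This sketch works on plain role names rather than SDK types; `SystemTurnsAreWellPlaced` is a hypothetical helper that encodes only the rule stated in this section, so the API may enforce more.

```csharp
using System;
using System.Collections.Generic;

Console.WriteLine(SystemTurnsAreWellPlaced(["user", "assistant", "user", "system"]));  // True
Console.WriteLine(SystemTurnsAreWellPlaced(["user", "system", "assistant", "user"]));  // True
Console.WriteLine(SystemTurnsAreWellPlaced(["user", "assistant", "system"]));          // False
Console.WriteLine(SystemTurnsAreWellPlaced(["user", "system", "user"]));               // False

// Hypothetical helper: every "system" entry must follow a "user" entry
// and be either last or followed by an "assistant" entry.
static bool SystemTurnsAreWellPlaced(IReadOnlyList<string> roles)
{
    for (int i = 0; i < roles.Count; i++)
    {
        if (roles[i] != "system") continue;

        bool afterUser = i > 0 && roles[i - 1] == "user";
        bool lastOrBeforeAssistant = i == roles.Count - 1 || roles[i + 1] == "assistant";
        if (!afterUser || !lastOrBeforeAssistant) return false;
    }
    return true;
}
```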

## Request headers

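Headers in `ClientOptions.ExtraHeaders` are sent on every request; `WithOptions` sets them on a copy of the client instead. Pass `ClientOptions` to the constructor: `new AnthropicClient { ExtraHeaders = ... }` doesn't compile. When you authenticate with an API key, setting the `ANTHROPIC_WORKSPACE_ID` environment variable sends no header, so set `anthropic-workspace-id` yourself.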

```csharp
using System;
using System.Collections.Generic;
using Anthropic;
using Anthropic.Core;
using Anthropic.Models.Messages;

// Every request from this client:
AnthropicClient client = new(new ClientOptions
{
    ExtraHeaders = new Dictionary<string, string> { ["anthropic-workspace-id"] = "wrkspc_..." },
});

// A copy with other headers; the original client is unchanged:
var otherWorkspace = client.WithOptions(options => options with
{
    ExtraHeaders = new Dictionary<string, string> { ["anthropic-workspace-id"] = "wrkspc_other" },
});

var message = await otherWorkspace.Messages.Create(new MessageCreateParams
{
    Model = "claude-opus-5-6",
    MaxTokens = 1024,
    Messages = [new UserMessageParam { Content = "Hello" }],
});
Console.WriteLine(message.ID);
```
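
To use `ANTHROPIC_WORKSPACE_ID` with an API key anyway, one option is to read the variable and forward it as a header. A minimal sketch, assuming an empty `ExtraHeaders` dictionary is harmless; `WorkspaceHeaders` is a hypothetical helper.

```csharp
using System;
using System.Collections.Generic;
using Anthropic;
using Anthropic.Core;
using Anthropic.Models.Messages;

AnthropicClient client = new(new ClientOptions
{
    ExtraHeaders = WorkspaceHeaders(Environment.GetEnvironmentVariable("ANTHROPIC_WORKSPACE_ID")),
});

var message = await client.Messages.Create(new MessageCreateParams
{
    Model = "claude-opus-5-6",
    MaxTokens = 1024,
    Messages = [new UserMessageParam { Content = "Hello" }],
});
Console.WriteLine(message.ID);

// Hypothetical helper: adds the header only when a workspace id is set.
// Assumes an empty dictionary is fine otherwise.
static Dictionary<string, string> WorkspaceHeaders(string? workspaceId)
{
    var headers = new Dictionary<string, string>();
    if (!string.IsNullOrWhiteSpace(workspaceId))
    {
        headers["anthropic-workspace-id"] = workspaceId;
    }
    return headers;
}
```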

## Response headers

Call through `client.WithRawResponse` to get the HTTP response, then `await response.Deserialize()` to get the usual object. Rate limit headers are named `anthropic-ratelimit-*`, and the request id is on `RequestID`.

```csharp
using System;
using Anthropic;
using Anthropic.Models.Messages;

AnthropicClient client = new();

using var response = await client.WithRawResponse.Messages.Create(new MessageCreateParams
{
    Model = "claude-opus-5-6",
    MaxTokens = 1024,
    Messages = [new UserMessageParam { Content = "Hello" }],
});

if (response.TryGetHeaderValues("anthropic-ratelimit-requests-remaining", out var values))
{
    Console.WriteLine(string.Join(", ", values));
}
Console.WriteLine(response.RequestID);

Message message = await response.Deserialize();
Console.WriteLine(message.ID);
```
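
One use for these headers is pausing before the request budget runs out. A minimal sketch, assuming an `anthropic-ratelimit-requests-reset` header that holds an RFC 3339 timestamp; `DelayBeforeNextRequest` is a hypothetical helper and the header values are made up.

```csharp
using System;
using System.Globalization;

var now = new DateTimeOffset(2025, 1, 1, 0, 0, 0, TimeSpan.Zero);

// Made-up values standing in for the "remaining" and "reset" headers.
Console.WriteLine(DelayBeforeNextRequest("0", "2025-01-01T00:00:30Z", now));   // 00:00:30
Console.WriteLine(DelayBeforeNextRequest("12", "2025-01-01T00:00:30Z", now));  // 00:00:00

// Hypothetical helper: wait until the reset time only when no requests remain.
// A missing or unparsable header means no wait. Assumes an RFC 3339 reset value.
static TimeSpan DelayBeforeNextRequest(string? remaining, string? reset, DateTimeOffset now)
{
    if (!long.TryParse(remaining, out var left) || left > 0) return TimeSpan.Zero;

    if (!DateTimeOffset.TryParse(reset, CultureInfo.InvariantCulture, DateTimeStyles.AssumeUniversal, out var resetAt))
    {
        return TimeSpan.Zero;
    }

    return resetAt > now ? resetAt - now : TimeSpan.Zero;
}
```

In a real program, pass the first value from each `TryGetHeaderValues` call and `DateTimeOffset.UtcNow`, then `await Task.Delay(...)` on the result.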
