# Files API - C#

## Files API

> **Out of beta.** Use `client.Files` with no beta header (SDK 12.41.0 or later). `shared/beta-header-migration.md` explains how to move older code off `files-api-2025-04-14`.

File operations live under `client.Files` (namespace `Anthropic.Models.Files`). `BinaryContent` converts implicitly from `Stream` and `byte[]`; construct one explicitly, as below, to set the file name and content type.

```csharp
using System;
using System.Collections.Generic;
using System.IO;
using Anthropic;
using Anthropic.Core;
using Anthropic.Models.Files;
using Anthropic.Models.Messages;

AnthropicClient client = new();

// Upload the PDF; the returned metadata carries the file ID.
FileMetadata meta = await client.Files.Upload(new FileUploadParams
{
    File = new BinaryContent
    {
        Stream = File.OpenRead("doc.pdf"),
        FileName = "doc.pdf",
        ContentType = new("application/pdf"),
    },
});

// Reference the uploaded file by ID instead of sending its bytes again.
var message = await client.Messages.Create(new MessageCreateParams
{
    Model = "claude-opus-5-6",
    MaxTokens = 1024,
    Messages =
    [
        new UserMessageParam
        {
            Content = new List<ContentBlockParam>
            {
                new DocumentBlockParam { Source = new FileDocumentSource { FileID = meta.ID } },
                new TextBlockParam { Text = "Summarize this document." },
            },
        },
    ],
});
Console.WriteLine(message.ID);
```
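
When the file name and content type don't matter, the implicit conversions can shorten the upload. A minimal sketch, assuming a local `doc.pdf` and credentials configured for the default `AnthropicClient`; the variable names are illustrative.

```csharp
using System;
using System.IO;
using Anthropic;
using Anthropic.Models.Files;

AnthropicClient client = new();

// Stream -> BinaryContent. Assumption: doc.pdf exists in the working directory.
await using FileStream stream = File.OpenRead("doc.pdf");
FileMetadata fromStream = await client.Files.Upload(new FileUploadParams { File = stream });

// byte[] -> BinaryContent. Reads the whole file into memory first.
byte[] bytes = await File.ReadAllBytesAsync("doc.pdf");
FileMetadata fromBytes = await client.Files.Upload(new FileUploadParams { File = bytes });

Console.WriteLine($"{fromStream.ID} {fromBytes.ID}");
```

Neither form lets you set `FileName` or `ContentType`, so prefer the explicit `BinaryContent` when those matter.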

`Download` returns an `HttpResponse`: read its body with `ReadAsStream()` or `ReadAsString()`, and dispose the response when you're done.

```csharp
using System.IO;
using Anthropic;

AnthropicClient client = new();

// Stream the response body straight to disk without buffering it as a string.
using var download = await client.Files.Download("file_011CNha8iCJcU1wXNR6q4V8w");
await using Stream body = await download.ReadAsStream();
await using FileStream target = File.Create("output.csv");
await body.CopyToAsync(target);
```
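
For a small text file, `ReadAsString()` may be simpler. A minimal sketch, assuming the file ID points at a downloadable text file and that `ReadAsString()` is awaitable like `ReadAsStream()`.

```csharp
using System;
using Anthropic;

AnthropicClient client = new();

// Assumption: this ID refers to a downloadable text file, such as a CSV.
using var download = await client.Files.Download("file_011CNha8iCJcU1wXNR6q4V8w");

// Assumption: ReadAsString() is async. It loads the whole body into memory.
string text = await download.ReadAsString();
Console.WriteLine(text);
```

Stick with `ReadAsStream()` for large or binary files.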

### Set an expiry

`ExpiresInSeconds` sets when a file expires: a whole number of seconds from 3,600 (1 hour) to 7,776,000 (90 days), counted from the upload. It can't be changed later.

```csharp
using System;
using System.IO;
using Anthropic;
using Anthropic.Core;
using Anthropic.Models.Files;

AnthropicClient client = new();

FileMetadata temporary = await client.Files.Upload(new FileUploadParams
{
    File = new BinaryContent
    {
        Stream = File.OpenRead("doc.pdf"),
        FileName = "doc.pdf",
        ContentType = new("application/pdf"),
    },
    ExpiresInSeconds = 86400, // 1 day after upload
});
Console.WriteLine($"{temporary.ID} {temporary.ExpiresAt}");
```
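
Because the value can't be changed later, it may be worth checking it before the upload. A minimal sketch: `ToExpiresInSeconds` is a hypothetical helper, not part of the SDK, and it assumes both bounds are inclusive and that `ExpiresInSeconds` accepts a `long`.

```csharp
using System;

// Hypothetical helper (not in the SDK): converts a lifetime to whole seconds.
static long ToExpiresInSeconds(TimeSpan lifetime)
{
    const long MinSeconds = 3_600;     // 1 hour
    const long MaxSeconds = 7_776_000; // 90 days

    // Reject fractional seconds rather than rounding them silently.
    if (lifetime.Ticks % TimeSpan.TicksPerSecond != 0)
        throw new ArgumentException("Use a whole number of seconds.", nameof(lifetime));

    long seconds = lifetime.Ticks / TimeSpan.TicksPerSecond;

    // Assumption: both bounds are inclusive.
    if (seconds < MinSeconds || seconds > MaxSeconds)
        throw new ArgumentOutOfRangeException(nameof(lifetime), "Use 1 hour to 90 days.");

    return seconds;
}

Console.WriteLine(ToExpiresInSeconds(TimeSpan.FromDays(1))); // 86400
```

Use it as `ExpiresInSeconds = ToExpiresInSeconds(TimeSpan.FromDays(1))`.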

`ExpiresAt` is `null` for a file with no expiry. Use `client.Files` with no beta header, as here: requests that send `files-api-2025-04-14` get the field back only when an expiry is set. A message that references an expired file fails. Expiry isn't a guaranteed-deletion control: before relying on it for data handling, read the "File expiration" section of `https://platform.claude.com/docs/en/build-with-claude/files.md`.
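
One way to avoid that failure is to check the expiry before reusing a stored file ID. A minimal sketch: `IsExpired` is a hypothetical helper, not part of the SDK, and it assumes `ExpiresAt` is a `DateTimeOffset?`.

```csharp
using System;

// Hypothetical helper (not in the SDK). Assumption: ExpiresAt is a DateTimeOffset?.
// A null value means the file has no expiry.
static bool IsExpired(DateTimeOffset? expiresAt, DateTimeOffset now) =>
    expiresAt is { } deadline && deadline <= now;

DateTimeOffset current = DateTimeOffset.UtcNow;
Console.WriteLine(IsExpired(null, current));                 // False
Console.WriteLine(IsExpired(current.AddHours(-1), current)); // True
Console.WriteLine(IsExpired(current.AddHours(1), current));  // False
```

Call it as `IsExpired(temporary.ExpiresAt, DateTimeOffset.UtcNow)` and upload again when it returns `true`. The check uses the local clock and the file can still expire before the request arrives, so handle the request error too.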

---
