# OpenTelemetry Tracing - C#

Code for the steps in `shared/opentelemetry.md`. Read that file first: it covers what to check before adding tracing, the install table, the option table, content modes, API tracing and its destinations, and the span reference.

## Register a tracer provider

This example prints each span to the console. Register the tracer provider before the first call that should be traced.

```csharp
using Anthropic;
using Anthropic.Core;                      // OpenTelemetryContentMode
using System.Diagnostics;                  // ActivitySource, Activity (used in later snippets)
using OpenTelemetry;                       // Sdk, Baggage
using OpenTelemetry.Context.Propagation;   // TraceContextPropagator, PropagationContext (used for raw HTTP)
using OpenTelemetry.Trace;

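// The provider records spans until it is disposed, so keep it alive while calls should be traced.
using var tracerProvider = Sdk.CreateTracerProviderBuilder()
    .AddSource("com.anthropic.sdk.csharp*")   // subscribe to the SDK's spans
    .AddConsoleExporter()                     // print each span to the console
    .Build();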

AnthropicClient client = new();
```
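To see why the order matters, here is a minimal sketch that uses only `System.Diagnostics`. It assumes the SDK creates its spans through an `ActivitySource`, which is what `AddSource` subscribes to. The source name `demo.source` and the span names are hypothetical, and the hand-written `ActivityListener` stands in for a tracer provider.

```csharp
using System;
using System.Diagnostics;

// Hypothetical source, standing in for the SDK's own source.
using var source = new ActivitySource("demo.source");

// Nothing listens yet, so StartActivity returns null and no span exists.
using var before = source.StartActivity("too_early");

// Stand-in for a tracer provider: listen to the source and record every span.
using var listener = new ActivityListener
{
    ShouldListenTo = s => s.Name == "demo.source",
    Sample = (ref ActivityCreationOptions<ActivityContext> _) =>
        ActivitySamplingResult.AllDataAndRecorded,
};
ActivitySource.AddActivityListener(listener);

// With a listener registered, the same call creates a span.
using var after = source.StartActivity("traced");

Console.WriteLine(before is null);   // True
Console.WriteLine(after is null);    // False
```

Registering a listener later does not recover a span that was never created.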

## Configure the SDK

```csharp
// Record content.
AnthropicClient client = new()
{
    OpenTelemetry = new() { Traces = new() { ContentMode = OpenTelemetryContentMode.Content } },
};

// Turn spans off for one client.
AnthropicClient quietClient = new() { OpenTelemetry = false };

// Set a conversation ID for the calls of one conversation.
var conversation = client.WithOptions(options => options with
{
    OpenTelemetryRequest = new() { ConversationId = "conv_42" },
});
// parameters holds the Messages request to send.
var message = await conversation.Messages.Create(parameters);
```

There is no tracer-provider option in C#: the SDK's spans go to every tracer provider that adds `com.anthropic.sdk.csharp*` with `AddSource`.
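A minimal sketch of that fan-out, using only `System.Diagnostics`: two listeners stand in for two tracer providers, and a prefix check approximates the `*` wildcard. The `Listen` helper, the source name `com.anthropic.sdk.csharp.demo`, and the span name are hypothetical, not names the SDK is known to use.

```csharp
using System;
using System.Collections.Generic;
using System.Diagnostics;

// Hypothetical helper: registers a listener that stores the names of finished spans.
static ActivityListener Listen(List<string> sink)
{
    var listener = new ActivityListener
    {
        // Approximates AddSource("com.anthropic.sdk.csharp*").
        ShouldListenTo = s => s.Name.StartsWith("com.anthropic.sdk.csharp", StringComparison.Ordinal),
        Sample = (ref ActivityCreationOptions<ActivityContext> _) =>
            ActivitySamplingResult.AllDataAndRecorded,
        ActivityStopped = activity => sink.Add(activity.OperationName),
    };
    ActivitySource.AddActivityListener(listener);
    return listener;
}

var first = new List<string>();
var second = new List<string>();
using var firstListener = Listen(first);
using var secondListener = Listen(second);

// Hypothetical source whose name matches the prefix.
using var source = new ActivitySource("com.anthropic.sdk.csharp.demo");
source.StartActivity("demo_call")?.Dispose();   // start one span, then stop it

Console.WriteLine($"{first.Count} {second.Count}");   // 1 1
```

Both listeners receive the same span: the subscription decides where spans go, not the code that creates them.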

## Connect API spans to your own traces

Call the SDK from inside one of your own spans. Your span then contains the SDK span, which in turn contains the API span.

```csharp
var source = new ActivitySource("MyService");

using (source.StartActivity("summarize_issues"))
{
    // session is an existing session; parameters holds a user.message event.
    await client.Beta.Sessions.Events.Send(session.ID, parameters);
}
```

Add `"MyService"` to the tracer provider with `AddSource`, next to `com.anthropic.sdk.csharp*`. Otherwise the provider does not record your span.
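A minimal sketch of a provider that subscribes to both sources, assuming the console exporter from "Register a tracer provider":

```csharp
using OpenTelemetry;
using OpenTelemetry.Trace;

using var tracerProvider = Sdk.CreateTracerProviderBuilder()
    .AddSource("com.anthropic.sdk.csharp*")   // the SDK's spans
    .AddSource("MyService")                   // the name passed to your ActivitySource
    .AddConsoleExporter()                     // assumption: console output, as in the first example
    .Build();
```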

Without the SDK (raw HTTP or another client), inject the active span's trace context into the request headers yourself. Here `request` is the outgoing `HttpRequestMessage`:

`new TraceContextPropagator().Inject(new PropagationContext(Activity.Current?.Context ?? default, Baggage.Current), request, (carrier, key, value) => carrier.Headers.Add(key, value))`
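The same call in context, as a minimal sketch. It builds a request inside a span and prints the W3C `traceparent` header that the propagator adds, without sending anything. The URL and the span name `raw_http_call` are assumptions, and authentication headers and the body are left out.

```csharp
using System;
using System.Diagnostics;
using System.Linq;
using System.Net.Http;
using OpenTelemetry;
using OpenTelemetry.Context.Propagation;
using OpenTelemetry.Trace;

// Subscribe to "MyService" so StartActivity creates a span.
using var tracerProvider = Sdk.CreateTracerProviderBuilder()
    .AddSource("MyService")
    .Build();

using var source = new ActivitySource("MyService");
using var activity = source.StartActivity("raw_http_call");   // hypothetical span name

// Assumed URL; the request is built but not sent.
using var request = new HttpRequestMessage(HttpMethod.Post, "https://api.anthropic.com/v1/messages");

// Copy the active span's trace context into the request headers.
var context = new PropagationContext(Activity.Current?.Context ?? default, Baggage.Current);
new TraceContextPropagator().Inject(
    context, request, (carrier, key, value) => carrier.Headers.Add(key, value));

// Format: version-traceId-spanId-flags
var traceparent = request.Headers.GetValues("traceparent").Single();
Console.WriteLine(traceparent);
```

Run the injection while your span is still active, since it reads `Activity.Current`.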

After the SDK setup, offer to set up Claude API tracing in the cases where `shared/opentelemetry.md` -> SDK tracing vs API tracing says to, if you haven't already.
