# Streaming - C#

## Streaming

The SDK builds the final `Message` (content, tool inputs, stop reason, usage) for you, so don't assemble it from deltas. If the final message is all you need, call `await client.Messages.CreateStreaming(parameters).Aggregate()`. To handle events too, collect them into a `MessageContentAggregator` as you read (`BetaMessageContentAggregator` for `client.Beta.Messages`). Pick one approach per call: each pass over a stream sends a new request.
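
A minimal sketch of the `Aggregate()` path. It assumes `ANTHROPIC_API_KEY` is set, and that content blocks expose `TryPickText` and usage exposes `OutputTokens`; check those names against your SDK version.

```csharp
using System;
using Anthropic;
using Anthropic.Helpers;
using Anthropic.Models.Messages;

// Assumption: the default constructor reads ANTHROPIC_API_KEY from the environment
AnthropicClient client = new();

var parameters = new MessageCreateParams
{
    Model = "claude-opus-5-6",
    MaxTokens = 64000,
    Messages = [new UserMessageParam { Content = "Write a haiku" }]
};

// One request: consumes the whole stream and returns the assembled message
Message message = await client.Messages.CreateStreaming(parameters).Aggregate();

foreach (var block in message.Content)
{
    // Assumption: TryPickText narrows a content block to its text variant
    if (block.TryPickText(out var textBlock))
    {
        Console.WriteLine(textBlock.Text);
    }
}

// Assumption: property name on the usage object
Console.WriteLine($"Output tokens: {message.Usage.OutputTokens}");
```

To print text as it arrives and still get the final `Message`, use the aggregator instead: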

```csharp
using Anthropic;
using Anthropic.Helpers;
using Anthropic.Models.Messages;

var parameters = new MessageCreateParams
{
    Model = "claude-opus-5-6",
    MaxTokens = 64000,
    Messages = [new UserMessageParam { Content = "Write a haiku" }]
};

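// CollectAsync records each event in the aggregator and passes it through to the loop
var aggregator = new MessageContentAggregator();
await foreach (RawMessageStreamEvent streamEvent in client.Messages.CreateStreaming(parameters).CollectAsync(aggregator))
{
    // Print only text deltas; other events are still collected
    if (streamEvent.TryPickContentBlockDelta(out var delta) &&
        delta.Delta.TryPickText(out var text))
    {
        Console.Write(text.Text);
    }
}

// Final message, assembled from the events collected during the same request
Message message = aggregator.Message();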
```
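
To see a second pass repeat the work, here is an SDK-free sketch. `FakeStreaming` and `requests` are hypothetical stand-ins, and the sketch uses a lazy C# async iterator whose body runs on every enumeration.

```csharp
using System;
using System.Collections.Generic;
using System.Threading.Tasks;

int requests = 0;

// Hypothetical stand-in for a stream
async IAsyncEnumerable<string> FakeStreaming()
{
    requests++; // runs once per enumeration, like sending a request
    await Task.Yield();
    yield return "old pond, ";
    yield return "frog jumps in";
}

var stream = FakeStreaming(); // nothing has run yet

await foreach (var chunk in stream) { Console.Write(chunk); } // first pass
Console.WriteLine();
await foreach (var chunk in stream) { Console.Write(chunk); } // second pass re-runs the body
Console.WriteLine();

Console.WriteLine(requests); // prints 2
```

Storing the stream in a variable does not cache it, so looping over it and then calling `Aggregate()` on the same variable counts as two passes.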

**`RawMessageStreamEvent` TryPick methods** (the method names drop the `Raw`/`Message` prefix of the event type): `TryPickStart`, `TryPickDelta`, `TryPickStop`, `TryPickContentBlockStart`, `TryPickContentBlockDelta`, `TryPickContentBlockStop`. There is no `TryPickMessageStop`; use `TryPickStop`.
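
A sketch that dispatches on all six methods. The `TryPick*` names are the ones listed above; the payload properties (`Message.Usage.InputTokens`, `Index`, `Delta.StopReason`, `Usage.OutputTokens`) and `ANTHROPIC_API_KEY` being set are assumptions, and `sawStop` is a hypothetical helper flag.

```csharp
using System;
using Anthropic;
using Anthropic.Models.Messages;

// Assumption: the default constructor reads ANTHROPIC_API_KEY from the environment
AnthropicClient client = new();

var parameters = new MessageCreateParams
{
    Model = "claude-opus-5-6",
    MaxTokens = 64000,
    Messages = [new UserMessageParam { Content = "Write a haiku" }]
};

var sawStop = false; // hypothetical flag: set when the message stop event arrives

// Assumption: payload property names below match your SDK version
await foreach (RawMessageStreamEvent streamEvent in client.Messages.CreateStreaming(parameters))
{
    if (streamEvent.TryPickStart(out var start))
    {
        Console.WriteLine($"[start] input tokens: {start.Message.Usage.InputTokens}");
    }
    else if (streamEvent.TryPickContentBlockStart(out var blockStart))
    {
        Console.WriteLine($"[block {blockStart.Index} start]");
    }
    else if (streamEvent.TryPickContentBlockDelta(out var blockDelta))
    {
        // Only text deltas are printed; other delta kinds are skipped
        if (blockDelta.Delta.TryPickText(out var text))
        {
            Console.Write(text.Text);
        }
    }
    else if (streamEvent.TryPickContentBlockStop(out var blockStop))
    {
        Console.WriteLine($"\n[block {blockStop.Index} stop]");
    }
    else if (streamEvent.TryPickDelta(out var messageDelta))
    {
        // Message-level delta: stop reason and output usage, not text
        Console.WriteLine($"[delta] {messageDelta.Delta.StopReason}, output tokens: {messageDelta.Usage.OutputTokens}");
    }
    else if (streamEvent.TryPickStop(out _))
    {
        sawStop = true;
    }
}

Console.WriteLine(sawStop ? "[stop]" : "[stream ended without a stop event]");
```

`TryPickDelta` matches the message-level delta; streamed text comes through `TryPickContentBlockDelta`.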

---

