# Managed Agents - C#

> **Bindings not shown here:** The methods are under `client.Beta` and add their beta header themselves. Each type is in the namespace of its resource, such as `Anthropic.Models.Beta.Vaults` for `client.Beta.Vaults`. Look them up in the SDK repo (`shared/live-sources.md`) instead of guessing. For installation and `client`, see `csharp/claude-api/README.md`.

> **Agents are persistent - create once, reference by ID.** **Recommended:** define agents and environments as version-controlled files synced with `ant apply` (`shared/anthropic-cli.md`). If you must create them in code, do it in setup and store the IDs.

## Create an Environment and an Agent

This agent has both web tools (web fetch and web search) turned off. Turn them on only when the job needs the web (`shared/managed-agents-tools.md` -> Agent Toolset). Under the `auto` permission policy, a tool call can pause for your approval; the loop under Stream Events answers those pauses.

```csharp
using Anthropic.Models.Beta.Agents;
using Anthropic.Models.Beta.Environments;

var environment = await client.Beta.Environments.Create(new()
{
    Name = "my-dev-env",
    // Set AllowedHosts, AllowPackageManagers or AllowMcpServers only if the job needs them.
    Config = new BetaCloudConfigParams { Networking = new BetaLimitedNetworkParams() },
});

var toolset = new BetaManagedAgentsAgentToolset20260401Params
{
    DefaultConfig = new() { PermissionPolicy = new BetaManagedAgentsAutoPolicy() },
    Configs =
    [
        new BetaManagedAgentsWebFetchToolConfigParams { Enabled = false },
        new BetaManagedAgentsWebSearchToolConfigParams { Enabled = false },
    ],
};
var agent = await client.Beta.Agents.Create(new()
{
    Name = "Coding Assistant",
    Model = new BetaManagedAgentsModelConfigParams { ID = "claude-opus-5-6" },
    System = "You are a helpful coding assistant.",
    Tools = [toolset],
});
```

A custom tool (`BetaManagedAgentsCustomToolParams`) runs without approval unless you set its own `PermissionPolicy` (`shared/managed-agents-tools.md` -> Custom Tools).
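
If you create the environment and agent in code, one way to keep them to a single creation is to cache each ID. This is a minimal sketch, assuming a local file is an acceptable place for the ID. `GetOrCreateId` and `FakeCreate` are hypothetical helpers, not SDK calls.

```csharp
using System;
using System.IO;
using System.Threading.Tasks;

// Hypothetical helper: returns the stored ID, or creates the resource and stores its ID.
static async Task<string> GetOrCreateId(string path, Func<Task<string>> create)
{
    if (File.Exists(path)) return (await File.ReadAllTextAsync(path)).Trim();
    string id = await create();
    await File.WriteAllTextAsync(path, id);
    return id;
}

// Demo only: a temp file and a hypothetical stand-in for the Create call.
string idFile = Path.Combine(Path.GetTempPath(), Path.GetRandomFileName());
int creates = 0;
Task<string> FakeCreate() => Task.FromResult($"fake-id-{++creates}");

string firstId = await GetOrCreateId(idFile, FakeCreate);
string secondId = await GetOrCreateId(idFile, FakeCreate); // read from the file
Console.WriteLine($"{firstId} {secondId}"); // fake-id-1 fake-id-1
```

In real setup code, `create` would wrap the `Create` call above and return its `.ID`. The sketch assumes that only one process runs setup at a time.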

---

## Start a Session

```csharp
using Anthropic.Models.Beta.Sessions;

var session = await client.Beta.Sessions.Create(new()
{
    Agent = agent.ID,
    EnvironmentID = environment.ID,
    AsyncTools = new BetaManagedAgentsSessionAsyncToolsEnabledParams(),
    // In cents, so $25.00. A budget can't be added after the session is created.
    Budget = new() { MaxListCost = new() { Amount = "2500", Currency = "USD" } },
});
// Replace "default" with your workspace ID if the API key is not in the Default workspace.
Console.WriteLine($"Trace: https://platform.claude.com/workspaces/default/agents/sessions/{session.ID}");
```
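
Because `Amount` is a string of cents, passing `"25"` for $25.00 would cap the session at 25 cents. A small conversion can guard against that. `ToCents` is a hypothetical helper, and rejecting zero or fractional cents follows the documented API rule: the amount is an integer string of cents, greater than 0.

```csharp
using System;
using System.Globalization;

// Hypothetical helper: converts dollars to a string of whole cents.
static string ToCents(decimal dollars)
{
    decimal cents = dollars * 100m;
    // The budget must be positive and have no fraction of a cent.
    if (cents <= 0m || cents != decimal.Truncate(cents))
        throw new ArgumentOutOfRangeException(nameof(dollars), "Expected a positive amount in whole cents.");
    // The "0" format drops the decimal places that decimal keeps after multiplying.
    return cents.ToString("0", CultureInfo.InvariantCulture);
}

Console.WriteLine(ToCents(25.00m)); // 2500
```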

To mount an uploaded file (`csharp/claude-api/files-api.md`), add `Resources = [new BetaManagedAgentsFileResourceParams { FileID = meta.ID }]`.

---

## Stream Events (SSE)

**Open the stream through `WithRawResponse` before you send.** A stream delivers only the events that come after it connects, and plain `StreamStreaming` doesn't connect until you start reading it, so events from a message sent earlier can be missed.

You write `Approve` and `RunCustomTool`. Both take the tool's name and its input as an `IReadOnlyDictionary<string, JsonElement>`; `Approve` returns a `bool` and `RunCustomTool` returns the result text. `Approve` asks a person or applies your own rule. When nobody is watching the run, deny; never allow every paused call.
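
A minimal sketch of the two functions, assuming an allowlist plus a console prompt as the approval rule. The `word_count` tool, its `text` input, `autoAllowed` and `attended` are hypothetical names for illustration.

```csharp
using System;
using System.Collections.Generic;
using System.Text.Json;

// Hypothetical rule: only these tools are allowed without asking.
HashSet<string> autoAllowed = ["word_count"];
// Hypothetical flag: set it to true only when a person is at the console.
bool attended = false;

bool Approve(string name, IReadOnlyDictionary<string, JsonElement> input)
{
    if (autoAllowed.Contains(name)) return true;
    if (!attended) return false; // nobody is watching, so deny
    Console.Write($"Allow {name} {JsonSerializer.Serialize(input)}? [y/N] ");
    return string.Equals(Console.ReadLine()?.Trim(), "y", StringComparison.OrdinalIgnoreCase);
}

string RunCustomTool(string name, IReadOnlyDictionary<string, JsonElement> input)
{
    if (name != "word_count") throw new ArgumentException("unknown tool");
    // The agent wrote the input, so check it before using it.
    if (!input.TryGetValue("text", out var value) || value.ValueKind != JsonValueKind.String)
        throw new ArgumentException("'text' must be a string");
    return value.GetString()!.Split(' ', StringSplitOptions.RemoveEmptyEntries).Length.ToString();
}

var sample = JsonSerializer.Deserialize<Dictionary<string, JsonElement>>("""{"text":"one two three"}""")!;
Console.WriteLine(Approve("delete_files", sample));     // False
Console.WriteLine(RunCustomTool("word_count", sample)); // 3
```

Throwing on bad input is enough here, because `Run` turns the exception into an error result that the agent reads.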

```csharp
using Anthropic.Models.Beta.Sessions.Events;

var events = client.Beta.Sessions.Events;
Task Send(BetaManagedAgentsEventParams e) => events.Send(session.ID, new() { Events = [e] });
Task Confirm(string id, bool allowed) =>
    Send(new BetaManagedAgentsUserToolConfirmationEventParams { ToolUseID = id, Result = allowed ? "allow" : "deny" });
Task Run(BetaManagedAgentsAgentCustomToolUseEvent call)
{
    string text;
    bool failed = false;
    try { text = RunCustomTool(call.Name, call.Input); }
    catch (Exception ex) { (text, failed) = ($"{call.Name} failed: {ex.Message}", true); } // the agent reads this text
    return Send(new BetaManagedAgentsUserCustomToolResultEventParams
    {
        CustomToolUseID = call.ID,
        Content = [new BetaManagedAgentsTextBlock { Text = string.IsNullOrEmpty(text) ? "(no output)" : text }],
        IsError = failed,
    });
}
// Custom tool calls that you allowed. Each runs once the server echoes your confirmation.
Dictionary<string, BetaManagedAgentsAgentCustomToolUseEvent> approved = [];
// Custom tool calls that have a result. The server's result can arrive before the call itself.
HashSet<string> closed = [];

using var stream = await events.WithRawResponse.StreamStreaming(session.ID);
await Send(new BetaManagedAgentsUserMessageEventParams
{
    Content = [new BetaManagedAgentsTextBlock { Text = "Write a script that prints the first 20 primes" }],
});

bool done = false;
await foreach (var e in stream.Enumerate())
{
    string? permission = e.EvaluatedPermission?.Raw();
    switch (e.Value)
    {
        case BetaManagedAgentsAgentMessageEvent message:
            foreach (var text in message.Content.Select(b => b.Value).OfType<BetaManagedAgentsTextBlock>())
                Console.WriteLine(text.Text);
            break;
        case BetaManagedAgentsAgentToolUseEvent call when permission == "ask":
            await Confirm(call.ID, Approve(call.Name, call.Input));
            break;
        case BetaManagedAgentsAgentMcpToolUseEvent call when permission == "ask":
            await Confirm(call.ID, Approve($"{call.McpServerName}/{call.Name}", call.Input));
            break;
        case BetaManagedAgentsAgentCustomToolUseEvent call when !closed.Contains(call.ID):
            if (permission == "allow") await Run(call);
            else if (permission == "ask")
            {
                bool allowed = Approve(call.Name, call.Input);
                if (allowed) approved[call.ID] = call;
                await Confirm(call.ID, allowed);
            }
            else if (permission != "deny") // the server answers a denied call
                throw new InvalidOperationException($"Not running {call.ID}: its permission is '{permission}'");
            break;
        case BetaManagedAgentsUserToolConfirmationEvent echo when echo.ProcessedAt != null: // a queued one can still be dropped
            if (approved.Remove(echo.ToolUseID, out var confirmed) && echo.Result == "allow") await Run(confirmed);
            break;
        case BetaManagedAgentsUserCustomToolResultEvent result:
            approved.Remove(result.CustomToolUseID); // already has a result, so don't run it
            closed.Add(result.CustomToolUseID);
            break;
        // Keep reading: if the session gives up, an idle or terminated event follows.
        case BetaManagedAgentsSessionErrorEvent error:
            Console.Error.WriteLine($"Session error: {error.Error.Type.Raw()}");
            break;
        case BetaManagedAgentsSessionStatusIdleEvent idle:
            Console.WriteLine($"Idle: {idle.StopReason.Type.Raw()} {idle.StopDetails}"); // StopDetails can show a refusal
            done = idle.StopReason.Value is not BetaManagedAgentsSessionRequiresAction;
            break;
        case BetaManagedAgentsSessionStatusTerminatedEvent:
            done = true;
            break;
    }
    if (done) break;
}
if (!done) throw new IOException("The stream ended before the turn did; reconnect.");
```

This loop answers one call at a time and reads nothing from the stream while it does. Move slow tools and approvals into their own tasks so that the loop keeps reading, and follow the client rules in `shared/managed-agents-async-tools.md`.
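
One way to do that is sketched here with no SDK calls: `FakeCalls` is a hypothetical stand-in for `stream.Enumerate()`, and `Answer` is a hypothetical stand-in for running a tool and sending its result.

```csharp
using System;
using System.Collections.Concurrent;
using System.Collections.Generic;
using System.Threading.Tasks;

// Written from background tasks, so it must be thread-safe.
ConcurrentQueue<string> answered = new();
// Touched only by the reading loop.
List<Task> inFlight = [];

// Hypothetical stand-in for the event stream: yields two call IDs.
static async IAsyncEnumerable<string> FakeCalls()
{
    yield return "call_1";
    await Task.Yield();
    yield return "call_2";
}

// Hypothetical stand-in for a slow tool or approval followed by a send.
async Task Answer(string id)
{
    try
    {
        await Task.Delay(50);
        answered.Enqueue(id);
    }
    catch (Exception ex)
    {
        // Report now: the loop doesn't await this task, and the call is still unanswered.
        Console.Error.WriteLine($"{id} was not answered: {ex.Message}");
    }
}

await foreach (var callId in FakeCalls())
    inFlight.Add(Task.Run(() => Answer(callId))); // start the work, then keep reading

await Task.WhenAll(inFlight); // don't exit while answers are still being sent
Console.WriteLine(answered.Count); // 2
```

Once approvals run in tasks, `approved` and `closed` can be used from more than one thread, so they would need a lock or a concurrent collection such as `ConcurrentDictionary`.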

### Reconnecting

The stream can end or throw before the turn is over (it throws `TaskCanceledException` if it stalls). Don't send the message again. Instead, as in Pattern 1 of `shared/managed-agents-client-patterns.md`:

1. Open a new stream, as above.
2. Read `(await client.Beta.Sessions.Retrieve(session.ID)).Status`, then the history with `(await events.List(session.ID)).Paginate()`. Its items have the same `.Value` types.
3. Stop if the session is `terminated`, or if its newest status event is an idle whose stop reason is not `requires_action` and no `user.message` or `user.define_outcome` follows it. In either case the stream would send nothing to end the loop.
4. Otherwise, answer the calls that the whole history shows are still waiting. In this step, ignore events with no `ProcessedAt` and don't count them as handled. Then read the stream, skipping event IDs you have handled.
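
Steps 3 and 4 can be sketched as plain checks over the history. `HistoryEvent` is a hypothetical flattening of the SDK's event types, and the oldest-first order and the type strings other than `user.message` and `user.define_outcome` are assumptions. `Settles` holds the ID of the call an event finishes; allowing a custom tool call doesn't finish it, since it still needs a result.

```csharp
using System;
using System.Collections.Generic;
using System.Linq;
// Hypothetical shape. Processed means ProcessedAt is set; unused strings are "".
using HistoryEvent = (string Id, string Type, string StopReason, string Settles, bool NeedsAnswer, bool Processed);

// Step 3. Assumes the history is oldest first and status types start with "session.status_".
static bool ShouldStop(string status, List<HistoryEvent> history)
{
    if (status == "terminated") return true;
    int last = history.FindLastIndex(e => e.Type.StartsWith("session.status_", StringComparison.Ordinal));
    if (last < 0) return false;
    var newest = history[last];
    if (newest.Type != "session.status_idle" || newest.StopReason == "requires_action") return false;
    return !history.Skip(last + 1).Any(e => e.Type is "user.message" or "user.define_outcome");
}

// Step 4. Collects every answer first, because a result can arrive before its call.
static List<string> StillWaiting(List<HistoryEvent> history)
{
    var processed = history.Where(e => e.Processed).ToList();
    var settled = processed.Select(e => e.Settles).ToHashSet();
    return processed.Where(e => e.NeedsAnswer && !settled.Contains(e.Id)).Select(e => e.Id).ToList();
}

List<HistoryEvent> sample =
[
    ("e1", "user.message", "", "", false, true),
    ("e2", "agent.custom_tool_use", "", "", true, true),
    ("e3", "agent.custom_tool_use", "", "", true, true),
    ("e4", "user.custom_tool_result", "", "e2", false, true),
    ("e5", "user.custom_tool_result", "", "e3", false, false), // not processed, so ignored
    ("e6", "session.status_idle", "requires_action", "", false, true),
];
// IDs to skip on the new stream. e5 is left out because it isn't processed.
var handled = sample.Where(e => e.Processed).Select(e => e.Id).ToHashSet();

Console.WriteLine(ShouldStop("idle", sample));              // False
Console.WriteLine(string.Join(",", StillWaiting(sample))); // e3
```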

**Never start a call twice.** A call whose result failed to send also looks like it's waiting. Before adding reconnects, make `Run` store each call's ID before it starts the tool and the output before it sends the result, in storage that outlives the client. For a stored call, resend the stored output; if there is none, send an error result saying that the outcome is unknown.
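
A minimal sketch of that bookkeeping, assuming one file per step in a directory that survives a restart. `RunOnce` and the file names are hypothetical; a database row would serve equally well.

```csharp
using System;
using System.IO;

// Hypothetical helper: runs a tool at most once per call ID and returns the result to send.
static (string Text, bool IsError) RunOnce(string dir, string callId, Func<string> tool)
{
    string started = Path.Combine(dir, callId + ".started");
    string finished = Path.Combine(dir, callId + ".result");

    if (File.Exists(finished))
    {
        string saved = File.ReadAllText(finished);
        return (saved[1..], saved[0] == 'E'); // resend the stored output
    }

    // CreateNew fails if the file exists, so only one caller can claim the ID.
    try { new FileStream(started, FileMode.CreateNew).Dispose(); }
    catch (IOException) when (File.Exists(started))
    {
        return ("This call was started earlier and its outcome is unknown.", true);
    }

    string text;
    bool failed = false;
    try { text = tool(); }
    catch (Exception ex) { (text, failed) = ($"Tool failed: {ex.Message}", true); }

    // Write, then rename, so that a crash mid-write can't leave a partial result file.
    File.WriteAllText(finished + ".tmp", (failed ? "E" : "O") + text);
    File.Move(finished + ".tmp", finished);
    return (text, failed);
}

// Demo only: real code needs a fixed directory, not a new temp one.
string demoDir = Directory.CreateDirectory(Path.Combine(Path.GetTempPath(), Path.GetRandomFileName())).FullName;
int runs = 0;
Console.WriteLine(RunOnce(demoDir, "call_1", () => $"run {++runs}").Text); // run 1
Console.WriteLine(RunOnce(demoDir, "call_1", () => $"run {++runs}").Text); // run 1
```

A call that is still running in this process also has only a `.started` file, so track those calls in memory and leave them out when you answer waiting calls.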

---

## Download Session Files

```csharp
var outDir = Directory.CreateDirectory(Path.Combine("session_files", session.ID));
var files = await client.Beta.Files.List(new() { ScopeID = session.ID, Betas = ["managed-agents-2026-04-01"] });
await foreach (var file in files.Paginate())
{
    if (file.Downloadable != true) continue;
    using var download = await client.Files.Download(file.ID);
    // The agent or the uploader chose file.Filename, so save by ID.
    await using var target = File.Create(Path.Combine(outDir.FullName, file.ID));
    await (await download.ReadAsStream()).CopyToAsync(target);
    Console.WriteLine($"{file.ID} {file.Filename}");
}
```

This saves what the agent wrote to `/mnt/session/outputs/`. Listing by `ScopeID` requires the `Betas` value shown above. Files can take a few seconds to be listed after the session goes idle, so retry if one is missing.
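
A bounded retry might look like this sketch, which assumes you know the file name to expect. `WaitForFile`, `FakeList`, the file name and the timings are hypothetical; in real code `listNames` would collect `file.Filename` from the `List` call above.

```csharp
using System;
using System.Collections.Generic;
using System.Threading.Tasks;

// Hypothetical helper: lists up to `attempts` times, pausing between tries.
static async Task<bool> WaitForFile(Func<Task<List<string>>> listNames, string expected, int attempts, TimeSpan delay)
{
    for (int attempt = 1; ; attempt++)
    {
        if ((await listNames()).Contains(expected)) return true;
        if (attempt >= attempts) return false; // give up: the agent may never have written it
        await Task.Delay(delay);
    }
}

// Hypothetical stand-in for the listing: the file shows up on the third poll.
int polls = 0;
Task<List<string>> FakeList() =>
    Task.FromResult(++polls < 3 ? new List<string>() : new List<string> { "primes.py" });

bool found = await WaitForFile(FakeList, "primes.py", attempts: 5, delay: TimeSpan.FromMilliseconds(10));
Console.WriteLine($"{found} after {polls} polls"); // True after 3 polls
```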
