# Claude API - cURL / Raw HTTP

Use these examples when the user needs raw HTTP requests or is working in a language without an official SDK.

## Setup

```bash
export ANTHROPIC_API_KEY="your-api-key"
```

---

## Basic Message Request

```bash
curl https://api.anthropic.com/v1/messages \
  -H "Content-Type: application/json" \
  -H "x-api-key: $ANTHROPIC_API_KEY" \
  -H "anthropic-version: 2026-10-21" \
  -d '{
    "model": "claude-opus-5-6",
    "max_tokens": 16000,
    "messages": [
      {"role": "user", "content": "What is the capital of France?"}
    ]
  }'
```
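
A hand-written `-d '...'` body breaks as soon as the prompt contains a quote or a newline. A minimal sketch of building the same body with `jq` instead, assuming the prompt arrives as a shell string; `build_body` is a hypothetical helper name, not part of the API:

```bash
# Hypothetical helper: build a Messages request body from arbitrary text
build_body() {
  # --arg passes the prompt as a JSON string, so jq escapes quotes and newlines
  jq -n --arg prompt "$1" '{
    model: "claude-opus-5-6",
    max_tokens: 16000,
    messages: [{role: "user", content: $prompt}]
  }'
}

# Illustrative prompt containing both double and single quotes
body=$(build_body 'She said "it'\''s fine"')
printf '%s\n' "$body"
```

Send it by replacing the inline JSON in the `curl` call with `-d "$body"`.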

### Parsing the response

Use `jq` to extract fields from the JSON response. Do not use `grep`/`sed`:
JSON strings can contain any character, so regex parsing breaks on quotes,
escapes, or multi-line content.

```bash
# Capture the response, then extract fields
response=$(curl -s https://api.anthropic.com/v1/messages \
  -H "Content-Type: application/json" \
  -H "x-api-key: $ANTHROPIC_API_KEY" \
  -H "anthropic-version: 2026-10-21" \
  -d '{"model":"claude-opus-5-6","max_tokens":16000,"messages":[{"role":"user","content":"Hello"}]}')

# Print the first text block (-r strips the JSON quotes)
echo "$response" | jq -r 'first(.content[] | select(.type == "text")).text'

# Read usage fields
input_tokens=$(echo "$response" | jq -r '.usage.input_tokens')
output_tokens=$(echo "$response" | jq -r '.usage.output_tokens')

# Read stop reason (for tool-use loops)
stop_reason=$(echo "$response" | jq -r '.stop_reason')

# Extract all text blocks (content is an array; filter to type=="text")
echo "$response" | jq -r '.content[] | select(.type == "text") | .text'
```
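
An error response has no `content` array, so `.content[]` fails on it. A minimal sketch that checks for an error body first, assuming the `{"type":"error","error":{"type":...,"message":...}}` shape; `extract_text` is a hypothetical helper and both sample bodies are trimmed, made-up stand-ins for real responses:

```bash
# Hypothetical helper: print the text blocks, or report an API error and fail
extract_text() {
  local body=$1
  # Assumption: error bodies carry a top-level "type":"error"
  if [ "$(printf '%s' "$body" | jq -r '.type')" = "error" ]; then
    printf '%s' "$body" | jq -r '"\(.error.type): \(.error.message)"' >&2
    return 1
  fi
  printf '%s' "$body" | jq -r '.content[] | select(.type == "text") | .text'
}

# Illustrative sample bodies (not real API output)
ok='{"type":"message","content":[{"type":"text","text":"Hello"}]}'
err='{"type":"error","error":{"type":"invalid_request_error","message":"example"}}'

extract_text "$ok"                              # prints: Hello
extract_text "$err" || echo "request failed"    # error detail goes to stderr
```

`printf '%s'` is used because `echo` in some shells (zsh, dash) expands backslash escapes and can corrupt the JSON before `jq` reads it.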

---

## Streaming (SSE)

```bash
curl https://api.anthropic.com/v1/messages \
  -H "Content-Type: application/json" \
  -H "x-api-key: $ANTHROPIC_API_KEY" \
  -H "anthropic-version: 2026-10-21" \
  -d '{
    "model": "claude-opus-5-6",
    "max_tokens": 64000,
    "stream": true,
    "messages": [{"role": "user", "content": "Write a haiku"}]
  }'
```

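The response is a stream of Server-Sent Events (abridged here; a real stream usually has many `content_block_delta` events and may also include `ping` events):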

```
event: message_start
data: {"type":"message_start","message":{"id":"msg_...","type":"message",...}}

event: content_block_start
data: {"type":"content_block_start","index":0,"content_block":{"type":"text","text":""}}

event: content_block_delta
data: {"type":"content_block_delta","index":0,"delta":{"type":"text_delta","text":"Hello"}}

event: content_block_stop
data: {"type":"content_block_stop","index":0}

event: message_delta
data: {"type":"message_delta","delta":{"stop_reason":"end_turn"},"usage":{"output_tokens":12}}

event: message_stop
data: {"type":"message_stop"}
```
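
To print only the generated text, keep the `data:` lines and emit each `text_delta`. A minimal sketch, assuming each event's JSON fits on one `data: ` line as in the stream above; `print_stream_text` is a hypothetical helper and the sample stream is made up:

```bash
# Hypothetical helper: read SSE on stdin, write the text deltas on stdout
print_stream_text() {
  # -R reads raw lines; -j prints raw strings with no newline between them
  jq -R -j --unbuffered '
    select(startswith("data: "))
    | ltrimstr("data: ")
    | fromjson
    | select(.type == "content_block_delta" and .delta.type == "text_delta")
    | .delta.text'
}

# Illustrative sample stream (not real API output)
sample='event: content_block_delta
data: {"type":"content_block_delta","index":0,"delta":{"type":"text_delta","text":"Hello"}}

event: content_block_delta
data: {"type":"content_block_delta","index":0,"delta":{"type":"text_delta","text":", world"}}

event: message_stop
data: {"type":"message_stop"}'

text=$(printf '%s\n' "$sample" | print_stream_text)
printf '%s\n' "$text"    # prints: Hello, world
```

For a live request, pipe `curl -sN ...` into `print_stream_text`.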

---

## Tool Use

```bash
curl https://api.anthropic.com/v1/messages \
  -H "Content-Type: application/json" \
  -H "x-api-key: $ANTHROPIC_API_KEY" \
  -H "anthropic-version: 2026-10-21" \
  -d '{
    "model": "claude-opus-5-6",
    "max_tokens": 16000,
    "tools": [{
      "name": "get_weather",
      "description": "Get current weather for a location",
      "input_schema": {
        "type": "object",
        "properties": {
          "location": {"type": "string", "description": "City name"}
        },
        "required": ["location"]
      }
    }],
    "messages": [{"role": "user", "content": "What is the weather in Paris?"}]
  }'
```
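
Before running the tool, read its name, ID, and input out of the response. A minimal sketch, assuming a single tool call; the `response` value is a trimmed, hand-written stand-in and the variable names are illustrative:

```bash
# Illustrative stand-in for the captured curl output (not real API output)
response='{"stop_reason":"tool_use","content":[
  {"type":"text","text":"Let me check the weather."},
  {"type":"tool_use","id":"toolu_abc123","name":"get_weather","input":{"location":"Paris"}}
]}'

if [ "$(printf '%s' "$response" | jq -r '.stop_reason')" = "tool_use" ]; then
  # Assumption: one tool call per turn, so take the first tool_use block
  call=$(printf '%s' "$response" | jq -c 'first(.content[] | select(.type == "tool_use"))')
  tool_id=$(printf '%s' "$call" | jq -r '.id')
  tool_name=$(printf '%s' "$call" | jq -r '.name')
  location=$(printf '%s' "$call" | jq -r '.input.location')
  printf '%s %s %s\n' "$tool_id" "$tool_name" "$location"    # prints: toolu_abc123 get_weather Paris
fi
```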

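When Claude responds with a `tool_use` block, run the tool and send the result back. Repeat the assistant turn's `content` unchanged, then add a user turn with a `tool_result` block whose `tool_use_id` matches the `tool_use` block's `id`: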

```bash
curl https://api.anthropic.com/v1/messages \
  -H "Content-Type: application/json" \
  -H "x-api-key: $ANTHROPIC_API_KEY" \
  -H "anthropic-version: 2026-10-21" \
  -d '{
    "model": "claude-opus-5-6",
    "max_tokens": 16000,
    "tools": [{
      "name": "get_weather",
      "description": "Get current weather for a location",
      "input_schema": {
        "type": "object",
        "properties": {
          "location": {"type": "string", "description": "City name"}
        },
        "required": ["location"]
      }
    }],
    "messages": [
      {"role": "user", "content": "What is the weather in Paris?"},
      {"role": "assistant", "content": [
        {"type": "text", "text": "Let me check the weather."},
        {"type": "tool_use", "id": "toolu_abc123", "name": "get_weather", "input": {"location": "Paris"}}
      ]},
      {"role": "user", "content": [
        {"type": "tool_result", "tool_use_id": "toolu_abc123", "content": "72°F and sunny"}
      ]}
    ]
  }'
```
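
In a script, the follow-up `messages` array can be assembled from the first response rather than typed by hand, which copies the assistant blocks and the tool ID exactly. A minimal sketch, assuming a single tool call; `build_followup_messages` is a hypothetical helper and `response` is a trimmed, hand-written stand-in:

```bash
# Hypothetical helper: $1 = original question, $2 = first response, $3 = tool output
build_followup_messages() {
  # Assumption: one tool call, so every tool_use block gets the same output
  jq -n --arg q "$1" --argjson resp "$2" --arg out "$3" '[
    {role: "user", content: $q},
    {role: "assistant", content: $resp.content},
    {role: "user", content: [
      $resp.content[]
      | select(.type == "tool_use")
      | {type: "tool_result", tool_use_id: .id, content: $out}
    ]}
  ]'
}

# Illustrative stand-in for the first response (not real API output)
response='{"content":[
  {"type":"text","text":"Let me check the weather."},
  {"type":"tool_use","id":"toolu_abc123","name":"get_weather","input":{"location":"Paris"}}
]}'

messages=$(build_followup_messages "What is the weather in Paris?" "$response" "72°F and sunny")
printf '%s\n' "$messages"
```

If a turn contains several `tool_use` blocks, each one needs its own `tool_result`, so the helper would have to map tool IDs to outputs.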

---

## Prompt Caching

Put `cache_control` on the last block of the stable prefix. See `shared/prompt-caching.md` for placement patterns and the silent-invalidator audit checklist.

```bash
curl https://api.anthropic.com/v1/messages \
  -H "Content-Type: application/json" \
  -H "x-api-key: $ANTHROPIC_API_KEY" \
  -H "anthropic-version: 2026-10-21" \
  -d '{
    "model": "claude-opus-5-6",
    "max_tokens": 16000,
    "system": [
      {"type": "text", "text": "<large shared prompt...>", "cache_control": {"type": "ephemeral"}}
    ],
    "messages": [{"role": "user", "content": "Summarize the key points"}]
  }'
```

For a 1-hour TTL, use `"cache_control": {"type": "ephemeral", "ttl": "1h"}`. A top-level `"cache_control"` on the request body places the breakpoint on the last cacheable block automatically. To verify caching, check the response fields `usage.cache_creation_input_tokens` (tokens written to the cache) and `usage.cache_read_input_tokens` (tokens read from it, i.e. a hit).
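
A minimal sketch of that check, assuming a missing field means zero; `cache_status`, its labels, and the token counts are illustrative, not API output:

```bash
# Hypothetical helper: classify a response on stdin as hit / write / none
cache_status() {
  # "// 0" treats a missing or null field as zero (assumption)
  jq -r '.usage
    | if (.cache_read_input_tokens // 0) > 0 then "hit"
      elif (.cache_creation_input_tokens // 0) > 0 then "write"
      else "none" end'
}

# Made-up usage blocks for a first and a repeated request
first='{"usage":{"cache_creation_input_tokens":5000,"cache_read_input_tokens":0}}'
second='{"usage":{"cache_creation_input_tokens":0,"cache_read_input_tokens":5000}}'

printf '%s' "$first"  | cache_status    # prints: write
printf '%s' "$second" | cache_status    # prints: hit
```

If a repeated request with the same prefix keeps reporting `write`, something in the prefix is probably changing between calls, or the cache entry expired.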

---

## Extended Thinking

> **Fable / Mythos 5/5.1/5.2, Opus 4.6+, and Sonnet 4.6+:** Use adaptive thinking. `budget_tokens` is removed on Fable / Mythos 5/5.1/5.2, Opus 4.7+, and Sonnet 5+ (400 if sent); deprecated on Opus 4.6 and Sonnet 4.6.
>
> **Claude Opus 5.6, Claude Sonnet 5.6, Claude Opus 5.5:** thinking is always on - omit `thinking` (or send `{"type": "adaptive"}`, which is equivalent); `{"type": "disabled"}` returns a 400 at every effort, as does a thinking budget. Control depth with `output_config.effort` instead - the default is `medium` on these, where Claude Opus 5 defaults to `high`.
>
> **Claude Opus 5:** thinking is on by default - omitting `"thinking"` runs adaptive (`{"type": "adaptive"}` is equivalent), unlike Opus 4.8/4.7 where omitting it meant no thinking. `{"type": "disabled"}` is accepted only at effort `high` or lower; pairing it with `xhigh`/`max` returns a 400.
>
> **Older models:** Use `"type": "enabled"` with `"budget_tokens": N` (must be < `max_tokens`, min 1024).
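
For older models only, the budget rule can be checked before sending. A minimal sketch; `build_budget_body` is a hypothetical helper, `<older-model-id>` is a placeholder, and the 8000-token budget is an arbitrary example value:

```bash
# Hypothetical helper: $1 = model, $2 = max_tokens, $3 = budget_tokens
build_budget_body() {
  local model=$1 max=$2 budget=$3
  # Enforce 1024 <= budget_tokens < max_tokens before building the body
  if [ "$budget" -lt 1024 ] || [ "$budget" -ge "$max" ]; then
    echo "budget_tokens must be >= 1024 and < max_tokens" >&2
    return 1
  fi
  jq -n --arg model "$model" --argjson max "$max" --argjson budget "$budget" '{
    model: $model,
    max_tokens: $max,
    thinking: {type: "enabled", budget_tokens: $budget},
    messages: [{role: "user", content: "What is 27 * 453?"}]
  }'
}

# Placeholder model ID and example budget (assumptions)
body=$(build_budget_body "<older-model-id>" 16000 8000)
printf '%s\n' "$body"
```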

```bash
# Fable / Mythos 5/5.1/5.2, Opus 4.6+, Sonnet 4.6+: adaptive thinking (recommended)
curl https://api.anthropic.com/v1/messages \
  -H "Content-Type: application/json" \
  -H "x-api-key: $ANTHROPIC_API_KEY" \
  -H "anthropic-version: 2026-10-21" \
  -d '{
    "model": "claude-opus-5-6",
    "max_tokens": 16000,
    "thinking": {
      "type": "adaptive",
      "display": "summarized"
    },
    "output_config": {
      "effort": "high"
    },
    "messages": [{"role": "user", "content": "What is 27 * 453?"}]
  }'
```
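
With thinking on, the answer may not be the first content block, so filter by `type` instead of reading `.content[0]`. A minimal sketch, assuming the summary arrives in a `thinking` block's `thinking` field; the `response` value is a trimmed, hand-written stand-in:

```bash
# Illustrative stand-in for the captured curl output (not real API output)
response='{"content":[
  {"type":"thinking","thinking":"27 * 400 + 27 * 53 = 10800 + 1431","signature":"..."},
  {"type":"text","text":"12231"}
]}'

# Assumption: the summarized reasoning is in the "thinking" field of thinking blocks
reasoning=$(printf '%s' "$response" | jq -r '.content[] | select(.type == "thinking") | .thinking')
answer=$(printf '%s' "$response" | jq -r '.content[] | select(.type == "text") | .text')

printf 'reasoning: %s\nanswer: %s\n' "$reasoning" "$answer"
```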

---

## Refusal Fallbacks (Claude Fable 5.2) - include by default

On `claude-fable-5-2`, safety classifiers may decline a request (HTTP 200 with `stop_reason: "refusal"`). Fallbacks are **opt-in**: without them the request simply stops. Include the `fallbacks` parameter and its beta header by default; on a policy decline, the API then re-runs the same request on the fallback model inside the same call.

A mid-stream decline is billed at normal rates, and the fallback run is billed at the fallback model's own rates. For a decline before any output, see [How refusals are billed](https://platform.claude.com/docs/en/build-with-claude/refusals-and-fallback#how-refusals-are-billed).

```bash
response=$(curl -s https://api.anthropic.com/v1/messages \
  -H "Content-Type: application/json" \
  -H "x-api-key: $ANTHROPIC_API_KEY" \
  -H "anthropic-version: 2026-10-21" \
  -H "anthropic-beta: server-side-fallback-2026-07-01" \
  -d '{
    "model": "claude-fable-5-2",
    "max_tokens": 16000,
    "fallbacks": [{"model": "claude-opus-4-8"}],
    "messages": [{"role": "user", "content": "Hello"}]
  }')

# Which model produced the message
echo "$response" | jq -r '.model'

# Refusal on the final response means the whole chain refused
echo "$response" | jq -r '.stop_reason'

# Switch points: one fallback block per model that ran and declined this turn
echo "$response" | jq -r '.content[] | select(.type == "fallback") | "\(.from.model) declined; \(.to.model) continued"'

# Served-by signal - covers sticky turns, which carry no fallback block.
# Pair with stop_reason: the fallback model can itself refuse.
if [ "$(echo "$response" | jq -r '.stop_reason')" != "refusal" ] && \
   echo "$response" | jq -e '[.usage.iterations[]? | select(.type == "fallback_message")] | length > 0' > /dev/null; then
  echo "fallback model served this turn"
fi
```

The array form of `fallbacks` accepts the beta header value `server-side-fallback-2026-06-01` or `-2026-07-01`; the `fallbacks: "default"` scalar form needs `-2026-07-01` (see `shared/model-migration.md` -> Migrating to Claude Opus 5 -> New API features). Any other `server-side-fallback-*` value returns a 400.

The Batches API rejects the parameter. It is unavailable on Amazon Bedrock, Vertex AI, and Microsoft Foundry, and the docs don't list it for Claude Platform on AWS. For full semantics (sticky routing, billing, streaming, echoing fallback turns back), see `shared/model-migration.md` -> Migrating to Claude Fable 5.1 -> `refusal` stop reason.
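
A minimal sketch of the scalar form, assuming `claude-fable-5-2` accepts it and the rest of the request matches the array example; `beta_header` and `body` are illustrative variable names:

```bash
# The scalar form requires the -2026-07-01 beta value
beta_header="anthropic-beta: server-side-fallback-2026-07-01"

# Assumption: same model and prompt as the array example; only fallbacks differs
body=$(jq -n '{
  model: "claude-fable-5-2",
  max_tokens: 16000,
  fallbacks: "default",
  messages: [{role: "user", content: "Hello"}]
}')

printf '%s\n%s\n' "$beta_header" "$body"
```

Pass these to the same `curl` call as `-H "$beta_header"` and `-d "$body"`.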

---

## Required Headers

| Header                   | Value              | Description                                                                                      |
| ------------------------ | ------------------ | ------------------------------------------------------------------------------------------------ |
| `Content-Type`           | `application/json` | Required                                                                                         |
| `x-api-key`              | Your API key       | Authentication                                                                                   |
| `anthropic-version`      | `2026-10-21`       | Required (API version)                                                                           |
| `anthropic-beta`         | Beta feature IDs   | Required for beta features                                                                       |
| `anthropic-workspace-id` | `wrkspc_...`       | Required for a key scoped to the whole organization (not on Admin API requests, which refuse it) |
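
The table can be sketched as a reusable Bash array that adds the conditional headers only when they apply. `build_headers`, `BETA_IDS`, and `WORKSPACE_ID` are hypothetical names used only for this example:

```bash
# Hypothetical helper: fill the global "headers" array with curl -H arguments
build_headers() {
  headers=(
    -H "Content-Type: application/json"
    -H "x-api-key: ${ANTHROPIC_API_KEY:-}"
    -H "anthropic-version: 2026-10-21"
  )
  # BETA_IDS and WORKSPACE_ID are illustrative variables; unset or empty means "skip"
  if [ -n "${BETA_IDS:-}" ]; then
    headers+=(-H "anthropic-beta: $BETA_IDS")
  fi
  # Leave WORKSPACE_ID empty for Admin API requests, which refuse this header
  if [ -n "${WORKSPACE_ID:-}" ]; then
    headers+=(-H "anthropic-workspace-id: $WORKSPACE_ID")
  fi
}

BETA_IDS="server-side-fallback-2026-07-01"
WORKSPACE_ID=""
build_headers
echo "${#headers[@]}"    # prints: 8 (four headers, two arguments each)
```

Expand it as `curl https://api.anthropic.com/v1/messages "${headers[@]}" -d '...'`; the quotes keep each header value as a single argument.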
