# Managed Agents - cURL / Raw HTTP

Use these examples when the user needs raw HTTP requests or is working without an SDK.

## Setup

```bash
export ANTHROPIC_API_KEY="your-api-key"

# Common headers (a bash array; pass it to curl as "${HEADERS[@]}")
HEADERS=(
  -H "Content-Type: application/json"
  -H "x-api-key: $ANTHROPIC_API_KEY"
  -H "anthropic-version: 2026-10-21"
  -H "anthropic-beta: managed-agents-2026-04-01"
)
```

---

## Create an Environment

```bash
# Cloud environment with limited networking; package managers and MCP servers are allowed
curl -X POST https://api.anthropic.com/v1/environments \
  "${HEADERS[@]}" \
  -d '{
    "name": "my-dev-env",
    "config": {
      "type": "cloud",
      "networking": { "type": "limited", "allow_package_managers": true, "allow_mcp_servers": true }
    }
  }'
```

### Allowing specific hosts

```bash
curl -X POST https://api.anthropic.com/v1/environments \
  "${HEADERS[@]}" \
  -d '{
    "name": "restricted-env",
    "config": {
      "type": "cloud",
      "networking": {
        "type": "limited",
        "allow_package_managers": true,
        "allow_mcp_servers": true,
        "allowed_hosts": ["api.example.com"]
      }
    }
  }'
```

---

## Create an Agent (required first step)

> Warning: **A session needs an agent that already exists.** Under `managed-agents-2026-04-01`, `model`/`system`/`tools` are top-level fields on `POST /v1/agents`. A session can override them for that session only, using the `agent_with_overrides` form of `agent` (`shared/managed-agents-core.md` § Override agent configuration for a session). Always create the agent first, then reference it from the session as `"agent": "agent_abc123"` or `"agent": {"type": "agent", "id": "agent_abc123", "version": 1}`.

### Minimal

The examples on this page turn both web tools off. Set `enabled` to `true` on `web_fetch` / `web_search` only when the job as described needs the web; for a general-purpose or open-ended job, leave them off and tell the user how to switch them on. See `shared/managed-agents-tools.md` § Agent Toolset.

The examples also set the `auto` permission policy, under which a call can pause for your approval - see Confirm a Paused Tool Call. When nobody is watching the run, answer `deny`; never answer `allow` to every paused call.

```bash
# 1. Create the agent
curl -X POST https://api.anthropic.com/v1/agents \
  "${HEADERS[@]}" \
  -d '{
    "name": "Coding Assistant",
    "model": "claude-opus-5-6",
    "tools": [
      {
        "type": "agent_toolset_20260401",
        "default_config": { "permission_policy": { "type": "auto" } },
        "configs": [
          { "name": "web_fetch", "enabled": false },
          { "name": "web_search", "enabled": false }
        ]
      }
    ]
  }'
# -> { "id": "agent_abc123", ... }

# 2. Start a session
curl -X POST https://api.anthropic.com/v1/sessions \
  "${HEADERS[@]}" \
  -d '{
    "agent": { "type": "agent", "id": "agent_abc123", "version": 1 },
    "environment_id": "env_abc123",
    "async_tools": { "type": "enabled" }
  }'
# -> { "id": "sesn_abc123", ... }
# Trace: https://platform.claude.com/workspaces/default/agents/sessions/sesn_abc123
# (swap 'default' for your workspace ID if the API key is not in the Default workspace)
```
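
Later requests need the session's ID in `$SESSION_ID`. A minimal sketch for capturing it, assuming `HEADERS` from Setup is defined and session IDs keep the `sesn_` prefix shown in the sample response; `extract_id` and `create_session` are hypothetical helper names, and the text match is a stand-in for a real JSON parser.

```bash
# Hypothetical helper: print the first "id" value on stdin that starts with prefix $1.
extract_id() {
  grep -o "\"id\": *\"$1[^\"]*\"" | head -n 1 | sed 's/.*"\([^"]*\)"$/\1/'
}

# Hypothetical helper: create a session for agent $1 in environment $2 and print its ID.
# Assumes session IDs start with "sesn_".
create_session() {
  curl -s -X POST https://api.anthropic.com/v1/sessions \
    "${HEADERS[@]}" \
    -d "{\"agent\": \"$1\", \"environment_id\": \"$2\", \"async_tools\": {\"type\": \"enabled\"}}" \
    | extract_id sesn_
}

# Usage: SESSION_ID=$(create_session agent_abc123 env_abc123)
```

Matching on the prefix keeps the helper from picking up a nested agent ID if the response happens to include one.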

### With system prompt, custom tools, and GitHub repo

```bash
# 1. Create the agent
curl -X POST https://api.anthropic.com/v1/agents \
  "${HEADERS[@]}" \
  -d '{
    "name": "Code Reviewer",
    "model": "claude-opus-5-6",
    "system": "You are a senior code reviewer. Be thorough and constructive.",
    "tools": [
      {
        "type": "agent_toolset_20260401",
        "default_config": { "permission_policy": { "type": "auto" } },
        "configs": [
          { "name": "web_fetch", "enabled": false },
          { "name": "web_search", "enabled": false }
        ]
      },
      {
        "type": "custom",
        "name": "run_linter",
        "description": "Run the project linter on a file",
        "input_schema": {
          "type": "object",
          "properties": {
            "file_path": { "type": "string", "description": "Path to lint" }
          },
          "required": ["file_path"]
        },
        "permission_policy": { "type": "auto" }
      }
    ]
  }'

# 2. Start a session with the repo mounted
curl -X POST https://api.anthropic.com/v1/sessions \
  "${HEADERS[@]}" \
  -d '{
    "agent": { "type": "agent", "id": "agent_abc123", "version": 1 },
    "environment_id": "env_abc123",
    "async_tools": { "type": "enabled" },
    "title": "Code review session",
    "resources": [
      {
        "type": "github_repository",
        "url": "https://github.com/owner/repo",
        "mount_path": "/workspace/repo",
        "authorization_token": "ghp_...",
        "checkout": { "type": "branch", "name": "feature-branch" }
      }
    ]
  }'
```

### With a session budget

```bash
# Create a session with a hard $25.00 spend cap (list-priced; USD only).
# A budget can only be added at creation time.
# amount is in minor units (cents) as an integer string: "2500" = $25.00
curl -X POST https://api.anthropic.com/v1/sessions \
  "${HEADERS[@]}" \
  -d '{
    "agent": { "type": "agent", "id": "agent_abc123" },
    "environment_id": "env_abc123",
    "async_tools": { "type": "enabled" },
    "budget": {
      "type": "limit",
      "max_list_cost": { "amount": "2500", "currency": "USD" }
    }
  }'

# Raise or lower the cap; the new cap must exceed the list cost already consumed.
# An accepted update resumes work paused at budget_reached.
curl -X POST https://api.anthropic.com/v1/sessions/$SESSION_ID \
  "${HEADERS[@]}" \
  -d '{ "budget": { "type": "limit", "max_list_cost": { "amount": "4000", "currency": "USD" } } }'

# Remove the cap entirely - one-way; a removed budget can never be re-added
curl -X POST https://api.anthropic.com/v1/sessions/$SESSION_ID \
  "${HEADERS[@]}" \
  -d '{ "budget": null }'
```
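
Because `amount` is an integer string of cents, passing `"40"` caps the session at $0.40 rather than $40. One way to build the update body from a dollar figure, as a sketch; `to_cents` and `budget_json` are hypothetical helper names, and the input is assumed to be a plain non-negative number such as `40` or `12.50`.

```bash
# Hypothetical helper: convert dollars ("25", "25.5", "0.08") to an integer number of cents.
# Digits past the second decimal place are dropped.
to_cents() {
  local dollars=${1%%.*} frac=00
  case $1 in *.*) frac="${1#*.}00" ;; esac
  # 10# forces base 10, so a value like "08" is not parsed as octal.
  echo $(( 10#${dollars:-0} * 100 + 10#${frac:0:2} ))
}

# Hypothetical helper: print the budget update body for a dollar amount.
budget_json() {
  printf '{"budget": {"type": "limit", "max_list_cost": {"amount": "%s", "currency": "USD"}}}' \
    "$(to_cents "$1")"
}

# Usage:
# curl -X POST "https://api.anthropic.com/v1/sessions/$SESSION_ID" \
#   "${HEADERS[@]}" -d "$(budget_json 40)"
```

The conversion uses integer arithmetic only, so there is no floating-point rounding.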

See `shared/managed-agents-core.md` § Session budgets for list-cost composition, the settle-event allowlist at the cap, and multiagent semantics.

---

## Send a User Message

```bash
curl -X POST https://api.anthropic.com/v1/sessions/$SESSION_ID/events \
  "${HEADERS[@]}" \
  -d '{
    "events": [
      {
        "type": "user.message",
        "content": [{ "type": "text", "text": "Review the auth module for security issues" }]
      }
    ]
  }'
```

---

## Stream Events (SSE)

```bash
curl -N https://api.anthropic.com/v1/sessions/$SESSION_ID/events/stream \
  "${HEADERS[@]}"
```

Response format:

```
event: session.status_running
data: {"type":"session.status_running","id":"sevt_...","processed_at":"..."}

event: agent.message
data: {"type":"agent.message","id":"sevt_...","content":[{"type":"text","text":"I'll review..."}],"processed_at":"..."}

event: session.status_idle
data: {"type":"session.status_idle","id":"sevt_...","stop_reason":{"type":"end_turn"},"processed_at":"..."}
```

If the `stop_reason` type is `requires_action`, the agent is not finished: the session is waiting on you. See Provide Custom Tool Result and Confirm a Paused Tool Call below.
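
A script usually needs to know why the session went idle. A minimal sketch, assuming the stream uses the compact single-line JSON shown in the response format and that `type` is the first key of `stop_reason`; `wait_for_idle` is a hypothetical helper name.

```bash
# Hypothetical helper: read SSE lines on stdin and print the stop_reason type of the
# first session.status_idle event. Returns 1 if the stream ends before one arrives.
wait_for_idle() {
  local line event=""
  while IFS= read -r line; do
    line=${line%$'\r'}  # tolerate CRLF line endings
    case $line in
      "event: "*) event=${line#event: } ;;
      "data: "*)
        if [ "$event" = "session.status_idle" ]; then
          # Assumes compact JSON with "type" first inside stop_reason.
          printf '%s\n' "$line" | sed -n 's/.*"stop_reason":{"type":"\([^"]*\)".*/\1/p'
          return 0
        fi
        ;;
    esac
  done
  return 1
}

# Usage:
# reason=$(wait_for_idle < <(curl -sN \
#   "https://api.anthropic.com/v1/sessions/$SESSION_ID/events/stream" "${HEADERS[@]}"))
# [ "$reason" = "requires_action" ] && echo "session is waiting on you"
```

Process substitution (`< <(...)`) lets the function return as soon as the idle event arrives, whereas a plain pipeline would also wait for `curl` to exit.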

---

## Poll Events

```bash
# Get all events
curl https://api.anthropic.com/v1/sessions/$SESSION_ID/events \
  "${HEADERS[@]}"

# Paginated - get next page of events
curl "https://api.anthropic.com/v1/sessions/$SESSION_ID/events?page=page_abc123" \
  "${HEADERS[@]}"
```
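
To collect every page, loop until no page token comes back. The response carries the next token in a `next_page` field that is `null` on the last page. `fetch_all_events` is a hypothetical helper name.

```bash
# Hypothetical helper: print each page of events for session $1, one response body at a time.
fetch_all_events() {
  local url="https://api.anthropic.com/v1/sessions/$1/events" page="" body
  while :; do
    # Append ?page=... only once a token is known; -f makes HTTP errors fail the call.
    body=$(curl -sf "$url${page:+?page=$page}" "${HEADERS[@]}") || return 1
    printf '%s\n' "$body"
    # The next token is in "next_page", which is null on the last page.
    page=$(printf '%s\n' "$body" | jq -r '.next_page // empty')
    [ -n "$page" ] || break
  done
}

# Usage: fetch_all_events "$SESSION_ID" > events.txt
```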

---

## Provide Custom Tool Result

When the agent calls a custom tool and the call is allowed (`shared/managed-agents-tools.md` § Custom Tools), run the tool yourself and send the result back, passing the `agent.custom_tool_use` event's `id` as `custom_tool_use_id`:

```bash
curl -X POST https://api.anthropic.com/v1/sessions/$SESSION_ID/events \
  "${HEADERS[@]}" \
  -d '{
    "events": [
      {
        "type": "user.custom_tool_result",
        "custom_tool_use_id": "sevt_abc123",
        "content": [{ "type": "text", "text": "No linting errors found." }]
      }
    ]
  }'
```
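
Real tool output often contains quotes and newlines that would break a hand-written body. A minimal sketch that escapes the output first, assuming it holds no control characters other than tabs and newlines; `json_escape`, `tool_result_json`, and the `my-linter` command are hypothetical names.

```bash
# Hypothetical helper: escape backslashes, double quotes, tabs, and newlines for a JSON string.
# Assumes no other control characters; a trailing newline is dropped.
json_escape() {
  printf '%s' "$1" \
    | sed -e 's/\\/\\\\/g' -e 's/"/\\"/g' -e "s/$(printf '\t')/\\\\t/g" \
    | awk 'NR > 1 { printf "%s", "\\n" } { printf "%s", $0 }'
}

# Hypothetical helper: print the request body for event ID $1 and tool output $2.
tool_result_json() {
  printf '{"events": [{"type": "user.custom_tool_result", "custom_tool_use_id": "%s", "content": [{"type": "text", "text": "%s"}]}]}' \
    "$1" "$(json_escape "$2")"
}

# Usage (my-linter is a hypothetical command):
# curl -X POST "https://api.anthropic.com/v1/sessions/$SESSION_ID/events" \
#   "${HEADERS[@]}" -d "$(tool_result_json sevt_abc123 "$(my-linter src/app.py 2>&1)")"
```

If `jq` is installed, building the body with `jq -n --arg` handles every escaping case and is the safer choice.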

---

## Confirm a Paused Tool Call

An `agent.tool_use` / `agent.mcp_tool_use` / `agent.custom_tool_use` event with `"evaluated_permission": "ask"` (the policy is `always_ask`, or `auto` reached no determination) waits until you answer it. Send that event's `id` as `tool_use_id`, with `result` set to `allow` or `deny`. Ask a person or apply your own rule; deny when unattended. If you allow a custom tool call, you still have to run the tool yourself (`shared/managed-agents-tools.md` § Custom Tools):

```bash
curl -X POST https://api.anthropic.com/v1/sessions/$SESSION_ID/events \
  "${HEADERS[@]}" \
  -d '{
    "events": [
      {
        "type": "user.tool_confirmation",
        "tool_use_id": "sevt_abc123",
        "result": "deny"
      }
    ]
  }'
```
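
For an unattended run, the "deny when unattended" rule can be sketched as a loop over the event stream. It assumes compact single-line JSON in the `data:` lines and event IDs with the `sevt_` prefix; `confirm_tool` and `deny_paused_calls` are hypothetical helper names.

```bash
# Hypothetical helper: answer paused call $2 in session $1 with result $3 (allow or deny).
confirm_tool() {
  curl -s -X POST "https://api.anthropic.com/v1/sessions/$1/events" \
    "${HEADERS[@]}" \
    -d "{\"events\": [{\"type\": \"user.tool_confirmation\", \"tool_use_id\": \"$2\", \"result\": \"$3\"}]}"
}

# Hypothetical helper: read SSE lines on stdin and deny every call waiting for approval.
deny_paused_calls() {
  local line id
  while IFS= read -r line; do
    case $line in
      data:*'"evaluated_permission":"ask"'*)
        # Assumes the first sevt_ ID on the line is the event's own id.
        id=$(printf '%s' "$line" | grep -o '"id":"sevt_[^"]*"' | head -n 1 | cut -d'"' -f4)
        confirm_tool "$1" "$id" deny
        ;;
    esac
  done
}

# Usage:
# curl -sN "https://api.anthropic.com/v1/sessions/$SESSION_ID/events/stream" \
#   "${HEADERS[@]}" | deny_paused_calls "$SESSION_ID"
```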

---

## Interrupt a Running Session

```bash
curl -X POST https://api.anthropic.com/v1/sessions/$SESSION_ID/events \
  "${HEADERS[@]}" \
  -d '{
    "events": [
      {
        "type": "user.interrupt"
      }
    ]
  }'
```

---

## Get Session Details

```bash
curl https://api.anthropic.com/v1/sessions/$SESSION_ID \
  "${HEADERS[@]}"
```

---

## List Sessions

```bash
curl https://api.anthropic.com/v1/sessions \
  "${HEADERS[@]}"
```

---

## Delete a Session

```bash
curl -X DELETE https://api.anthropic.com/v1/sessions/$SESSION_ID \
  "${HEADERS[@]}"
```

---

## Upload a File

```bash
# Multipart upload: skip HEADERS so curl sets the multipart Content-Type itself
curl -X POST https://api.anthropic.com/v1/files \
  -H "x-api-key: $ANTHROPIC_API_KEY" \
  -H "anthropic-version: 2026-10-21" \
  -F "file=@path/to/file.txt"
```

---

## List and Download Session Files

List files the agent wrote to `/mnt/session/outputs/` during a session, then download them.

```bash
# List files associated with a session
curl "https://api.anthropic.com/v1/files?scope_id=$SESSION_ID" \
  -H "x-api-key: $ANTHROPIC_API_KEY" \
  -H "anthropic-version: 2026-10-21" \
  -H "anthropic-beta: managed-agents-2026-04-01"

# Download a specific file
curl "https://api.anthropic.com/v1/files/$FILE_ID/content" \
  -H "x-api-key: $ANTHROPIC_API_KEY" \
  -H "anthropic-version: 2026-10-21" \
  -o downloaded_file.txt
```
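
The two calls can be chained to fetch the files a session produced. A sketch that reads only the first page of the list and skips files that are not `downloadable` (the list also holds the files you mounted); `download_session_files` is a hypothetical helper name, and each file is saved under its ID.

```bash
# Hypothetical helper: download every downloadable file listed for session $1 into directory $2.
download_session_files() {
  local session_id=$1 dir=$2 id
  mkdir -p "$dir"
  # Reads the first page only; skips files that are not downloadable.
  curl -sf "https://api.anthropic.com/v1/files?scope_id=$session_id" \
    -H "x-api-key: $ANTHROPIC_API_KEY" \
    -H "anthropic-version: 2026-10-21" \
    -H "anthropic-beta: managed-agents-2026-04-01" \
    | jq -r '.data[] | select(.downloadable) | .id' \
    | while IFS= read -r id; do
        curl -sf "https://api.anthropic.com/v1/files/$id/content" \
          -H "x-api-key: $ANTHROPIC_API_KEY" \
          -H "anthropic-version: 2026-10-21" \
          -o "$dir/$id"
      done
}

# Usage: download_session_files "$SESSION_ID" ./outputs
```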

---

## List Agents

```bash
curl https://api.anthropic.com/v1/agents \
  "${HEADERS[@]}"
```

---

## MCP Server Integration

```bash
# 1. Agent declares MCP server (no auth here - auth goes in a vault)
curl -X POST https://api.anthropic.com/v1/agents \
  "${HEADERS[@]}" \
  -d '{
    "name": "MCP Agent",
    "model": "claude-opus-5-6",
    "mcp_servers": [
      { "type": "url", "name": "my-tools", "url": "https://my-mcp-server.example.com/sse" }
    ],
    "tools": [
      {
        "type": "agent_toolset_20260401",
        "default_config": { "permission_policy": { "type": "auto" } },
        "configs": [
          { "name": "web_fetch", "enabled": false },
          { "name": "web_search", "enabled": false }
        ]
      },
      { "type": "mcp_toolset", "mcp_server_name": "my-tools" }
    ]
  }'

# 2. Session attaches vault containing credentials for that MCP server URL
curl -X POST https://api.anthropic.com/v1/sessions \
  "${HEADERS[@]}" \
  -d '{
    "agent": "agent_abc123",
    "environment_id": "env_abc123",
    "async_tools": { "type": "enabled" },
    "vault_ids": ["vlt_abc123"]
  }'
```

See `shared/managed-agents-tools.md` § Vaults for creating vaults and adding credentials.

---

## Tool Configuration

```bash
# Enable the toolset by default, then disable bash and both web tools individually
curl -X POST https://api.anthropic.com/v1/agents \
  "${HEADERS[@]}" \
  -d '{
    "name": "Restricted Agent",
    "model": "claude-opus-5-6",
    "tools": [
      {
        "type": "agent_toolset_20260401",
        "default_config": { "enabled": true, "permission_policy": { "type": "auto" } },
        "configs": [
          { "name": "bash", "enabled": false },
          { "name": "web_fetch", "enabled": false },
          { "name": "web_search", "enabled": false }
        ]
      }
    ]
  }'
```
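
To make web access an explicit opt-in when scripting agent creation, the toolset entry can be generated. A small sketch using only the fields shown in this section; `toolset_json` and its `web` argument are hypothetical.

```bash
# Hypothetical helper: print the toolset entry. Web tools stay off unless $1 is "web".
toolset_json() {
  local web=false
  if [ "${1:-}" = "web" ]; then web=true; fi
  printf '{"type": "agent_toolset_20260401", "default_config": {"permission_policy": {"type": "auto"}}, "configs": [{"name": "web_fetch", "enabled": %s}, {"name": "web_search", "enabled": %s}]}' \
    "$web" "$web"
}

# Usage, for a job that needs the web:
# curl -X POST https://api.anthropic.com/v1/agents "${HEADERS[@]}" \
#   -d "{\"name\": \"Research Agent\", \"model\": \"claude-opus-5-6\", \"tools\": [$(toolset_json web)]}"
```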
