# Message Batches API - Go

The Batches API (`POST /v1/messages/batches`) processes Messages API requests asynchronously at 50% of standard prices.

## Key Facts

- Up to 100,000 requests or 256 MB per batch
- Most batches complete within 1 hour; maximum 24 hours
- Results available for 29 days after creation
- Most Messages API features work (vision, tools, caching, etc.). A batch request can't set `stream`, `speed`, `fallbacks` or `max_tokens: 0`, and it can't use async tools (the wait tool, or `status` on a `tool_result`)
- Every service method takes a params struct, even when it is empty; methods that act on one batch take it after the batch ID: `Get(ctx, id, anthropic.MessageBatchGetParams{})`
- Results arrive in any order: key by `CustomID`, never by position

---

## Create a Batch

Each request's `Params` is a `MessageBatchNewParamsRequestParams`, not a `MessageNewParams`; most of its fields are the same.

```go
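// The snippets on this page share ctx, client and batch. They import "context",
// "fmt", "log", "time" and "github.com/anthropics/anthropic-sdk-go/v2".
ctx := context.Background()
client := anthropic.NewClient() // reads ANTHROPIC_API_KEY from the environment

batch, err := client.Messages.Batches.New(ctx, anthropic.MessageBatchNewParams{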
    Requests: []anthropic.MessageBatchNewParamsRequest{
        {
            CustomID: "request-1",
            Params: anthropic.MessageBatchNewParamsRequestParams{
                Model:     "claude-opus-5-6",
                MaxTokens: 16000,
                Messages: []anthropic.MessageParam{
                    anthropic.NewUserMessage(anthropic.NewTextBlock("Summarize climate change impacts")),
                },
            },
        },
    },
})
if err != nil {
    log.Fatal(err)
}
fmt.Println(batch.ID, batch.ProcessingStatus)
```

---

## Poll for Completion

```go
for {
    batch, err = client.Messages.Batches.Get(ctx, batch.ID, anthropic.MessageBatchGetParams{})
    if err != nil {
        log.Fatal(err)
    }
    // "ended" means every request has finished, not that every request succeeded.
    if batch.ProcessingStatus == anthropic.MessageBatchProcessingStatusEnded {
        break
    }
    fmt.Println("processing:", batch.RequestCounts.Processing)
    time.Sleep(60 * time.Second)
}
```

---

## Retrieve Results

```go
stream := client.Messages.Batches.ResultsStreaming(ctx, batch.ID, anthropic.MessageBatchResultsParams{})
defer stream.Close()
for stream.Next() {
    result := stream.Current()
    switch r := result.Result.AsAny().(type) {
    case anthropic.MessageBatchSucceededResult:
        for _, block := range r.Message.Content {
            if text, ok := block.AsAny().(anthropic.TextBlock); ok {
                fmt.Printf("[%s] %s\n", result.CustomID, text.Text)
            }
        }
    case anthropic.MessageBatchErroredResult:
        // r.Error.Error is the API error; "invalid_request_error" means fix the request before resubmitting.
        fmt.Printf("[%s] %s: %s\n", result.CustomID, r.Error.Error.Type, r.Error.Error.Message)
    case anthropic.MessageBatchCanceledResult:
        fmt.Printf("[%s] canceled\n", result.CustomID)
    case anthropic.MessageBatchExpiredResult:
        fmt.Printf("[%s] expired - resubmit\n", result.CustomID)
    }
}
if err := stream.Err(); err != nil {
    log.Fatal(err)
}
```

---

## Cancel and List

```go
canceled, err := client.Messages.Batches.Cancel(ctx, batch.ID, anthropic.MessageBatchCancelParams{})
if err != nil {
    log.Fatal(err)
}
fmt.Println(canceled.ProcessingStatus) // "canceling"; poll until it ends

// Limit is the page size; the iterator fetches further pages as needed.
iter := client.Messages.Batches.ListAutoPaging(ctx, anthropic.MessageBatchListParams{Limit: anthropic.Int(20)})
for iter.Next() {
    fmt.Println(iter.Current().ID)
}
if err := iter.Err(); err != nil {
    log.Fatal(err)
}
```

---

## Beta Features in a Batch

A batch that needs a beta feature goes through `client.Beta.Messages.Batches`, with the `Beta` twin of every type above:

- `BetaMessageBatchNewParams` (which carries `Betas`)
- `BetaMessageBatchNewParamsRequest`
- `BetaMessageBatchNewParamsRequestParams` (its `Messages` are `BetaMessageParam`)
- `BetaMessageBatchGetParams`
- `BetaMessageBatchResultsParams`
- `BetaMessageBatchSucceededResult`

For example, `Betas: []anthropic.AnthropicBeta{"output-300k-2026-03-24"}` raises the `max_tokens` cap to 300,000 for batches on supported models (not Claude Opus 5.6 or Claude Sonnet 5.6).
