# Files API - Go

## Files API

> **Out of beta.** Use `client.Files` with no beta header. This needs SDK 1.65.0 or later. `shared/beta-header-migration.md` says how to move older code off `files-api-2025-04-14`.

Uploads live under `client.Files`. The method is **`Upload`** (NOT `New`/`Create`) and its params struct is `FileUploadParams`. The `File` field takes an `io.Reader`; wrap the reader in `anthropic.File()` to attach a filename and content type for the multipart encoding.

```go
f, _ := os.Open("./upload_me.txt")
defer f.Close()

meta, err := client.Files.Upload(ctx, anthropic.FileUploadParams{
    File: anthropic.File(f, "upload_me.txt", "text/plain"),
})
// meta.ID is the file_id to reference in subsequent message requests
```
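When the path isn't known in advance, the filename and content type for `anthropic.File()` can be derived from it. A minimal sketch using only the standard library; `fileArgs` is a hypothetical helper (not part of the SDK), and the `application/octet-stream` fallback is an assumption.

```go
package main

import (
    "mime"
    "path/filepath"
)

// fileArgs is a hypothetical helper: it returns the filename and content type
// to pass as the second and third arguments of anthropic.File().
func fileArgs(path string) (name, contentType string) {
    name = filepath.Base(path) // drop directories, keep only the filename
    contentType = mime.TypeByExtension(filepath.Ext(path))
    if contentType == "" {
        // Assumption: unknown extensions are sent as generic binary data.
        contentType = "application/octet-stream"
    }
    return name, contentType
}
```

Use it as `name, ct := fileArgs(path)`, then `anthropic.File(f, name, ct)`. `mime.TypeByExtension` also consults the system's MIME tables, so hard-code the type when it must be the same on every machine.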

Other `Files` methods: `List`, `Delete`, `Download`, `GetMetadata`.

---

### Set an Expiry

`ExpiresInSeconds` sets when a file expires: a whole number of seconds from 3,600 (1 hour) to 7,776,000 (90 days), counted from the upload. It can't be changed later.

```go
report, err := os.Open("report.pdf")
if err != nil {
    log.Fatal(err)
}
defer report.Close()

temporary, err := client.Files.Upload(ctx, anthropic.FileUploadParams{
    File:             anthropic.File(report, "report.pdf", "application/pdf"),
    ExpiresInSeconds: anthropic.Int(86400), // 24 hours after upload
})
if err != nil {
    log.Fatal(err)
}
fmt.Println(temporary.ID, temporary.ExpiresAt)
```
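Because the expiry can't be changed later, it may be worth validating it before uploading. A minimal sketch that converts a `time.Duration` to whole seconds and checks the 1-hour to 90-day range; `expirySeconds` and the two constants are hypothetical names, and treating both bounds as inclusive is an assumption.

```go
package main

import (
    "fmt"
    "time"
)

// Hypothetical constants mirroring the allowed range (assumed inclusive).
const (
    minExpiry = time.Hour           // 3,600 seconds
    maxExpiry = 90 * 24 * time.Hour // 7,776,000 seconds
)

// expirySeconds is a hypothetical helper: it converts d to a value for
// ExpiresInSeconds, rejecting fractional seconds and out-of-range durations.
func expirySeconds(d time.Duration) (int64, error) {
    if d%time.Second != 0 {
        return 0, fmt.Errorf("expiry %v is not a whole number of seconds", d)
    }
    if d < minExpiry || d > maxExpiry {
        return 0, fmt.Errorf("expiry %v is outside %v to %v", d, minExpiry, maxExpiry)
    }
    return int64(d / time.Second), nil
}
```

`expirySeconds(24 * time.Hour)` returns `86400`, which can be passed to `anthropic.Int()`.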

`ExpiresAt` is the zero `time.Time` for a file with no expiry. Use `client.Files` with no beta header, as here: requests that send `files-api-2025-04-14` get the expiry back only when one was set. A message that references an expired file fails. Expiry isn't a guaranteed-deletion control: before relying on it for data handling, read the "File expiration" section of `https://platform.claude.com/docs/en/build-with-claude/files.md`.
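The zero value matters when checking a file before referencing it in a message: a bare `now.After(ExpiresAt)` would report a file with no expiry as expired. A minimal sketch of a local check; `isExpired` is a hypothetical helper.

```go
package main

import "time"

// isExpired is a hypothetical helper: it reports whether a file with the given
// ExpiresAt value has expired as of now.
func isExpired(expiresAt, now time.Time) bool {
    if expiresAt.IsZero() {
        return false // zero time.Time means the file has no expiry
    }
    return now.After(expiresAt)
}
```

Call it as `isExpired(temporary.ExpiresAt, time.Now())`. It relies on the local clock, so still handle the error from the message request.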
