# OpenTelemetry Tracing - Go

Code for the steps in `shared/opentelemetry.md`. Read that file first: it covers what to check before adding tracing, the install table, the option table, content modes, API tracing and its destinations, and the span reference.

## Register a tracer provider

This example prints each span to the console. Register the tracer provider before the first call that should be traced.

```go
ctx := context.Background()

exporter, err := stdouttrace.New(stdouttrace.WithPrettyPrint())
if err != nil {
    panic(err)
}
// WithSyncer exports each span synchronously as it ends, which suits a console demo.
provider := sdktrace.NewTracerProvider(sdktrace.WithSyncer(exporter))
defer provider.Shutdown(ctx)
otel.SetTracerProvider(provider)
// OpenTelemetry for Go registers no propagator by default; without this the
// SDK sends no traceparent header and API spans cannot join the trace.
otel.SetTextMapPropagator(propagation.TraceContext{})

client := anthropic.NewClient()
```

Go imports: `context`, `github.com/anthropics/anthropic-sdk-go/v2`, `go.opentelemetry.io/otel`, `go.opentelemetry.io/otel/exporters/stdout/stdouttrace`, `go.opentelemetry.io/otel/propagation`, and `sdktrace "go.opentelemetry.io/otel/sdk/trace"`.
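
A missing propagator fails silently, so it can help to check outgoing requests for the header. This is a minimal standard-library sketch, assuming the W3C `traceparent` format at version `00`. `withTraceparentCheck`, `roundTripFunc`, and `probe` are hypothetical helpers, and a stub transport stands in for the network.

```go
package main

import (
    "fmt"
    "net/http"
    "regexp"
)

// Shape of a version 00 traceparent: version-traceid-parentid-flags, lowercase hex.
// This checks the shape only; it does not reject all-zero IDs.
var traceparentRE = regexp.MustCompile(`^00-[0-9a-f]{32}-[0-9a-f]{16}-[0-9a-f]{2}$`)

// roundTripFunc (hypothetical) adapts a function to http.RoundTripper.
type roundTripFunc func(*http.Request) (*http.Response, error)

func (f roundTripFunc) RoundTrip(req *http.Request) (*http.Response, error) {
    return f(req)
}

// withTraceparentCheck (hypothetical) reports whether each request carries a
// well-formed traceparent, then forwards the request unchanged.
func withTraceparentCheck(next http.RoundTripper, report func(ok bool)) http.RoundTripper {
    return roundTripFunc(func(req *http.Request) (*http.Response, error) {
        report(traceparentRE.MatchString(req.Header.Get("traceparent")))
        return next.RoundTrip(req)
    })
}

// probe (hypothetical) sends one request through a stub transport and returns
// what the check reported. An empty header means no traceparent is set.
func probe(header string) bool {
    stub := roundTripFunc(func(req *http.Request) (*http.Response, error) {
        return &http.Response{StatusCode: http.StatusOK, Body: http.NoBody, Request: req}, nil
    })
    var seen bool
    client := &http.Client{Transport: withTraceparentCheck(stub, func(ok bool) { seen = ok })}

    req, err := http.NewRequest(http.MethodGet, "http://example.invalid/", nil)
    if err != nil {
        panic(err)
    }
    if header != "" {
        req.Header.Set("traceparent", header)
    }
    resp, err := client.Do(req)
    if err != nil {
        panic(err)
    }
    resp.Body.Close()
    return seen
}

func main() {
    fmt.Println(probe(""))                                                        // false
    fmt.Println(probe("00-4bf92f3577b34da6a3ce929d0e0e4736-00f067aa0ba902b7-01")) // true
}
```

To check real SDK traffic, wrap `http.DefaultTransport` instead of the stub and hand the resulting `*http.Client` to the SDK, assuming `option.WithHTTPClient` is available in your SDK version.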

## Configure the SDK

```go
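// option is github.com/anthropics/anthropic-sdk-go/v2/option.
// Pass the tracer provider explicitly and choose a content mode for this client.
client := anthropic.NewClient(
    option.WithTracerProvider(provider),
    option.WithOpenTelemetryTracesContentMode(option.OpenTelemetryContentModeContent),
)
// Turn OpenTelemetry off for a single client.
quietClient := anthropic.NewClient(option.WithoutOpenTelemetry())

// Set the conversation ID as a request option on a single call.
message, err := client.Messages.New(ctx, params, option.WithOpenTelemetryConversationID("conv_42"))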
```

## Connect API spans to your own traces

Call the SDK from inside one of your own spans, so your span contains the SDK span, which contains the API span.

```go
ctx, span := otel.Tracer("my-service").Start(ctx, "summarize_issues")
defer span.End()
// ... pass this ctx to the SDK call ...
```

Without the SDK (raw HTTP or another client), inject the active span's trace context into the request headers:

`propagation.TraceContext{}.Inject(ctx, propagation.HeaderCarrier(req.Header))`

After the SDK setup, offer to set up Claude API tracing if you haven't already, in the cases where `shared/opentelemetry.md` -> SDK tracing vs API tracing calls for it.
