# Streaming - Go

## Streaming

```go
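package main

import (
    "context"
    "fmt"
    "log"

    "github.com/anthropics/anthropic-sdk-go/v2"
)

func main() {
    client := anthropic.NewClient() // reads ANTHROPIC_API_KEY from the environment

    stream := client.Messages.NewStreaming(context.Background(), anthropic.MessageNewParams{
        Model:     "claude-opus-5-6",
        MaxTokens: 64000,
        Messages: []anthropic.MessageParam{
            anthropic.NewUserMessage(anthropic.NewTextBlock("Write a haiku")),
        },
    })
    defer stream.Close()

    for stream.Next() {
        event := stream.Current()
        // Narrow the event union to content deltas, then the delta union to text.
        switch eventVariant := event.AsAny().(type) {
        case anthropic.ContentBlockDeltaEvent:
            switch deltaVariant := eventVariant.Delta.AsAny().(type) {
            case anthropic.TextDelta:
                fmt.Print(deltaVariant.Text)
            }
        }
    }
    // Next() returns false on both completion and failure, so always check Err().
    if err := stream.Err(); err != nil {
        log.Fatal(err)
    }
}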
```

**Accumulating the final message:** the stream has no `GetFinalMessage()`, so pass every event to `message.Accumulate` to build the full response.

```go
// Assumes client, ctx, and params (an anthropic.MessageNewParams) are in scope.
stream := client.Messages.NewStreaming(ctx, params)
defer stream.Close()

message := anthropic.Message{}
for stream.Next() {
    // Merge each event into message as it arrives.
    if err := message.Accumulate(stream.Current()); err != nil {
        log.Fatal(err)
    }
}
if err := stream.Err(); err != nil {
    log.Fatal(err)
}
// message.Content now has the complete response
```
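To show roughly what accumulation involves, here is a standard-library sketch that handles text only: each `content_block_start` opens a block, and each `text_delta` is appended to the block at its `index`. The `event` struct, the `accumulateText` helper, and the sample payloads are hypothetical simplifications, not the SDK's implementation of `Accumulate`.

```go
package main

import (
    "encoding/json"
    "fmt"
    "log"
)

// event is a hypothetical, trimmed-down stream event (not an SDK type).
type event struct {
    Type  string `json:"type"`
    Index int    `json:"index"`
    Delta struct {
        Type string `json:"type"`
        Text string `json:"text"`
    } `json:"delta"`
}

// accumulateText (hypothetical helper) returns the joined text of each content block.
func accumulateText(raw []string) ([]string, error) {
    var blocks []string
    for _, r := range raw {
        var e event
        if err := json.Unmarshal([]byte(r), &e); err != nil {
            return nil, err
        }
        switch e.Type {
        case "content_block_start":
            // Assumption: blocks start in index order, so appending keeps indices aligned.
            blocks = append(blocks, "")
        case "content_block_delta":
            if e.Index < 0 || e.Index >= len(blocks) {
                return nil, fmt.Errorf("delta for unknown block %d", e.Index)
            }
            // Non-text deltas are ignored in this sketch.
            if e.Delta.Type == "text_delta" {
                blocks[e.Index] += e.Delta.Text
            }
        }
    }
    return blocks, nil
}

func main() {
    // Illustrative payloads with most fields omitted.
    blocks, err := accumulateText([]string{
        `{"type":"content_block_start","index":0}`,
        `{"type":"content_block_delta","index":0,"delta":{"type":"text_delta","text":"Hello, "}}`,
        `{"type":"content_block_delta","index":0,"delta":{"type":"text_delta","text":"world"}}`,
        `{"type":"content_block_stop","index":0}`,
    })
    if err != nil {
        log.Fatal(err)
    }
    fmt.Printf("%q\n", blocks) // ["Hello, world"]
}
```

Skipping an event would drop part of a block, which is why the loop feeds every event to `Accumulate` rather than only the text deltas.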

**Streaming with tools (beta):** the streaming tool runner builds each message and runs its tool calls for you. `tools` is a `[]anthropic.BetaTool` (see `tool-use.md`), and `params` is a `BetaMessageNewParams`.

```go
runner := client.Beta.Messages.NewToolRunnerStreaming(tools, anthropic.BetaToolRunnerParams{BetaMessageNewParams: params, MaxIterations: 5})
for events, err := range runner.AllStreaming(ctx) {
    if err != nil { log.Fatal(err) }
    for event, err := range events {
        if err != nil { log.Fatal(err) }
        fmt.Print(event.Delta.Text) // empty unless the event is a text delta
    }
}
message := runner.LastMessage()
```

To enable `EagerInputStreaming` on one of the runner's tools, also add a `BetaToolParam` to `params.Tools` that sets that field and copies the tool's `Name()`, `Description()`, and `InputSchema()`. Validate the input in the tool's handler, because the runner doesn't check it against the schema.
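A minimal sketch of that handler-side check, assuming the input is available as raw JSON. The `weatherInput` type, its `city` and `unit` fields, and `parseWeatherInput` are hypothetical; mirror whatever your tool's schema declares.

```go
package main

import (
    "bytes"
    "encoding/json"
    "errors"
    "fmt"
)

// weatherInput is a hypothetical tool input: city is required, unit is an optional enum.
type weatherInput struct {
    City string `json:"city"`
    Unit string `json:"unit"`
}

// parseWeatherInput (hypothetical helper) decodes raw input and enforces those rules by hand.
func parseWeatherInput(raw []byte) (weatherInput, error) {
    var in weatherInput
    dec := json.NewDecoder(bytes.NewReader(raw))
    dec.DisallowUnknownFields() // reject keys the struct doesn't declare
    if err := dec.Decode(&in); err != nil {
        // Covers malformed or truncated JSON, wrong types, and unknown keys.
        return weatherInput{}, fmt.Errorf("invalid tool input: %w", err)
    }
    if in.City == "" {
        return weatherInput{}, errors.New("city is required")
    }
    switch in.Unit {
    case "", "celsius", "fahrenheit":
        return in, nil
    default:
        return weatherInput{}, fmt.Errorf("unsupported unit %q", in.Unit)
    }
}

func main() {
    for _, raw := range []string{
        `{"city":"Paris","unit":"celsius"}`, // valid
        `{"unit":"celsius"}`,                // missing required field
        `{"city":"Par`,                      // truncated JSON
    } {
        in, err := parseWeatherInput([]byte(raw))
        fmt.Println(in, err)
    }
}
```

If the handler receives an already-decoded struct instead, keep the field checks and drop the decoding step.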

---

