# Managed Agents - Go

> **Bindings not shown here:** This README covers the most common managed-agents flows for Go. If you need a type, method, namespace, field, or behavior that isn't shown, fetch the Go SDK repo **or the relevant docs page** listed in `shared/live-sources.md` rather than guessing. Do not extrapolate from cURL shapes or another language's SDK.

> **Agents are persistent - create once, reference by ID.** Store the agent ID returned by `client.Beta.Agents.New` and pass it to every subsequent `client.Beta.Sessions.New`; do not call `Agents.New` in the request path. **Recommended:** define agents and environments as version-controlled files synced with `ant apply` - see `shared/anthropic-cli.md` (its live-docs URL is in `shared/live-sources.md`). The CLI owns the control plane (create/update); your code owns the data plane (sessions with the stored ID). The examples below create resources in code for cases where you must provision programmatically; in production, those create calls belong in a one-time setup step.
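
One way to keep creation out of the request path is to load the stored ID at startup and fail loudly if setup never ran. A minimal sketch, assuming you keep the ID in an environment variable; the name `AGENT_ID` and the helper `requireEnv` are hypothetical, not part of the SDK:

```go
package main

import (
    "fmt"
    "os"
)

// requireEnv (hypothetical helper) returns a stored ID from the environment.
// It never creates anything: a missing value means setup has not run.
func requireEnv(name string) (string, error) {
    value := os.Getenv(name)
    if value == "" {
        return "", fmt.Errorf("%s is not set: provision the resource first", name)
    }
    return value, nil
}

func main() {
    // AGENT_ID is an assumed variable name; use whatever your setup step exports.
    if agentID, err := requireEnv("AGENT_ID"); err != nil {
        fmt.Println("startup error:", err)
    } else {
        fmt.Println("starting sessions with agent", agentID)
    }
}
```

Failing at startup is usually safer than falling back to a create call, which would leave a new agent behind on every restart.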

## Installation

```bash
go get github.com/anthropics/anthropic-sdk-go/v2
```

## Client Initialization

```go
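// Later snippets on this page also use errors, fmt, io, os, path/filepath,
// and time from the standard library; import them where needed.
import (
    "context"
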
    "github.com/anthropics/anthropic-sdk-go/v2"
    "github.com/anthropics/anthropic-sdk-go/v2/option"
)

// Default - resolves credentials from the environment:
// ANTHROPIC_API_KEY, or ANTHROPIC_AUTH_TOKEN, or an `ant auth login` profile.
// Prefer this for local dev; don't hardcode a key.
client := anthropic.NewClient()

// Explicit API key (only when you must inject a specific key)
client := anthropic.NewClient(
    option.WithAPIKey("your-api-key"),
)

ctx := context.Background()
```

---

## Create an Environment

```go
environment, err := client.Beta.Environments.New(ctx, anthropic.BetaEnvironmentNewParams{
    Name: "my-dev-env",
    Config: anthropic.BetaEnvironmentNewParamsConfigUnion{
        OfCloud: &anthropic.BetaCloudConfigParams{
            Networking: anthropic.BetaCloudConfigParamsNetworkingUnion{
                OfLimited: &anthropic.BetaLimitedNetworkParams{
                    AllowPackageManagers: anthropic.Bool(true),
                    AllowMCPServers:      anthropic.Bool(true),
                },
            },
        },
    },
})
if err != nil {
    panic(err)
}
fmt.Println(environment.ID) // env_...
```

---

## Create an Agent (required first step)

> Warning: **A session needs an agent that already exists.** `Model`/`System`/`Tools` are set on the agent object; a session can override them for that session only, with the `agent_with_overrides` form of `agent` (`shared/managed-agents-core.md` § Override agent configuration for a session). Always start with `Beta.Agents.New()` - the session takes `Agent: anthropic.BetaSessionNewParamsAgentUnion{OfString: anthropic.String(agent.ID)}` (or the typed `OfBetaManagedAgentsAgent` variant when you need a specific version; Go SDK 2.16.0 and earlier name that field `OfBetaManagedAgentsAgents`).

### Minimal

The examples on this page turn both web tools off. Set `Enabled` to true on `web_fetch` / `web_search` only when the job as described needs the web. For a general-purpose or open-ended job, leave them off and tell the user how to switch them on - see `shared/managed-agents-tools.md` § Agent Toolset. The examples also set the `auto` permission policy (Go SDK 1.72.0+), under which a tool call can pause for your approval; the event loop under Stream Events answers it. When nobody is watching the run, answer `deny`; never answer `allow` to every paused call.

```go
// 1. Create the agent (reusable, versioned)
agent, err := client.Beta.Agents.New(ctx, anthropic.BetaAgentNewParams{
    Name: "Coding Assistant",
    Model: anthropic.BetaManagedAgentsModelConfigParams{
        ID: "claude-opus-5-6",
    },
    System: anthropic.String("You are a helpful coding assistant."),
    Tools: []anthropic.BetaAgentNewParamsToolUnion{{
        OfAgentToolset20260401: &anthropic.BetaManagedAgentsAgentToolset20260401Params{
            DefaultConfig: anthropic.BetaManagedAgentsAgentToolsetDefaultConfigParams{
                PermissionPolicy: anthropic.BetaManagedAgentsAgentToolsetDefaultConfigParamsPermissionPolicyUnion{
                    OfAuto: &anthropic.BetaManagedAgentsAutoPolicyParam{},
                },
            },
            Configs: []anthropic.BetaManagedAgentsAgentToolConfigParamsUnion{
                {OfWebFetch: &anthropic.BetaManagedAgentsWebFetchToolConfigParams{Enabled: anthropic.Bool(false)}},
                {OfWebSearch: &anthropic.BetaManagedAgentsWebSearchToolConfigParams{Enabled: anthropic.Bool(false)}},
            },
        },
    }},
})
if err != nil {
    panic(err)
}

// 2. Start a session
session, err := client.Beta.Sessions.New(ctx, anthropic.BetaSessionNewParams{
    Agent: anthropic.BetaSessionNewParamsAgentUnion{
        OfBetaManagedAgentsAgent: &anthropic.BetaManagedAgentsAgentParams{
            ID:      agent.ID,
            Version: anthropic.Int(agent.Version),
        },
    },
    EnvironmentID: environment.ID,
    Title:         anthropic.String("Quickstart session"),
    AsyncTools: anthropic.BetaManagedAgentsSessionAsyncToolsParamsUnion{
        OfEnabled: &anthropic.BetaManagedAgentsSessionAsyncToolsEnabledParams{},
    },
})
if err != nil {
    panic(err)
}
fmt.Printf("Session ID: %s, status: %s\n", session.ID, session.Status)
fmt.Printf("Trace: https://platform.claude.com/workspaces/default/agents/sessions/%s\n", session.ID) // swap 'default' for your workspace ID if the API key is not in the Default workspace
```
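
If your API key may live outside the Default workspace, it can help to build the trace link from configuration instead of editing the string. A minimal sketch that reuses the URL pattern from the example above; `traceURL` and the IDs passed to it are hypothetical:

```go
package main

import "fmt"

// traceURL (hypothetical helper) builds the session trace link,
// falling back to "default" when no workspace ID is configured.
func traceURL(workspaceID, sessionID string) string {
    if workspaceID == "" {
        workspaceID = "default"
    }
    return fmt.Sprintf("https://platform.claude.com/workspaces/%s/agents/sessions/%s", workspaceID, sessionID)
}

func main() {
    // Placeholder IDs; pass session.ID and your workspace ID in real code.
    fmt.Println(traceURL("", "example-session"))
    fmt.Println(traceURL("example-workspace", "example-session"))
}
```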

### Updating an Agent

An update that changes the agent creates a new version; the agent object is immutable per version.

```go
updatedAgent, err := client.Beta.Agents.Update(ctx, agent.ID, anthropic.BetaAgentUpdateParams{
    Version: anthropic.Int(agent.Version),
    System:  anthropic.String("You are a helpful coding agent. Always write tests."),
})
if err != nil {
    panic(err)
}
fmt.Printf("New version: %d\n", updatedAgent.Version)

// List all versions
iter := client.Beta.Agents.Versions.ListAutoPaging(ctx, agent.ID, anthropic.BetaAgentVersionListParams{})
for iter.Next() {
    version := iter.Current()
    fmt.Printf("Version %d: %s\n", version.Version, version.UpdatedAt.Format(time.RFC3339))
}
if err := iter.Err(); err != nil {
    panic(err)
}

// Archive the agent
_, err = client.Beta.Agents.Archive(ctx, agent.ID, anthropic.BetaAgentArchiveParams{})
if err != nil {
    panic(err)
}
```

---

## Send a User Message

```go
_, err = client.Beta.Sessions.Events.Send(ctx, session.ID, anthropic.BetaSessionEventSendParams{
    Events: []anthropic.BetaManagedAgentsEventParamsUnion{{
        OfUserMessage: &anthropic.BetaManagedAgentsUserMessageEventParams{
            Content: []anthropic.BetaManagedAgentsUserMessageEventParamsContentUnion{{
                OfText: &anthropic.BetaManagedAgentsTextBlockParam{
                    Text: "Review the auth module",
                },
            }},
        },
    }},
})
if err != nil {
    panic(err)
}
```

> Tip: **Stream-first:** Open the stream *before* sending the message. The stream only delivers events that occur after it opens. See [Steering Patterns](../../shared/managed-agents-events.md#steering-patterns).
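
The ordering matters because a stream has no replay. This toy model illustrates the effect without calling the API; `fakeSession` and its methods are hypothetical stand-ins, and it assumes the worst case, where the reply is emitted immediately after the send:

```go
package main

import "fmt"

// fakeSession (hypothetical) delivers events only to streams that are already open.
type fakeSession struct {
    streams []chan string
}

// open registers a new buffered stream; earlier events are not replayed into it.
func (s *fakeSession) open() chan string {
    ch := make(chan string, 8)
    s.streams = append(s.streams, ch)
    return ch
}

// send emits one reply event to every currently open stream.
func (s *fakeSession) send(text string) {
    for _, ch := range s.streams {
        ch <- fmt.Sprintf("reply to %q", text)
    }
}

// received counts the events a stream sees under each ordering.
func received(openFirst bool) int {
    s := &fakeSession{}
    if openFirst {
        ch := s.open()
        s.send("hi")
        return len(ch)
    }
    s.send("hi")
    return len(s.open())
}

func main() {
    fmt.Println("open then send:", received(true))  // 1
    fmt.Println("send then open:", received(false)) // 0
}
```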

---

## Stream Events (SSE)

```go
// Open the stream first, then send the user message
stream := client.Beta.Sessions.Events.StreamEvents(ctx, session.ID, anthropic.BetaSessionEventStreamParams{})
defer stream.Close()

if _, err := client.Beta.Sessions.Events.Send(ctx, session.ID, anthropic.BetaSessionEventSendParams{
    Events: []anthropic.BetaManagedAgentsEventParamsUnion{{
        OfUserMessage: &anthropic.BetaManagedAgentsUserMessageEventParams{
            Content: []anthropic.BetaManagedAgentsUserMessageEventParamsContentUnion{{
                OfText: &anthropic.BetaManagedAgentsTextBlockParam{
                    Text: "Summarize the repo README",
                },
            }},
        },
    }},
}); err != nil {
    panic(err)
}

events:
for stream.Next() {
    current := stream.Current()
    if current.EvaluatedPermission == anthropic.BetaManagedAgentsAgentEvaluatedPermissionAsk {
        // A tool call paused for your decision (always_ask, or auto with no determination)
        result := anthropic.BetaManagedAgentsUserToolConfirmationEventParamsResultDeny
        // You write approve(e anthropic.BetaManagedAgentsStreamSessionEventsUnion) bool:
        // ask a person or apply your own rule, and return false when unattended.
        if approve(current) {
            result = anthropic.BetaManagedAgentsUserToolConfirmationEventParamsResultAllow
        }
        if _, err := client.Beta.Sessions.Events.Send(ctx, session.ID, anthropic.BetaSessionEventSendParams{
            Events: []anthropic.BetaManagedAgentsEventParamsUnion{{
                OfUserToolConfirmation: &anthropic.BetaManagedAgentsUserToolConfirmationEventParams{
                    ToolUseID: current.ID,
                    Result:    result,
                },
            }},
        }); err != nil {
            panic(err)
        }
    }
    switch event := current.AsAny().(type) {
    case anthropic.BetaManagedAgentsAgentMessageEvent:
        for _, block := range event.Content {
            fmt.Print(block.Text)
        }
    case anthropic.BetaManagedAgentsAgentToolUseEvent:
        fmt.Printf("\n[Using tool: %s]\n", event.Name)
    case anthropic.BetaManagedAgentsSessionStatusIdleEvent:
        if event.StopReason.Type != "requires_action" { // requires_action: waiting on you, keep streaming
            break events
        }
    case anthropic.BetaManagedAgentsSessionErrorEvent:
        fmt.Printf("\n[Error: %s]\n", event.Error.Message) // work can stay open, so keep streaming
    case anthropic.BetaManagedAgentsSessionStatusTerminatedEvent:
        break events
    }
}
if err := stream.Err(); err != nil {
    panic(err)
}
```
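
The loop leaves `approve` to you. A minimal sketch of one that defaults to deny, assuming a terminal prompt is acceptable; `pausedCall` is a hypothetical stand-in for the SDK event union, and `newApprover` is not an SDK function:

```go
package main

import (
    "bufio"
    "fmt"
    "io"
    "strings"
)

// pausedCall (hypothetical) holds the fields a reviewer needs to see.
type pausedCall struct {
    ID   string
    Name string
}

// newApprover (hypothetical) returns an approve function that allows a call
// only on an explicit "y". Unattended runs, EOF, and any other answer deny.
func newApprover(attended bool, in io.Reader, out io.Writer) func(pausedCall) bool {
    scanner := bufio.NewScanner(in)
    return func(call pausedCall) bool {
        if !attended {
            return false
        }
        fmt.Fprintf(out, "Allow %s (%s)? [y/N] ", call.Name, call.ID)
        if !scanner.Scan() {
            return false
        }
        return strings.EqualFold(strings.TrimSpace(scanner.Text()), "y")
    }
}

func main() {
    // Scripted answers for the demo; use os.Stdin and os.Stderr in a real CLI.
    approve := newApprover(true, strings.NewReader("y\nno\n"), io.Discard)
    call := pausedCall{ID: "evt-1", Name: "example_tool"} // placeholder values
    fmt.Println(approve(call)) // true
    fmt.Println(approve(call)) // false
    fmt.Println(approve(call)) // false (input exhausted)
}
```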

### Reconnecting and Tailing

When reconnecting mid-session, open the stream first so nothing is missed, list past events to record which IDs you have already seen, then tail live events and skip the duplicates. Answer paused calls as in the loop above, including any `ask` in the history that has neither a confirmation nor a result.

```go
stream := client.Beta.Sessions.Events.StreamEvents(ctx, session.ID, anthropic.BetaSessionEventStreamParams{})
defer stream.Close()

// Stream is open and buffering. List history before tailing live.
seenEventIDs := map[string]struct{}{}
history := client.Beta.Sessions.Events.ListAutoPaging(ctx, session.ID, anthropic.BetaSessionEventListParams{})
for history.Next() {
    seenEventIDs[history.Current().ID] = struct{}{}
}
if err := history.Err(); err != nil {
    panic(err)
}

// Tail live events, skipping anything already seen
tail:
for stream.Next() {
    event := stream.Current()
    if _, seen := seenEventIDs[event.ID]; seen {
        continue
    }
    seenEventIDs[event.ID] = struct{}{}
    switch event := event.AsAny().(type) {
    case anthropic.BetaManagedAgentsAgentMessageEvent:
        for _, block := range event.Content {
            fmt.Print(block.Text)
        }
    case anthropic.BetaManagedAgentsSessionStatusIdleEvent:
        if event.StopReason.Type != "requires_action" { // requires_action: keep streaming; answer each call at its own event, as under Stream Events
            break tail
        }
    case anthropic.BetaManagedAgentsSessionStatusTerminatedEvent:
        break tail
    }
}
if err := stream.Err(); err != nil {
    panic(err)
}
```
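
The tail loop skips everything in the history, so an `ask` that paused while you were disconnected has to be found separately. A minimal sketch of that scan, assuming you first map SDK events into the hypothetical `pastEvent` struct, whose `Answers` field holds the tool-use ID that a confirmation or result refers to:

```go
package main

import "fmt"

// pastEvent (hypothetical) is a simplified view of one history entry.
type pastEvent struct {
    ID      string
    Ask     bool   // the event's evaluated permission was "ask"
    Answers string // tool-use ID this confirmation or result refers to, if any
}

// unansweredAsks returns, in history order, the IDs of "ask" events
// that no confirmation or result refers to.
func unansweredAsks(history []pastEvent) []string {
    answered := map[string]struct{}{}
    for _, e := range history {
        if e.Answers != "" {
            answered[e.Answers] = struct{}{}
        }
    }
    var pending []string
    for _, e := range history {
        if _, ok := answered[e.ID]; e.Ask && !ok {
            pending = append(pending, e.ID)
        }
    }
    return pending
}

func main() {
    history := []pastEvent{
        {ID: "e1", Ask: true},
        {ID: "e2", Answers: "e1"},
        {ID: "e3", Ask: true},
    }
    fmt.Println(unansweredAsks(history)) // [e3]
}
```

Send a confirmation for each returned ID before entering the tail loop.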

---

## Run Custom Tools with the Session Tool Runner

The session tool runner executes allowed custom tool calls for you, sends their results, and reconnects on its own. It doesn't send confirmations or show you the agent's messages, so run it alongside your own event loop. In this example that loop is `followSession`, which you write based on Stream Events above. `followSession` sends the `user.message` and must keep reconnecting until the turn is over (`shared/managed-agents-client-patterns.md` Pattern 1), because the runner stops as soon as `followSession` returns. Keep its `ask` branch, but leave tool execution to the runner.

Use the latest SDK: an older runner can run a denied call. For the runner's limits, and for when to write the loop yourself, see `shared/managed-agents-tools.md` -> Custom Tools.

```go
runCtx, stop := context.WithCancel(ctx)
go func() {
    defer stop()
    followSession(runCtx)
}()

runner := client.Beta.Sessions.Events.NewToolRunner(runCtx, session.ID, anthropic.SessionToolRunnerOptions{
    Tools:   []anthropic.BetaTool{runTests},  // from toolrunner.NewBetaToolFromJSONSchema, named as on the agent
    MaxIdle: anthropic.Ptr(time.Duration(0)), // no idle timeout
})
defer runner.Close()
for _, err := range runner.All() {
    if err != nil && !errors.Is(err, anthropic.ErrSessionTerminated) {
        panic(err)
    }
}
```
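
The reconnect part of `followSession` might be shaped like this sketch. `followUntilDone` and its `streamOnce` callback are hypothetical: `streamOnce` is assumed to run one open-list-tail pass and report whether the turn is over. The fixed backoff is also an assumption:

```go
package main

import (
    "context"
    "fmt"
    "time"
)

// followUntilDone (hypothetical) repeats streamOnce until it reports the turn
// is over, waiting backoff between attempts and stopping if ctx is canceled.
func followUntilDone(ctx context.Context, backoff time.Duration, streamOnce func(context.Context) (bool, error)) error {
    for {
        done, err := streamOnce(ctx)
        if done {
            return nil
        }
        if err != nil {
            fmt.Println("stream dropped, reconnecting:", err)
        }
        select {
        case <-ctx.Done():
            return ctx.Err()
        case <-time.After(backoff):
        }
    }
}

func main() {
    attempts := 0
    // Fake pass: drops twice, then sees the end of the turn.
    err := followUntilDone(context.Background(), time.Millisecond, func(context.Context) (bool, error) {
        attempts++
        if attempts < 3 {
            return false, fmt.Errorf("connection reset")
        }
        return true, nil
    })
    fmt.Println(attempts, err) // 3 <nil>
}
```

Send the `user.message` only on the first pass, after the stream is open; resending it on every reconnect would duplicate the request.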

---

## Provide Custom Tool Result

Check the event's `evaluated_permission` first: confirm an `ask` before running the tool, and never run or answer a `deny` (`shared/managed-agents-tools.md` -> Custom Tools).

```go
_, err = client.Beta.Sessions.Events.Send(ctx, session.ID, anthropic.BetaSessionEventSendParams{
    Events: []anthropic.BetaManagedAgentsEventParamsUnion{{
        OfUserCustomToolResult: &anthropic.BetaManagedAgentsUserCustomToolResultEventParams{
            CustomToolUseID: "sevt_abc123", // ID of the agent.custom_tool_use event
            Content: []anthropic.BetaManagedAgentsUserCustomToolResultEventParamsContentUnion{{
                OfText: &anthropic.BetaManagedAgentsTextBlockParam{Text: "All 42 tests passed."},
            }},
        },
    }},
})
if err != nil {
    panic(err)
}
```
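
The permission check can be isolated in one function so no code path runs a tool without passing through it. A minimal sketch; `gateCustomTool` and its callbacks are hypothetical, and the `allow` value is an assumption (`ask` and `deny` are the `evaluated_permission` values named above), so confirm the full set against the SDK constants:

```go
package main

import "fmt"

// gateCustomTool (hypothetical) decides whether to run a custom tool.
// confirm sends the tool confirmation; run executes the tool and sends its result.
func gateCustomTool(permission string, approve func() bool, confirm func(allow bool) error, run func() error) error {
    switch permission {
    case "deny":
        return nil // never run and never answer
    case "ask":
        allow := approve()
        if err := confirm(allow); err != nil {
            return err
        }
        if !allow {
            return nil
        }
        return run()
    case "allow": // assumed value
        return run()
    default:
        return fmt.Errorf("unknown permission %q: not running the tool", permission)
    }
}

func main() {
    for _, permission := range []string{"allow", "ask", "deny"} {
        ran := false
        err := gateCustomTool(permission,
            func() bool { return false }, // unattended: deny
            func(bool) error { return nil },
            func() error { ran = true; return nil },
        )
        fmt.Println(permission, ran, err)
    }
}
```

Unknown values return an error instead of running the tool, so the gate fails closed.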

---

## Poll Events

```go
// Auto-paginating iterator
iter := client.Beta.Sessions.Events.ListAutoPaging(ctx, session.ID, anthropic.BetaSessionEventListParams{})
for iter.Next() {
    event := iter.Current()
    fmt.Printf("%s: %s\n", event.Type, event.ID)
}
if err := iter.Err(); err != nil {
    panic(err)
}
```

---

## Live Previews and Webhooks

- **Live previews** (`shared/managed-agents-events.md`): the SDK assembles the deltas. Open the stream with `EventDeltas: []anthropic.BetaManagedAgentsDeltaType{"agent.message"}`, declare `var acc anthropic.BetaManagedAgentsEventAccumulator` and call `acc.Accumulate(event)` on every event. On an `event_delta`, `acc.AgentMessageText(event.EventID)` is the text so far.
- **Webhooks** (`shared/managed-agents-webhooks.md`): `event, err := client.Beta.Webhooks.Unwrap(rawBody, r.Header)` verifies the signature with `ANTHROPIC_WEBHOOK_SIGNING_KEY` and parses the event. Switch on `event.Data.Type`.
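
For webhooks, the handler should pass the unmodified request bytes to the verifier before acting on anything. A minimal sketch with the SDK call abstracted behind a hypothetical `unwrapFunc` (wrap `client.Beta.Webhooks.Unwrap` in real code); `webhookEvent`, the 1 MiB cap, and the status codes are assumptions:

```go
package main

import (
    "errors"
    "fmt"
    "io"
    "net/http"
    "net/http/httptest"
    "strings"
)

// webhookEvent (hypothetical) stands in for the SDK's parsed event.
type webhookEvent struct{ Type string }

// unwrapFunc (hypothetical) verifies the signature and parses the body.
type unwrapFunc func(rawBody []byte, header http.Header) (webhookEvent, error)

// webhookHandler reads the raw body, verifies it, and only then dispatches.
func webhookHandler(unwrap unwrapFunc, handle func(webhookEvent)) http.HandlerFunc {
    return func(w http.ResponseWriter, r *http.Request) {
        rawBody, err := io.ReadAll(http.MaxBytesReader(w, r.Body, 1<<20)) // assumed 1 MiB cap
        if err != nil {
            http.Error(w, "unreadable body", http.StatusBadRequest)
            return
        }
        event, err := unwrap(rawBody, r.Header)
        if err != nil {
            http.Error(w, "verification failed", http.StatusBadRequest)
            return
        }
        handle(event)
        w.WriteHeader(http.StatusNoContent)
    }
}

// fakeUnwrap is a test double that accepts only the body "ok". It checks no signature.
func fakeUnwrap(rawBody []byte, _ http.Header) (webhookEvent, error) {
    if string(rawBody) != "ok" {
        return webhookEvent{}, errors.New("rejected")
    }
    return webhookEvent{Type: "example.event"}, nil
}

// post sends body to h in memory and returns the response status code.
func post(h http.Handler, body string) int {
    rec := httptest.NewRecorder()
    h.ServeHTTP(rec, httptest.NewRequest(http.MethodPost, "/webhook", strings.NewReader(body)))
    return rec.Code
}

func main() {
    h := webhookHandler(fakeUnwrap, func(webhookEvent) {})
    fmt.Println(post(h, "ok"), post(h, "tampered")) // 204 400
}
```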

---

## Upload a File

```go
csvFile, err := os.Open("data.csv")
if err != nil {
    panic(err)
}
defer csvFile.Close()

file, err := client.Beta.Files.Upload(ctx, anthropic.BetaFileUploadParams{
    File: csvFile,
})
if err != nil {
    panic(err)
}
fmt.Printf("File ID: %s\n", file.ID)

// Mount in a session
session, err := client.Beta.Sessions.New(ctx, anthropic.BetaSessionNewParams{
    Agent: anthropic.BetaSessionNewParamsAgentUnion{
        OfString: anthropic.String(agent.ID),
    },
    EnvironmentID: environment.ID,
    AsyncTools: anthropic.BetaManagedAgentsSessionAsyncToolsParamsUnion{
        OfEnabled: &anthropic.BetaManagedAgentsSessionAsyncToolsEnabledParams{},
    },
    Resources: []anthropic.BetaSessionNewParamsResourceUnion{{
        OfFile: &anthropic.BetaManagedAgentsFileResourceParams{
            FileID:    file.ID,
            MountPath: anthropic.String("/data.csv"),
        },
    }},
})
if err != nil {
    panic(err)
}
```

### Add and Manage Resources on an Existing Session

```go
// Attach an additional file to an open session
resource, err := client.Beta.Sessions.Resources.Add(ctx, session.ID, anthropic.BetaSessionResourceAddParams{
    BetaManagedAgentsFileResourceParams: anthropic.BetaManagedAgentsFileResourceParams{
        FileID: file.ID,
    },
})
if err != nil {
    panic(err)
}
fmt.Println(resource.ID) // "sesrsc_01ABC..."

// List resources on the session
listed, err := client.Beta.Sessions.Resources.List(ctx, session.ID, anthropic.BetaSessionResourceListParams{})
if err != nil {
    panic(err)
}
for _, entry := range listed.Data {
    fmt.Println(entry.ID, entry.Type)
}

// Detach a resource
if _, err := client.Beta.Sessions.Resources.Delete(ctx, resource.ID, anthropic.BetaSessionResourceDeleteParams{
    SessionID: session.ID,
}); err != nil {
    panic(err)
}
```

---

## List and Download Session Files

```go
// The agent or the uploader chose each filename, so save by file ID.
outDir := filepath.Join("session_files", session.ID)
if err := os.MkdirAll(outDir, 0o755); err != nil {
    panic(err)
}
files := client.Beta.Files.ListAutoPaging(ctx, anthropic.BetaFileListParams{
    ScopeID: anthropic.String(session.ID),
    Betas:   []anthropic.AnthropicBeta{anthropic.AnthropicBetaManagedAgents2026_04_01},
})
for files.Next() {
    f := files.Current()
    if !f.Downloadable { // Download fails with a 400 on these
        continue
    }
    resp, err := client.Files.Download(ctx, f.ID, anthropic.FileDownloadParams{})
    if err != nil {
        panic(err)
    }
    data, err := io.ReadAll(resp.Body)
    resp.Body.Close()
    if err != nil {
        panic(err)
    }
    if err := os.WriteFile(filepath.Join(outDir, f.ID), data, 0o644); err != nil {
        panic(err)
    }
    fmt.Printf("%s %q\n", f.ID, f.Filename)
}
if err := files.Err(); err != nil {
    panic(err)
}
```

Output files can take a few seconds to be listed after the session goes idle, so retry if one is missing (`shared/managed-agents-environments.md` -> Session outputs).
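
A bounded retry is usually enough for that delay. A minimal sketch, assuming you know the filename you expect; `waitForFile` and its `list` callback (which would wrap the listing loop above and return filenames) are hypothetical, and the attempt count and delay are yours to tune:

```go
package main

import (
    "context"
    "fmt"
    "time"
)

// waitForFile (hypothetical) polls list until name appears, attempts run out,
// list fails, or ctx is canceled.
func waitForFile(ctx context.Context, name string, attempts int, delay time.Duration, list func(context.Context) ([]string, error)) error {
    for i := 0; i < attempts; i++ {
        if i > 0 {
            select {
            case <-ctx.Done():
                return ctx.Err()
            case <-time.After(delay):
            }
        }
        names, err := list(ctx)
        if err != nil {
            return err
        }
        for _, n := range names {
            if n == name {
                return nil
            }
        }
    }
    return fmt.Errorf("%q not listed after %d attempts", name, attempts)
}

func main() {
    calls := 0
    // Fake listing: the placeholder file shows up on the second call.
    err := waitForFile(context.Background(), "report.csv", 5, time.Millisecond, func(context.Context) ([]string, error) {
        calls++
        if calls < 2 {
            return nil, nil
        }
        return []string{"report.csv"}, nil
    })
    fmt.Println(calls, err) // 2 <nil>
}
```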

---

## Session Management

```go
// List environments
environments, err := client.Beta.Environments.List(ctx, anthropic.BetaEnvironmentListParams{})
if err != nil {
    panic(err)
}
for _, e := range environments.Data {
    fmt.Println(e.ID)
}

// Retrieve a specific environment
env, err := client.Beta.Environments.Get(ctx, environment.ID, anthropic.BetaEnvironmentGetParams{})
if err != nil {
    panic(err)
}
fmt.Println(env.ID)

// Archive an environment (read-only, existing sessions continue)
_, err = client.Beta.Environments.Archive(ctx, environment.ID, anthropic.BetaEnvironmentArchiveParams{})
if err != nil {
    panic(err)
}

// Delete an environment (only if no sessions reference it)
_, err = client.Beta.Environments.Delete(ctx, environment.ID, anthropic.BetaEnvironmentDeleteParams{})
if err != nil {
    panic(err)
}

// Delete a session
_, err = client.Beta.Sessions.Delete(ctx, session.ID, anthropic.BetaSessionDeleteParams{})
if err != nil {
    panic(err)
}
```

---

## MCP Server Integration

```go
// Agent declares MCP server (no auth here - auth goes in a vault)
agent, err := client.Beta.Agents.New(ctx, anthropic.BetaAgentNewParams{
    Name: "GitHub Assistant",
    Model: anthropic.BetaManagedAgentsModelConfigParams{
        ID: "claude-opus-5-6",
    },
    MCPServers: []anthropic.BetaManagedAgentsURLMCPServerParams{{
        Name: "github",
        URL:  "https://api.githubcopilot.com/mcp/",
    }},
    Tools: []anthropic.BetaAgentNewParamsToolUnion{
        {
            OfAgentToolset20260401: &anthropic.BetaManagedAgentsAgentToolset20260401Params{
                DefaultConfig: anthropic.BetaManagedAgentsAgentToolsetDefaultConfigParams{
                    PermissionPolicy: anthropic.BetaManagedAgentsAgentToolsetDefaultConfigParamsPermissionPolicyUnion{
                        OfAuto: &anthropic.BetaManagedAgentsAutoPolicyParam{},
                    },
                },
                Configs: []anthropic.BetaManagedAgentsAgentToolConfigParamsUnion{
                    {OfWebFetch: &anthropic.BetaManagedAgentsWebFetchToolConfigParams{Enabled: anthropic.Bool(false)}},
                    {OfWebSearch: &anthropic.BetaManagedAgentsWebSearchToolConfigParams{Enabled: anthropic.Bool(false)}},
                },
            },
        },
        {
            OfMCPToolset: &anthropic.BetaManagedAgentsMCPToolsetParams{
                MCPServerName: "github",
            },
        },
    },
})
if err != nil {
    panic(err)
}

// Session attaches vault(s) containing credentials for those MCP server URLs
session, err := client.Beta.Sessions.New(ctx, anthropic.BetaSessionNewParams{
    Agent: anthropic.BetaSessionNewParamsAgentUnion{
        OfBetaManagedAgentsAgent: &anthropic.BetaManagedAgentsAgentParams{
            ID:      agent.ID,
            Version: anthropic.Int(agent.Version),
        },
    },
    EnvironmentID: environment.ID,
    VaultIDs:      []string{vault.ID}, // vault is created under Vaults below
    AsyncTools: anthropic.BetaManagedAgentsSessionAsyncToolsParamsUnion{
        OfEnabled: &anthropic.BetaManagedAgentsSessionAsyncToolsEnabledParams{},
    },
})
if err != nil {
    panic(err)
}
```

See `shared/managed-agents-tools.md` § Vaults for creating vaults and adding credentials.

---

## Vaults

```go
// Create a vault
vault, err := client.Beta.Vaults.New(ctx, anthropic.BetaVaultNewParams{
    DisplayName: "Alice",
    Metadata:    map[string]string{"external_user_id": "usr_abc123"},
})
if err != nil {
    panic(err)
}

// Add an OAuth credential
credential, err := client.Beta.Vaults.Credentials.New(ctx, vault.ID, anthropic.BetaVaultCredentialNewParams{
    DisplayName: anthropic.String("Alice's Slack"),
    Auth: anthropic.BetaVaultCredentialNewParamsAuthUnion{
        OfMCPOAuth: &anthropic.BetaManagedAgentsMCPOAuthCreateParams{
            MCPServerURL: "https://mcp.slack.com/mcp",
            AccessToken:  "xoxp-...",
            ExpiresAt:    anthropic.Time(time.Date(2026, time.April, 15, 0, 0, 0, 0, time.UTC)),
            Refresh: anthropic.BetaManagedAgentsMCPOAuthRefreshParams{
                TokenEndpoint: "https://slack.com/api/oauth.v2.access",
                ClientID:      "1234567890.0987654321",
                Scope:         anthropic.String("channels:read chat:write"),
                RefreshToken:  "xoxe-1-...",
                TokenEndpointAuth: anthropic.BetaManagedAgentsMCPOAuthRefreshParamsTokenEndpointAuthUnion{
                    OfClientSecretPost: &anthropic.BetaManagedAgentsTokenEndpointAuthPostParam{
                        ClientSecret: "abc123...",
                    },
                },
            },
        },
    },
})
if err != nil {
    panic(err)
}

// Rotate the credential (e.g., after a token refresh)
_, err = client.Beta.Vaults.Credentials.Update(ctx, credential.ID, anthropic.BetaVaultCredentialUpdateParams{
    VaultID: vault.ID,
    Auth: anthropic.BetaVaultCredentialUpdateParamsAuthUnion{
        OfMCPOAuth: &anthropic.BetaManagedAgentsMCPOAuthUpdateParams{
            AccessToken: anthropic.String("xoxp-new-..."),
            ExpiresAt:   anthropic.Time(time.Date(2026, time.May, 15, 0, 0, 0, 0, time.UTC)),
            Refresh: anthropic.BetaManagedAgentsMCPOAuthRefreshUpdateParams{
                RefreshToken: anthropic.String("xoxe-1-new-..."),
            },
        },
    },
})
if err != nil {
    panic(err)
}

// Archive a vault
_, err = client.Beta.Vaults.Archive(ctx, vault.ID, anthropic.BetaVaultArchiveParams{})
if err != nil {
    panic(err)
}
```

---

## GitHub Repository Integration

Mount a GitHub repository as a session resource. The repository's token goes on the resource; the GitHub MCP credential lives in a vault:

```go
session, err := client.Beta.Sessions.New(ctx, anthropic.BetaSessionNewParams{
    Agent:         anthropic.BetaSessionNewParamsAgentUnion{OfString: anthropic.String(agent.ID)},
    EnvironmentID: environment.ID,
    VaultIDs:      []string{vault.ID},
    AsyncTools: anthropic.BetaManagedAgentsSessionAsyncToolsParamsUnion{
        OfEnabled: &anthropic.BetaManagedAgentsSessionAsyncToolsEnabledParams{},
    },
    Resources: []anthropic.BetaSessionNewParamsResourceUnion{
        {
            OfGitHubRepository: &anthropic.BetaManagedAgentsGitHubRepositoryResourceParams{
                URL:                "https://github.com/org/repo",
                MountPath:          anthropic.String("/workspace/repo"),
                AuthorizationToken: "ghp_your_github_token",
            },
        },
    },
})
if err != nil {
    panic(err)
}
```

To mount multiple repositories on the same session, give each its own `MountPath` and pass the slice as `Resources`:

```go
resources := []anthropic.BetaSessionNewParamsResourceUnion{
    {
        OfGitHubRepository: &anthropic.BetaManagedAgentsGitHubRepositoryResourceParams{
            URL:                "https://github.com/org/frontend",
            MountPath:          anthropic.String("/workspace/frontend"),
            AuthorizationToken: "ghp_your_github_token",
        },
    },
    {
        OfGitHubRepository: &anthropic.BetaManagedAgentsGitHubRepositoryResourceParams{
            URL:                "https://github.com/org/backend",
            MountPath:          anthropic.String("/workspace/backend"),
            AuthorizationToken: "ghp_your_github_token",
        },
    },
}
```

Rotating a repository's authorization token:

```go
listed, err := client.Beta.Sessions.Resources.List(ctx, session.ID, anthropic.BetaSessionResourceListParams{})
if err != nil {
    panic(err)
}
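if len(listed.Data) == 0 {
    panic("session has no resources")
}
repoResourceID := listed.Data[0].ID // assumes the repository is the first resource listed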

_, err = client.Beta.Sessions.Resources.Update(ctx, repoResourceID, anthropic.BetaSessionResourceUpdateParams{
    SessionID:          session.ID,
    AuthorizationToken: "ghp_your_new_github_token",
})
if err != nil {
    panic(err)
}
```
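
Taking `listed.Data[0]` only works when the repository is the first resource. If the session also has files attached, selecting by type is safer. A minimal sketch; `sessionResource` and `firstOfType` are hypothetical, and the type strings are assumptions, so print `entry.Type` from a real listing to confirm them:

```go
package main

import "fmt"

// sessionResource (hypothetical) mirrors the ID and Type of a listed resource.
type sessionResource struct {
    ID   string
    Type string
}

// firstOfType returns the ID of the first resource whose Type matches want.
func firstOfType(resources []sessionResource, want string) (string, error) {
    for _, r := range resources {
        if r.Type == want {
            return r.ID, nil
        }
    }
    return "", fmt.Errorf("no %s resource on this session", want)
}

func main() {
    // Placeholder IDs; "file" and "github_repository" are assumed type strings.
    listed := []sessionResource{
        {ID: "res-1", Type: "file"},
        {ID: "res-2", Type: "github_repository"},
    }
    id, err := firstOfType(listed, "github_repository")
    fmt.Println(id, err) // res-2 <nil>
}
```

With several repositories mounted, type alone is ambiguous; record each repository's resource ID instead.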
