# Claude API - Java

> **Note:** The Java SDK supports the Claude API and beta tool use with annotated classes. The Agent SDK is not yet available for Java.

## Package Reference

Types are organized by package. If a class you need isn't shown in an example below, locate it via this table first - don't block on fetching SDK source over the network.

| `import` prefix | Contains |
|---|---|
| `com.anthropic.client` / `com.anthropic.client.okhttp` | `AnthropicClient`, `AnthropicOkHttpClient` |
| `com.anthropic.models.messages` | non-beta request/response types - `MessageCreateParams`, `Model`, `Message`, `TextBlockParam`, `ContentBlockParam`, `ToolUseBlockParam`, `ToolResultBlockParam`, `CacheControlEphemeral`, `Tool*` (e.g. `ToolBash20250124`, `ToolTextEditor20250728`), `StopReason`, `StructuredMessage*` |
| `com.anthropic.models.messages.batches` | Batch API - `BatchCreateParams`, `MessageBatch`, `BatchResultsParams`, `MessageBatchIndividualResponse` (see `batches.md`) |
| `com.anthropic.models.beta` | `AnthropicBeta` (beta-flag constants) |
| `com.anthropic.models.beta.messages` | beta-endpoint types - `MessageCreateParams`, `BetaMessage`, `BetaStopReason`, `BetaContextManagementConfig`, `BetaMcpToolset`, `BetaRequestMcpServerUrlDefinition`, `BetaTool*` |
| `com.anthropic.core` | `JsonValue`, `JsonField`, `JsonSchemaLocalValidation`, `com.anthropic.core.http.StreamResponse` |
| `com.anthropic.errors` | typed exceptions - `AnthropicServiceException`, `RateLimitException`, `NotFoundException`, etc. (see `shared/error-codes.md`) |

`client.messages()` uses `com.anthropic.models.messages.*`; `client.beta().messages()` uses `com.anthropic.models.beta.messages.*`. Both packages define a `MessageCreateParams` - import the one matching the client path you call.

### Key types per feature

Write code from this table instead of inspecting jars with `javap`. The Endpoint column tells you whether to call `client.messages()` (non-beta) or `client.beta().messages()` (beta).

| Feature | Endpoint | Key Java types / builder calls |
|---|---|---|
| User profiles | non-beta | `client.userProfiles().create(...)` / `.retrieve(id)` / `.list()`. Pass the returned profile id with `.userProfileId(id)` on `MessageCreateParams`. |
| Agent Skills | non-beta | `ContainerParams`, `SkillParams`, `CodeExecutionTool20260521`. Download the output via `client.files().download(fileId)`. |
| Cache diagnostics | non-beta | `.diagnostics(DiagnosticsParam.builder().previousMessageId((String) null).build())` on the first turn (without the cast the call is ambiguous), then `.previousMessageId(previous.id())`. Mark the cached block with `CacheControlEphemeral` |
| Context editing | beta | `.contextManagement(BetaContextManagementConfig.builder()...)`. The edit strategy is a `BetaClearToolUses20250919Edit` (or `BetaClearThinking20251015Edit`); its trigger is a `BetaInputTokensTrigger` built separately and passed to the edit's builder - there is no direct `.inputTokensTrigger(N)` shortcut on the edit builder. `javap` the edit and trigger classes for the exact setter names. |
| Generated files | non-beta | `block.bashCodeExecutionToolResult()`, then `r.content().bashCodeExecutionResultBlock()`, then `.content()`, each with `.fileId()`. Also check `block.codeExecutionToolResult()`; sample in `tool-use.md` |
| MCP connector | beta | `.addMcpServer(...)` plus `.addTool(BetaMcpToolset.builder().mcpServerName(...).build())`; sample in `tool-use.md` |
| Memory tool | non-beta | `.addTool(MemoryTool20250818.builder().build())` from `com.anthropic.models.messages` |
| Programmatic tool calling | non-beta | `CodeExecutionTool20260120`, `Tool`, `ContentBlockParam`. On the tool: `.addAllowedCaller(Tool.AllowedCaller.CODE_EXECUTION_20260120)`. On the next request: `.container(response.container().get().id())` |
| Reading tool input | non-beta | `ToolUseBlock` and `ServerToolUseBlock` have no `.input()`: use `._input().convert(Map.class)`, or `.convert(MyInput.class)` where `MyInput` is a record or has `@JsonProperty` on its fields. Beta `BetaToolUseBlock` has `.input(MyInput.class)` |
| Strict tool use | non-beta | `Tool`, `Tool.InputSchema` |
| Task budgets | beta | `.outputConfig(BetaOutputConfig.builder().taskBudget(BetaTokenTaskBudget.builder()...))` |
| Tool search | non-beta | `.addTool(ToolSearchToolRegex20251119.builder().type(ToolSearchToolRegex20251119.Type.TOOL_SEARCH_TOOL_REGEX_20251119).build())` from `com.anthropic.models.messages` |
| Web search | non-beta | `WebSearchTool20260318` from `com.anthropic.models.messages` - a variant with dynamic filtering (Claude 4.6 and later models, Fable and Mythos included). For older models, Vertex, or Foundry deployments hosted on Azure, use `WebSearchTool20250305` |
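
The `(String) null` cast in the cache diagnostics row follows from Java overload resolution. This minimal sketch uses a hypothetical stand-in class rather than the SDK, with two overloads of its own to show the ambiguity:

```java
import java.util.Optional;

// Hypothetical stand-in, not an SDK class.
final class NullOverloadSketch {
    static String previousMessageId(String id) {
        return "String overload: " + id;
    }

    static String previousMessageId(Optional<String> id) {
        return "Optional overload: " + id.orElse(null);
    }

    public static void main(String[] args) {
        // previousMessageId(null) would not compile: null fits both overloads
        // and neither parameter type is more specific than the other.
        System.out.println(previousMessageId((String) null));  // String overload: null
        System.out.println(previousMessageId("msg_example"));  // String overload: msg_example
    }
}
```

On later turns the argument already has a static type, so no cast is needed.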

### Discovering type and member names

If a class or builder method you need isn't in the tables above, `jar tf <anthropic-java-core jar> | grep -i <term>` or `javap -classpath <jar> com.anthropic.models....` is fast enough to locate names. **Do not compile and run a separate reflection program** to enumerate members - the first build is slow enough to be backgrounded in many environments, trapping you in a polling loop. Write the script with the names you found and let the compiler error (`cannot find symbol`) point at any wrong member.

## Installation

Maven:

```xml
<dependency>
    <groupId>com.anthropic</groupId>
    <artifactId>anthropic-java</artifactId>
    <version>3.24.0</version>
</dependency>
```

Gradle:

```groovy
implementation("com.anthropic:anthropic-java:3.24.0")
```

For a cloud platform, add the matching artifact beside `anthropic-java`, at the same version:

- `anthropic-java-vertex`
- `anthropic-java-bedrock`
- `anthropic-java-foundry`
- `anthropic-java-aws` for Claude Platform on AWS
- `anthropic-java-google-cloud` (beta) for Claude Models on Google Cloud (Anthropic managed)

`GoogleCredentials` is in `com.google.auth.oauth2`.
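
For example, a Gradle setup for Vertex might look like this sketch, assuming the platform artifact shares the `com.anthropic` group id:

```groovy
implementation("com.anthropic:anthropic-java:3.24.0")
// Assumption: same group id as the core artifact; keep both versions identical
implementation("com.anthropic:anthropic-java-vertex:3.24.0")
```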

## Client Initialization

```java
import com.anthropic.client.AnthropicClient;
import com.anthropic.client.okhttp.AnthropicOkHttpClient;

// Default - resolves credentials from the environment:
// ANTHROPIC_API_KEY, or ANTHROPIC_AUTH_TOKEN, or an `ant auth login` profile.
// Prefer this for local dev; don't hardcode a key.
AnthropicClient client = AnthropicOkHttpClient.fromEnv();

// Explicit API key (only when you must inject a specific key)
AnthropicClient client = AnthropicOkHttpClient.builder()
    .apiKey("your-api-key")
    .build();

// Key not scoped to one workspace
AnthropicClient client = AnthropicOkHttpClient.builder()
    .fromEnv()
    .putHeader("anthropic-workspace-id", "wrkspc_...")
    .build();
```
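
When you must inject a specific key, one way to avoid hardcoding it is to read it from your own environment variable and fail fast if it is missing. A minimal sketch; the `RequiredEnv` helper and the `MY_APP_CLAUDE_KEY` variable name are hypothetical:

```java
import java.util.Map;

// Hypothetical helper, not part of the SDK.
final class RequiredEnv {
    /** Returns the named value, or throws if it is absent or blank. */
    static String require(Map<String, String> env, String name) {
        String value = env.get(name);
        if (value == null || value.trim().isEmpty()) {
            throw new IllegalStateException("Missing environment variable: " + name);
        }
        return value;
    }

    public static void main(String[] args) {
        // A fixed map stands in for System.getenv(); the variable name is hypothetical.
        Map<String, String> env = Map.of("MY_APP_CLAUDE_KEY", "placeholder");
        System.out.println(require(env, "MY_APP_CLAUDE_KEY"));  // placeholder
    }
}
```

In application code, pass `RequiredEnv.require(System.getenv(), "MY_APP_CLAUDE_KEY")` to `.apiKey(...)`.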

---

## Basic Message Request

```java
import com.anthropic.models.messages.MessageCreateParams;
import com.anthropic.models.messages.Message;

MessageCreateParams params = MessageCreateParams.builder()
    .model("claude-opus-5-6")  // .model(String) overload - works for every model id; typed Model.* constants lag model launches
    .maxTokens(16000L)
    .addUserMessage("What is the capital of France?")
    .build();

Message response = client.messages().create(params);
response.content().stream()
    .flatMap(block -> block.text().stream())
    .forEach(textBlock -> System.out.println(textBlock.text()));
```

---

## Thinking

**Adaptive thinking is the recommended mode for Claude 4.6+ models.** Claude decides dynamically when and how much to think. The builder has a direct `.thinking(ThinkingConfigAdaptive)` overload - no manual union wrapping.

> **Fable / Mythos 5/5.1/5.2, Opus 4.6+, and Sonnet 4.6+:** Use adaptive thinking (below). `ThinkingConfigEnabled.builder().budgetTokens(N)` is removed on Fable / Mythos 5/5.1/5.2, Opus 4.7+, and Sonnet 5+ (400 if sent), and deprecated on Opus 4.6 and Sonnet 4.6.
>
> **Claude Opus 5.6, Claude Sonnet 5.6, Claude Opus 5.5:** Thinking is always on - omit `.thinking(...)` (or send `ThinkingConfigAdaptive`, which is equivalent). `ThinkingConfigDisabled` returns a 400 at every effort level, as does a thinking budget. Control depth with `.outputConfig(OutputConfig.builder().effort(...))` instead - the default is `medium` on these models, whereas Claude Opus 5 defaults to `high`.
>
> **Claude Opus 5:** Thinking is on by default - omitting `.thinking(...)` runs adaptive (`ThinkingConfigAdaptive` is equivalent), unlike Opus 4.8/4.7, where omitting it meant no thinking. `ThinkingConfigDisabled` is accepted only at effort `HIGH` or lower; pairing it with `XHIGH`/`MAX` returns a 400.
>
> **Older models:** Use `.thinking(ThinkingConfigEnabled.builder().budgetTokens(N).build())` (the budget must be at least 1024 and less than `maxTokens`).

```java
import com.anthropic.models.messages.ContentBlock;
import com.anthropic.models.messages.MessageCreateParams;
import com.anthropic.models.messages.ThinkingConfigAdaptive;

MessageCreateParams params = MessageCreateParams.builder()
    .model("claude-opus-5-6")
    .maxTokens(16000L)
    // display opt-in: default is omitted (empty thinking text) on Fable 5/5.1/5.2, Mythos 5/5.1/5.2, Opus 4.7+, and Sonnet 5+
    .thinking(ThinkingConfigAdaptive.builder().display(ThinkingConfigAdaptive.Display.SUMMARIZED).build())
    .addUserMessage("What is 27 * 453?")
    .build();

for (ContentBlock block : client.messages().create(params).content()) {
    block.thinking().ifPresent(t -> System.out.println("[thinking] " + t.thinking()));
    block.text().ifPresent(t -> System.out.println(t.text()));
}
```

`ContentBlock` narrowing: `.thinking()` / `.text()` return `Optional<T>` - use `.ifPresent(...)`, or `.flatMap(block -> block.text().stream())` on a stream of blocks. Alternative: `isThinking()` / `asThinking()` check-and-unwrap pairs (`asThinking()` throws on the wrong variant).
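
For older models that still take `budgetTokens(N)`, the two bounds (at least 1024, below `maxTokens`) can be enforced before the request is built. A minimal sketch; `ThinkingBudget` is a hypothetical helper, and clamping instead of rejecting is a design assumption:

```java
// Hypothetical helper, not part of the SDK.
final class ThinkingBudget {
    static final long MIN_BUDGET = 1024L;

    /** Clamps a requested budget into the range [1024, maxTokens - 1]. */
    static long clamp(long requested, long maxTokens) {
        long ceiling = maxTokens - 1;  // budget must be strictly below maxTokens
        if (ceiling < MIN_BUDGET) {
            throw new IllegalArgumentException("maxTokens must exceed " + MIN_BUDGET);
        }
        return Math.max(MIN_BUDGET, Math.min(requested, ceiling));
    }

    public static void main(String[] args) {
        System.out.println(clamp(8000L, 16000L));   // 8000
        System.out.println(clamp(500L, 16000L));    // 1024
        System.out.println(clamp(20000L, 16000L));  // 15999
    }
}
```

A budget that lands on the ceiling may leave almost no room for the answer, so raising `maxTokens` is usually the better fix in that case.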

---

## Effort Parameter

Effort is nested inside `OutputConfig` - there is NO `.effort()` directly on `MessageCreateParams.Builder`.

```java
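import com.anthropic.models.messages.MessageCreateParams;
import com.anthropic.models.messages.OutputConfig;

MessageCreateParams params = MessageCreateParams.builder()
    .model("claude-opus-5-6")
    .maxTokens(16000L)
    .outputConfig(OutputConfig.builder().effort(OutputConfig.Effort.HIGH).build())  // or LOW, MEDIUM, XHIGH, MAX
    .addUserMessage("Hello")
    .build();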
```

Combine with `.thinking(ThinkingConfigAdaptive.builder().build())` to trade cost against response quality.
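
Effort also decides whether `ThinkingConfigDisabled` is accepted (see Thinking). Those rules can be sketched as a local pre-check; both enums are hypothetical stand-ins rather than SDK types, and only the model groups named in that section are covered:

```java
// Hypothetical pre-check, not part of the SDK.
final class DisabledThinkingRule {
    // Declared from lowest to highest so compareTo reflects effort order.
    enum Effort { LOW, MEDIUM, HIGH, XHIGH, MAX }

    // ALWAYS_ON stands for Claude Opus 5.6, Claude Sonnet 5.6, and Claude Opus 5.5.
    enum ModelGroup { ALWAYS_ON, OPUS_5 }

    /** Returns true when disabling thinking should not trigger a 400. */
    static boolean canDisable(ModelGroup group, Effort effort) {
        if (group == ModelGroup.ALWAYS_ON) {
            return false;  // rejected at every effort level
        }
        return effort.compareTo(Effort.HIGH) <= 0;  // Opus 5: HIGH or lower only
    }

    public static void main(String[] args) {
        System.out.println(canDisable(ModelGroup.OPUS_5, Effort.HIGH));    // true
        System.out.println(canDisable(ModelGroup.OPUS_5, Effort.XHIGH));   // false
        System.out.println(canDisable(ModelGroup.ALWAYS_ON, Effort.LOW));  // false
    }
}
```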

---

## Prompt Caching

Pass the system prompt as a list of `TextBlockParam` blocks marked with `CacheControlEphemeral`. Use `.systemOfTextBlockParams(...)` - the plain `.system(String)` overload can't carry cache control. For placement patterns and the silent-invalidator audit checklist, see `shared/prompt-caching.md`.

```java
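import com.anthropic.models.messages.CacheControlEphemeral;
import com.anthropic.models.messages.MessageCreateParams;
import com.anthropic.models.messages.TextBlockParam;
import java.util.List;

MessageCreateParams params = MessageCreateParams.builder()
    .model("claude-opus-5-6")
    .maxTokens(16000L)
    .systemOfTextBlockParams(List.of(
        TextBlockParam.builder()
            .text(longSystemPrompt)  // your system prompt String
            .cacheControl(CacheControlEphemeral.builder()
                .ttl(CacheControlEphemeral.Ttl.TTL_1H)  // optional; also TTL_5M
                .build())
            .build()))
    .addUserMessage("Hello")
    .build();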
```

`.cacheControl(CacheControlEphemeral)` is also available at the top level of `MessageCreateParams.Builder` and on `Tool.builder()`.

Verify caching via `response.usage()`: `cacheCreationInputTokens()` counts tokens written to the cache, and `cacheReadInputTokens()` counts tokens served from it (a hit).
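
One way to turn those counters into a single number to log is the share of the prompt that was read from cache. A minimal sketch; `CacheStats` is a hypothetical helper, and it assumes the plain input token count excludes cached tokens, so the three counters sum to the full prompt:

```java
// Hypothetical helper, not part of the SDK.
final class CacheStats {
    /** Fraction of prompt tokens read from cache, between 0.0 and 1.0. */
    static double readRatio(long uncachedInput, long cacheCreation, long cacheRead) {
        // Assumption: the three counters do not overlap.
        long total = uncachedInput + cacheCreation + cacheRead;
        return total == 0 ? 0.0 : (double) cacheRead / total;
    }

    public static void main(String[] args) {
        // Illustrative counts only.
        System.out.println(readRatio(50L, 950L, 0L));  // 0.0 (prefix written)
        System.out.println(readRatio(50L, 0L, 950L));  // 0.95 (prefix reused)
    }
}
```

If the usage accessors return `Optional<Long>` in your SDK version, unwrap them with `.orElse(0L)` first. A ratio that stays at zero across repeated requests suggests the cached prefix is changing between calls.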

---

## Token Counting

```java
import com.anthropic.models.messages.MessageCountTokensParams;

long tokens = client.messages().countTokens(
    MessageCountTokensParams.builder()
        .model("claude-opus-5-6")
        .addUserMessage("Hello")
        .build()
).inputTokens();
```
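
The count can drive a pre-flight check before the real request. A minimal sketch, assuming the prompt plus `maxTokens` should fit within the model's context window; the `ContextCheck` helper is hypothetical, and the window size is the 1M-token context window of `claude-opus-5-6`, so look up the limit if you use another model:

```java
// Hypothetical helper, not part of the SDK.
final class ContextCheck {
    /** True when the prompt plus the reserved output fits in the window. */
    static boolean fits(long inputTokens, long maxTokens, long contextWindow) {
        return inputTokens + maxTokens <= contextWindow;
    }

    public static void main(String[] args) {
        long window = 1_000_000L;  // claude-opus-5-6 context window: 1M tokens
        System.out.println(fits(950_000L, 16_000L, window));  // true
        System.out.println(fits(990_000L, 16_000L, window));  // false
    }
}
```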

---

## PDF / Document Input

The `DocumentBlockParam` builder has shortcuts for setting the source. Wrap the block in `ContentBlockParam.ofDocument()` and pass it via `.addUserMessageOfContentBlockParams()`.

```java
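import com.anthropic.models.messages.Base64PdfSource;
import com.anthropic.models.messages.ContentBlockParam;
import com.anthropic.models.messages.DocumentBlockParam;
import com.anthropic.models.messages.TextBlockParam;
import com.anthropic.models.messages.UrlPdfSource;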

DocumentBlockParam doc = DocumentBlockParam.builder()
    .source(Base64PdfSource.builder().data(base64String).build())
    // or .source(UrlPdfSource.builder().url("https://...").build())
    .title("My Document")        // optional
    .build();
```
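
The `base64String` value can be produced with the standard library alone. A minimal sketch, assuming the PDF is a local file small enough to load into memory; `PdfEncoder` is a hypothetical helper:

```java
import java.io.IOException;
import java.nio.file.Files;
import java.nio.file.Path;
import java.nio.file.Paths;
import java.util.Base64;

// Hypothetical helper, not part of the SDK.
final class PdfEncoder {
    /** Reads the whole file into memory and returns it as one Base64 string. */
    static String toBase64(Path pdf) throws IOException {
        return Base64.getEncoder().encodeToString(Files.readAllBytes(pdf));
    }

    public static void main(String[] args) throws IOException {
        // Prints the encoded length of each path given on the command line.
        for (String arg : args) {
            System.out.println(arg + ": " + toBase64(Paths.get(arg)).length());
        }
    }
}
```

`Base64.getEncoder()` emits no line breaks, unlike `Base64.getMimeEncoder()`, so the result stays a single unbroken string.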

For **Files API** document references, see `files-api.md`: `DocumentBlockParam.builder().fileSource(id).build()`.

```java
import java.util.List;

// Chain on MessageCreateParams.builder()
.addUserMessageOfContentBlockParams(List.of(
    ContentBlockParam.ofDocument(doc),
    ContentBlockParam.ofText(TextBlockParam.builder().text("Summarize this").build())))
```

---

## Stop Details

When `stopReason()` equals `Optional.of(StopReason.REFUSAL)`, the response includes structured `stopDetails()`:

```java
response.stopDetails().ifPresent(details -> {
    details.category().ifPresent(category -> System.out.println("Category: " + category));
    details.explanation().ifPresent(explanation -> System.out.println("Explanation: " + explanation));
});
```

**Refusal fallbacks (Claude Fable 5.2) - opt in by default.** Fallbacks are opt-in: without them a refused request simply stops. New `claude-fable-5-2` code should include the server-side `fallbacks` parameter (beta header `server-side-fallback-2026-07-01`, on the beta messages call) by default.

- On the beta `MessageCreateParams.builder()`, call `.fallbacksDefault()` and `.addBeta(AnthropicBeta.SERVER_SIDE_FALLBACK_2026_07_01)`.
- To name the models yourself, use `.fallbacksOfFallbackParams(List.of(BetaFallbackParam.builder().model(Model.CLAUDE_OPUS_4_8).build()))`.
- On that builder, the content-block call is `.addUserMessageOfContentBlockParams(...)`, not `addUserMessageOfBetaContentBlockParams`, and takes `BetaContentBlockParam` items, such as `BetaContentBlockParam.ofImage(BetaImageBlockParam.builder()...build())`.
- For the client-side `BetaRefusalFallbackInterceptor` (providers without server-side support), see `anthropic-java-example/src/main/java/com/anthropic/example/FallbacksExample.java` in the Java SDK repo (`shared/live-sources.md`).

Full semantics: `shared/model-migration.md` -> Migrating to Claude Fable 5.1 -> `refusal` stop reason.

---

## Error Type

`AnthropicServiceException` exposes `.errorType()` returning `Optional<ErrorType>` for programmatic error classification:

```java
import com.anthropic.errors.AnthropicServiceException;

try {
    client.messages().create(params);
} catch (AnthropicServiceException e) {
    e.errorType().ifPresent(type ->
        System.out.println("Error type: " + type)  // RATE_LIMIT_ERROR, OVERLOADED_ERROR, etc.
    );
}
```
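
One common use of this classification is retrying only transient failures. A minimal exponential-backoff sketch with no jitter; `RetrySketch` is a hypothetical helper, and it assumes the exceptions involved are unchecked:

```java
import java.util.concurrent.atomic.AtomicInteger;
import java.util.function.Predicate;
import java.util.function.Supplier;

// Hypothetical helper, not part of the SDK.
final class RetrySketch {
    /** Runs call, retrying while retryable accepts the failure and attempts remain. */
    static <T> T withRetry(Supplier<T> call, Predicate<RuntimeException> retryable,
                           int maxAttempts, long baseDelayMs) throws InterruptedException {
        for (int attempt = 1; ; attempt++) {
            try {
                return call.get();
            } catch (RuntimeException e) {
                if (attempt >= maxAttempts || !retryable.test(e)) {
                    throw e;  // out of attempts, or a permanent error
                }
                Thread.sleep(baseDelayMs << (attempt - 1));  // delay doubles each retry
            }
        }
    }

    public static void main(String[] args) throws InterruptedException {
        AtomicInteger calls = new AtomicInteger();
        // A fake call that fails twice and then succeeds.
        String result = withRetry(() -> {
            if (calls.incrementAndGet() < 3) {
                throw new IllegalStateException("transient");
            }
            return "ok";
        }, e -> e instanceof IllegalStateException, 5, 1L);
        System.out.println(result + " after " + calls.get() + " calls");  // ok after 3 calls
    }
}
```

In real code the predicate would inspect `errorType()` on an `AnthropicServiceException` and accept only rate-limit or overloaded errors. Check whether the client already retries on its own before layering another loop on top.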

---

