# Message Batches API - Java

The Batches API (`POST /v1/messages/batches`) processes Messages API requests asynchronously at 50% of standard prices.

## Key Facts

- Up to 100,000 requests or 256 MB per batch
- Most batches complete within 1 hour; requests still unprocessed after 24 hours expire
- Results are available for 29 days after the batch is created
- Most Messages API features work (vision, tools, caching, etc.)
- A batch request can't set `stream`, `speed`, `fallbacks`, or `max_tokens: 0`, even where the builder has the method
- A batch request can't use async tools (the wait tool, or `status` on a `tool_result`)
- Results arrive in any order: key by `customId()`, never by position
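
A workload larger than the per-batch limits has to be split across several batches. Here is a minimal sketch, assuming each request is already serialized to a JSON string and reading 256 MB as 256,000,000 bytes. `BatchSplitter` and `split` are hypothetical helpers, not part of the SDK.

```java
import java.nio.charset.StandardCharsets;
import java.util.ArrayList;
import java.util.List;

// Hypothetical helper, not an SDK class.
class BatchSplitter {
    static final int MAX_REQUESTS = 100_000;
    // Assumption: 256 MB is read as decimal megabytes.
    static final long MAX_BYTES = 256_000_000L;

    /** Greedily packs requests, in order, into batches that respect both limits. */
    static List<List<String>> split(List<String> requests, int maxRequests, long maxBytes) {
        List<List<String>> batches = new ArrayList<>();
        List<String> current = new ArrayList<>();
        long currentBytes = 0;
        for (String request : requests) {
            long size = request.getBytes(StandardCharsets.UTF_8).length;
            if (size > maxBytes) {
                throw new IllegalArgumentException("Request exceeds the batch size limit");
            }
            // Start a new batch when adding this request would break either limit.
            if (current.size() == maxRequests || currentBytes + size > maxBytes) {
                batches.add(current);
                current = new ArrayList<>();
                currentBytes = 0;
            }
            current.add(request);
            currentBytes += size;
        }
        if (!current.isEmpty()) {
            batches.add(current);
        }
        return batches;
    }

    public static void main(String[] args) {
        // Tiny limits keep the demo readable; pass MAX_REQUESTS and MAX_BYTES in real use.
        System.out.println(split(List.of("aa", "bb", "cc"), 2, 100)); // [[aa, bb], [cc]]
    }
}
```

The byte count ignores the JSON wrapped around the requests, so leave some headroom below `MAX_BYTES`.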

---

## Create a Batch

`Request.Builder.params(...)` accepts only `BatchCreateParams.Request.Params`, not `MessageCreateParams`. The `Request.Params` builder has the same methods as the `MessageCreateParams` builder (`.model()`, `.maxTokens()`, `.addUserMessage()`, `.addTool()`).

```java
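import com.anthropic.client.AnthropicClient;
import com.anthropic.client.okhttp.AnthropicOkHttpClient;
import com.anthropic.models.messages.batches.BatchCreateParams;
import com.anthropic.models.messages.batches.MessageBatch;

// Resolves credentials from ANTHROPIC_API_KEY, ANTHROPIC_AUTH_TOKEN, or an `ant auth login` profile.
AnthropicClient client = AnthropicOkHttpClient.fromEnv();

// Call addRequest(...) once per request; each needs its own customId.
MessageBatch batch = client.messages().batches().create(BatchCreateParams.builder()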
    .addRequest(BatchCreateParams.Request.builder()
        .customId("request-1")
        .params(BatchCreateParams.Request.Params.builder()
            .model("claude-opus-5-6")
            .maxTokens(16000L)
            .addUserMessage("Summarize climate change impacts")
            .build())
        .build())
    .build());

System.out.println(batch.id() + " " + batch.processingStatus());
```
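
With more than one request, keep a record of which `customId` belongs to which input so results can be matched later. A minimal sketch, assuming IDs follow the `request-N` pattern used above; `RequestIds` and `assignIds` are hypothetical helpers, not part of the SDK.

```java
import java.util.LinkedHashMap;
import java.util.List;
import java.util.Map;

// Hypothetical helper, not an SDK class.
class RequestIds {
    /** Maps a unique "request-N" ID (1-based) to each prompt, keeping submission order. */
    static Map<String, String> assignIds(List<String> prompts) {
        Map<String, String> byId = new LinkedHashMap<>();
        for (int i = 0; i < prompts.size(); i++) {
            byId.put("request-" + (i + 1), prompts.get(i));
        }
        return byId;
    }

    public static void main(String[] args) {
        Map<String, String> byId = assignIds(List.of("first prompt", "second prompt"));
        System.out.println(byId); // {request-1=first prompt, request-2=second prompt}
    }
}
```

Loop over the entries and call `.addRequest(...)` for each, passing the key to `.customId()` and the value to `.addUserMessage()`.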

---

## Poll for Completion

`processingStatus()` returns an instance of `MessageBatch.ProcessingStatus`, which is a class rather than a Java enum, so compare with `equals` instead of `==`.

```java
while (!batch.processingStatus().equals(MessageBatch.ProcessingStatus.ENDED)) {
    Thread.sleep(60_000); // wait 1 minute; declare or catch InterruptedException
    batch = client.messages().batches().retrieve(batch.id()); // refresh the status
}
System.out.println("Succeeded: " + batch.requestCounts().succeeded());
```
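
That loop waits indefinitely. One way to bound it is a generic poll with a deadline, sketched below. `Poller` and `pollUntil` are hypothetical helpers, and the demo uses plain strings as stand-ins for batch statuses so it runs without the SDK.

```java
import java.time.Duration;
import java.util.Iterator;
import java.util.List;
import java.util.concurrent.TimeoutException;
import java.util.function.Predicate;
import java.util.function.Supplier;

// Hypothetical helper, not an SDK class.
class Poller {
    /** Calls fetch until done accepts the value, or throws once the timeout has passed. */
    static <T> T pollUntil(Supplier<T> fetch, Predicate<T> done, Duration interval, Duration timeout)
            throws InterruptedException, TimeoutException {
        long deadline = System.nanoTime() + timeout.toNanos();
        while (true) {
            T latest = fetch.get();
            if (done.test(latest)) {
                return latest;
            }
            // Compare nanoTime values by subtraction, which stays correct on overflow.
            if (System.nanoTime() - deadline >= 0) {
                throw new TimeoutException("Not done after " + timeout);
            }
            Thread.sleep(interval.toMillis());
        }
    }

    public static void main(String[] args) throws Exception {
        // Stand-in statuses (assumed values) returned by successive retrieve calls.
        Iterator<String> statuses = List.of("in_progress", "in_progress", "ended").iterator();
        String last = pollUntil(statuses::next, "ended"::equals,
            Duration.ofMillis(10), Duration.ofSeconds(5));
        System.out.println(last); // ended
    }
}
```

With the SDK, copy the ID into a final variable (`String batchId = batch.id();`), then pass `() -> client.messages().batches().retrieve(batchId)` as `fetch` and `b -> b.processingStatus().equals(MessageBatch.ProcessingStatus.ENDED)` as `done`.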

---

## Retrieve Results

```java
import com.anthropic.core.http.StreamResponse;
import com.anthropic.models.messages.batches.MessageBatchIndividualResponse;

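// try-with-resources closes the results stream when done.
try (StreamResponse<MessageBatchIndividualResponse> results =
        client.messages().batches().resultsStreaming(batch.id())) {
    results.stream().forEach(response -> {
        String id = response.customId(); // results arrive in any order
        // Each result is one of succeeded, errored, canceled, or expired.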
        response.result().succeeded().ifPresent(ok ->
            ok.message().content().forEach(block ->
                block.text().ifPresent(text -> System.out.println(id + ": " + text.text()))));
        response.result().errored().ifPresent(failed ->
            System.out.println(id + ": " + failed.error().error()));
        response.result().canceled().ifPresent(canceled -> System.out.println(id + ": canceled"));
        response.result().expired().ifPresent(expired -> System.out.println(id + ": expired - resubmit"));
    });
}
```
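
Because results arrive in any order, matching them to the submitted requests means indexing by `customId`. A minimal sketch that collects expired requests for resubmission; `ResultIndex`, `Result`, and `Outcome` are hypothetical stand-ins for the SDK result types.

```java
import java.util.ArrayList;
import java.util.HashMap;
import java.util.List;
import java.util.Map;

// Hypothetical helper and stand-in types, not SDK classes.
class ResultIndex {
    enum Outcome { SUCCEEDED, ERRORED, CANCELED, EXPIRED }

    static final class Result {
        final String customId;
        final Outcome outcome;

        Result(String customId, Outcome outcome) {
            this.customId = customId;
            this.outcome = outcome;
        }
    }

    /** Returns the IDs of expired requests, in the order they were submitted. */
    static List<String> toResubmit(List<String> submittedIds, List<Result> results) {
        // Index by customId so arrival order doesn't matter.
        Map<String, Outcome> byId = new HashMap<>();
        for (Result result : results) {
            byId.put(result.customId, result.outcome);
        }
        List<String> retry = new ArrayList<>();
        for (String id : submittedIds) {
            if (byId.get(id) == Outcome.EXPIRED) {
                retry.add(id);
            }
        }
        return retry;
    }

    public static void main(String[] args) {
        List<String> submitted = List.of("request-1", "request-2", "request-3");
        List<Result> arrived = List.of(
            new Result("request-3", Outcome.EXPIRED),
            new Result("request-1", Outcome.SUCCEEDED),
            new Result("request-2", Outcome.EXPIRED));
        System.out.println(toResubmit(submitted, arrived)); // [request-2, request-3]
    }
}
```

Errored requests are left out on purpose: check the error first, since an invalid request will fail again if resubmitted unchanged.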

---

## Cancel and List

```java
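// Cancellation isn't immediate: poll until the status is ENDED before reading results.
MessageBatch canceled = client.messages().batches().cancel(batch.id());
System.out.println(canceled.processingStatus()); // canceling

// autoPager() fetches further pages as you iterate.
client.messages().batches().list().autoPager().forEach(b -> System.out.println(b.id()));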
```

---

## Beta Features in a Batch

A batch that needs a beta feature goes through `client.beta().messages().batches()`.

- The params classes (`BatchCreateParams`, `BatchResultsParams`) keep their names but live in `com.anthropic.models.beta.messages.batches`, so import the one that matches the client path
- The result classes gain a `Beta` prefix (`BetaMessageBatch`, `BetaMessageBatchIndividualResponse`)
- `.addBeta(...)` goes on the outer `BatchCreateParams` builder, not on `Request.Params`

For example, `.addBeta("output-300k-2026-03-24")` raises the `max_tokens` cap to 300,000 for batches on supported models (not Claude Opus 5.6 or Claude Sonnet 5.6).
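
One way to see why the beta sits on the outer builder is to look at the HTTP request: the flag applies to the whole create call, not to an individual entry. The sketch below builds such a request with the JDK client without sending it. `BetaBatchRequest` is a hypothetical helper, and the SDK's exact request may differ.

```java
import java.net.URI;
import java.net.http.HttpRequest;

// Hypothetical helper, not an SDK class.
class BetaBatchRequest {
    /** Builds (but doesn't send) a create-batch request carrying one beta flag. */
    static HttpRequest build(String apiKey, String beta, String jsonBody) {
        return HttpRequest.newBuilder(URI.create("https://api.anthropic.com/v1/messages/batches"))
            .header("x-api-key", apiKey)
            .header("anthropic-version", "2026-10-21")
            .header("anthropic-beta", beta) // set once, covers every request in the body
            .header("content-type", "application/json")
            .POST(HttpRequest.BodyPublishers.ofString(jsonBody))
            .build();
    }

    public static void main(String[] args) {
        // Placeholder key and empty request list, for illustration only.
        HttpRequest request = build("placeholder-key", "output-300k-2026-03-24", "{\"requests\":[]}");
        System.out.println(request.headers().firstValue("anthropic-beta").orElse("none"));
    }
}
```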
