# Files API - Java

## Files API

> **Out of beta.** Use `client.files()` with no beta header; this needs SDK 2.56.0 or later. `shared/beta-header-migration.md` explains how to move older code off `files-api-2025-04-14`.

The file methods live under `client.files()`. This sample uploads a PDF, then builds a document block that references the file by ID so it can go in a message.

```java
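import com.anthropic.client.AnthropicClient;
import com.anthropic.client.okhttp.AnthropicOkHttpClient;
import com.anthropic.models.files.FileMetadata;
import com.anthropic.models.files.FileUploadParams;
import com.anthropic.models.messages.DocumentBlockParam;
import java.nio.file.Paths;

AnthropicClient client = AnthropicOkHttpClient.fromEnv();  // reads ANTHROPIC_API_KEY

// Upload once; the returned metadata carries the file ID.
FileMetadata meta = client.files().upload(
    FileUploadParams.builder()
        .file(Paths.get("/path/to/doc.pdf"))  // or .file(InputStream) or .file(byte[])
        .build());

// Document block for a message: points at the uploaded file by ID.
DocumentBlockParam doc = DocumentBlockParam.builder()
    .fileSource(meta.id())
    .build();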
```

Other methods on `client.files()`: `.list()`, `.delete(String fileId)`, `.download(String fileId)`, `.retrieveMetadata(String fileId)`.
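
If a file is only needed for one piece of work, pair the upload with `.delete(String fileId)`. A minimal sketch using plain `try`/`finally`; `TempUpload` and `use` are hypothetical names, not SDK types, and the upload and delete calls are passed in as lambdas.

```java
import java.util.function.Consumer;
import java.util.function.Function;
import java.util.function.Supplier;

// Hypothetical helper, not part of the SDK.
final class TempUpload {
    private TempUpload() {}

    static <T> T use(Supplier<String> upload, Consumer<String> delete, Function<String, T> work) {
        String fileId = upload.get();  // if this throws, there is nothing to clean up
        try {
            return work.apply(fileId);
        } finally {
            delete.accept(fileId);  // runs whether work returns or throws
        }
    }
}
```

With the SDK, and a hypothetical `params` built by `FileUploadParams.builder()`, the first two arguments would be `() -> client.files().upload(params).id()` and `id -> client.files().delete(id)`. If the delete itself throws, that exception replaces any exception from `work`.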

### Set an Expiry

`expiresInSeconds` sets when a file expires: a whole number of seconds from 3,600 (1 hour) to 7,776,000 (90 days), counted from the upload. It can't be changed later.
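
When the lifetime comes from config or user input, it can help to check it before uploading. A minimal sketch, assuming both bounds are inclusive; `FileTtl` and `toExpiresInSeconds` are hypothetical names, not SDK calls.

```java
import java.time.Duration;

// Hypothetical helper, not part of the SDK.
final class FileTtl {
    private static final long MIN_SECONDS = 3_600L;      // 1 hour
    private static final long MAX_SECONDS = 7_776_000L;  // 90 days

    private FileTtl() {}

    static long toExpiresInSeconds(Duration ttl) {
        // Reject fractional seconds instead of silently truncating them.
        if (ttl.getNano() != 0) {
            throw new IllegalArgumentException("ttl must be a whole number of seconds: " + ttl);
        }
        long seconds = ttl.getSeconds();
        // Assumption: both bounds are inclusive.
        if (seconds < MIN_SECONDS || seconds > MAX_SECONDS) {
            throw new IllegalArgumentException("ttl must be between 1 hour and 90 days: " + ttl);
        }
        return seconds;
    }
}
```

The result goes into `.expiresInSeconds(...)`; for example, `Duration.ofDays(1)` converts to 86,400.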

```java
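import com.anthropic.client.AnthropicClient;
import com.anthropic.client.okhttp.AnthropicOkHttpClient;
import com.anthropic.models.files.FileMetadata;
import com.anthropic.models.files.FileUploadParams;
import java.nio.file.Paths;

AnthropicClient client = AnthropicOkHttpClient.fromEnv();  // reads ANTHROPIC_API_KEY

FileMetadata temporary = client.files().upload(
    FileUploadParams.builder()
        .file(Paths.get("/path/to/doc.pdf"))
        .expiresInSeconds(86400L)  // 1 day after upload
        .build());
System.out.println(temporary.id() + " " + temporary.expiresAt()); // expiresAt() is an Optional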
```

`expiresAt()` is empty for a file with no expiry. Use `client.files()` with no beta header, as in the sample above: requests that send `files-api-2025-04-14` get the expiry field back only when an expiry is set. A message that references an expired file fails. Expiry isn't a guaranteed-deletion control: before relying on it for data handling, read the "File expiration" section of `https://platform.claude.com/docs/en/build-with-claude/files.md`.
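
To avoid sending a message that points at an expired file, check a stored file's expiry first and re-upload if needed. A minimal sketch, assuming `expiresAt()` wraps an `OffsetDateTime` (check your SDK version); `FileExpiry` and `isExpired` are hypothetical names.

```java
import java.time.OffsetDateTime;
import java.util.Optional;

// Hypothetical helper, not part of the SDK.
final class FileExpiry {
    private FileExpiry() {}

    // Assumption: expiresAt() returns Optional<OffsetDateTime>.
    static boolean isExpired(Optional<OffsetDateTime> expiresAt, OffsetDateTime now) {
        return expiresAt
            .map(deadline -> !now.isBefore(deadline))  // at or past the deadline counts as expired
            .orElse(false);                            // empty means the file has no expiry
    }
}
```

Call it as `FileExpiry.isExpired(temporary.expiresAt(), OffsetDateTime.now())`. The check uses your local clock and the file can still expire before the request lands, so keep handling the failure as well.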
