# OpenTelemetry Tracing - Java

Code for the steps in `shared/opentelemetry.md`. Read that file first: it covers what to check before adding tracing, the install table, the option table, content modes, API tracing and its destinations, and the span reference.

## Register a tracer provider

This example prints each span to the console. Register the tracer provider before the first call that should be traced.

```java
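import com.anthropic.client.okhttp.AnthropicOkHttpClient;
import io.opentelemetry.api.trace.propagation.W3CTraceContextPropagator;
import io.opentelemetry.context.propagation.ContextPropagators;
import io.opentelemetry.exporter.logging.LoggingSpanExporter;
import io.opentelemetry.sdk.OpenTelemetrySdk;
import io.opentelemetry.sdk.trace.SdkTracerProvider;
import io.opentelemetry.sdk.trace.export.SimpleSpanProcessor;

var tracerProvider = SdkTracerProvider.builder()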
    .addSpanProcessor(SimpleSpanProcessor.create(LoggingSpanExporter.create()))
    .build();
OpenTelemetrySdk.builder()
    .setTracerProvider(tracerProvider)
    // An OpenTelemetry SDK built in code has no propagator by default, so set one explicitly.
    .setPropagators(ContextPropagators.create(W3CTraceContextPropagator.getInstance()))
    .buildAndRegisterGlobal();

var client = AnthropicOkHttpClient.fromEnv();
// ... make calls ...
tracerProvider.close(); // shuts down the span processor and its exporter
```

## Configure the SDK

```java
import com.anthropic.client.okhttp.AnthropicOkHttpClient;
import com.anthropic.core.RequestOptions;
import com.anthropic.core.opentelemetry.OpenTelemetryContentMode;
import com.anthropic.core.opentelemetry.OpenTelemetryOptions;
import com.anthropic.core.opentelemetry.OpenTelemetryRequestOptions;

// A client reads the environment variables only when built with fromEnv(). The system
// properties anthropic.openTelemetry, anthropic.openTelemetryTracesContentMode and
// anthropic.openTelemetryTracesMaxContentBytes take precedence over the environment.
// To override one option and keep the rest of what fromEnv() read, start from
// OpenTelemetryOptions.fromEnv() and call toBuilder().
var envOptions = OpenTelemetryOptions.fromEnv();
var client = AnthropicOkHttpClient.builder()
    .fromEnv()
    .openTelemetry(envOptions.toBuilder()
        .tracerProvider(tracerProvider) // the provider from "Register a tracer provider"
        .traces(envOptions.traces().toBuilder()
            .contentMode(OpenTelemetryContentMode.CONTENT)
            .build())
        .build())
    .build();

// A client with tracing turned off.
var quietClient = AnthropicOkHttpClient.builder().fromEnv().openTelemetry(false).build();

// Set a conversation ID for one call through its request options.
// params is the MessageCreateParams for that call.
var message = client.messages().create(params, RequestOptions.builder()
    .openTelemetry(OpenTelemetryRequestOptions.builder().conversationId("conv_42").build())
    .build());
```
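
When a setting does not take the value you expect, check the precedence rule: the system property wins over the environment variable. The following is a minimal JDK-only sketch of that rule, not the SDK's implementation. `SettingPrecedence`, `resolve`, and `EXAMPLE_CONTENT_MODE_VAR` are hypothetical names; take the real environment variable names from `shared/opentelemetry.md`.

```java
import java.util.Map;
import java.util.Optional;
import java.util.Properties;

// Hypothetical helper, not part of the SDK: models "system property over environment".
final class SettingPrecedence {
    static Optional<String> resolve(
            Properties properties, Map<String, String> env, String propertyName, String envName) {
        String fromProperty = properties.getProperty(propertyName);
        if (fromProperty != null) {
            return Optional.of(fromProperty); // the system property takes precedence
        }
        return Optional.ofNullable(env.get(envName)); // empty when neither source sets it
    }

    public static void main(String[] args) {
        // EXAMPLE_CONTENT_MODE_VAR is a placeholder, not a real variable name.
        Optional<String> mode = resolve(System.getProperties(), System.getenv(),
            "anthropic.openTelemetryTracesContentMode", "EXAMPLE_CONTENT_MODE_VAR");
        System.out.println(mode.orElse("unset"));
    }
}
```

A `-D` flag in a launch script sets a system property, so it can override an environment variable without any change to the code.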

## Connect API spans to your own traces

Call the SDK from inside one of your own spans, so your span contains the SDK span, which contains the API span.

```java
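import io.opentelemetry.api.GlobalOpenTelemetry;
import io.opentelemetry.api.trace.Span;
import io.opentelemetry.context.Scope;

var tracer = GlobalOpenTelemetry.getTracer("my-app"); // "my-app" is a placeholder name
Span span = tracer.spanBuilder("summarize_issues").startSpan();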
try (Scope scope = span.makeCurrent()) {
    // ... send the session event ...
} finally {
    span.end();
}
```
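
The `makeCurrent()` call is what creates the nesting: a new span takes the span that is current on its thread as its parent. The following toy model sketches that mechanism with a `ThreadLocal`. `ToySpan`, `ToyScope`, and the `sdk_call` span name are hypothetical stand-ins, not OpenTelemetry or SDK names.

```java
// Hypothetical toy model of current-span tracking, not the OpenTelemetry API.
final class ToySpan {
    interface ToyScope extends AutoCloseable {
        @Override
        void close();
    }

    private static final ThreadLocal<ToySpan> CURRENT = new ThreadLocal<>();

    final String name;
    final ToySpan parent;

    private ToySpan(String name, ToySpan parent) {
        this.name = name;
        this.parent = parent;
    }

    // The parent is whichever span is current on this thread (null for a root span).
    static ToySpan start(String name) {
        return new ToySpan(name, CURRENT.get());
    }

    // Makes this span current; closing the scope restores the previous one.
    ToyScope makeCurrent() {
        ToySpan previous = CURRENT.get();
        CURRENT.set(this);
        return () -> CURRENT.set(previous);
    }

    String path() {
        return parent == null ? name : parent.path() + " > " + name;
    }

    public static void main(String[] args) {
        ToySpan app = start("summarize_issues");
        try (ToyScope scope = app.makeCurrent()) {
            System.out.println(start("sdk_call").path()); // summarize_issues > sdk_call
        }
        System.out.println(start("sdk_call").path()); // sdk_call
    }
}
```

Starting a span does not make it the parent; only the open scope does. By default OpenTelemetry for Java also keeps the current context per thread, so wrap work you hand to another thread with `Context.current().wrap(task)` to keep the nesting.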

Without the SDK (raw HTTP or another client), inject the active span's trace context into the request headers. Here `requestBuilder` is a `java.net.http.HttpRequest.Builder`:

`W3CTraceContextPropagator.getInstance().inject(Context.current(), requestBuilder, HttpRequest.Builder::header)`
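
To help you check the outgoing header, this JDK-only sketch builds the W3C `traceparent` value (`version-traceid-parentid-flags`) by hand and sets it on a request. It illustrates the format and does not replace the propagator. `TraceparentSketch`, its methods, and the `example.com` URL are hypothetical; the IDs are sample values.

```java
import java.net.URI;
import java.net.http.HttpRequest;

// Hypothetical illustration of the traceparent format; use the propagator in real code.
final class TraceparentSketch {
    static String traceparent(String traceId, String spanId, boolean sampled) {
        // IDs are lowercase hex of fixed length, and an all-zero ID is invalid.
        if (!traceId.matches("[0-9a-f]{32}") || traceId.matches("0+")) {
            throw new IllegalArgumentException("invalid trace ID: " + traceId);
        }
        if (!spanId.matches("[0-9a-f]{16}") || spanId.matches("0+")) {
            throw new IllegalArgumentException("invalid span ID: " + spanId);
        }
        // Version 00; the low bit of the flags byte is the sampled flag.
        return "00-" + traceId + "-" + spanId + "-" + (sampled ? "01" : "00");
    }

    static HttpRequest buildRequest(URI uri, String traceparent) {
        return HttpRequest.newBuilder(uri).header("traceparent", traceparent).GET().build();
    }

    public static void main(String[] args) {
        String value = traceparent("4bf92f3577b34da6a3ce929d0e0e4736", "00f067aa0ba902b7", true);
        HttpRequest request = buildRequest(URI.create("https://example.com/"), value); // placeholder URL
        // Prints 00-4bf92f3577b34da6a3ce929d0e0e4736-00f067aa0ba902b7-01
        System.out.println(request.headers().firstValue("traceparent").orElseThrow());
    }
}
```

The propagator also writes `tracestate` when the span context has one, and writes nothing when there is no valid current span, so call `inject` inside the span's scope.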

After the SDK setup, if you haven't already, offer to set up Claude API tracing in the cases where `shared/opentelemetry.md` -> SDK tracing vs API tracing calls for it.
