# Streaming - Java

## Streaming

`MessageAccumulator` builds the final message (content, tool calls, stop reason and usage) from the stream events, so don't join the deltas yourself. When streaming through `client.beta().messages()`, use `BetaMessageAccumulator` instead.

```java
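import com.anthropic.client.AnthropicClient;
import com.anthropic.client.okhttp.AnthropicOkHttpClient;
import com.anthropic.core.http.StreamResponse;
import com.anthropic.helpers.MessageAccumulator;
import com.anthropic.models.messages.Message;
import com.anthropic.models.messages.MessageCreateParams;
import com.anthropic.models.messages.RawMessageStreamEvent;

AnthropicClient client = AnthropicOkHttpClient.fromEnv(); // reads ANTHROPIC_API_KEY
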
MessageCreateParams params = MessageCreateParams.builder()
    .model("claude-opus-5-6")
    .maxTokens(64000L)
    .addUserMessage("Write a haiku")
    .build();

MessageAccumulator accumulator = MessageAccumulator.create();
// try-with-resources closes the response even if the stream fails midway
try (StreamResponse<RawMessageStreamEvent> streamResponse = client.messages().createStreaming(params)) {
    streamResponse.stream()
        .peek(accumulator::accumulate) // first, so it sees every event, not just text deltas
        .flatMap(event -> event.contentBlockDelta().stream())       // keep content block deltas
        .flatMap(deltaEvent -> deltaEvent.delta().text().stream())  // keep text deltas
        .forEach(textDelta -> System.out.print(textDelta.text()));
}
Message message = accumulator.message(); // throws unless the stream was read to its end
```
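
`peek` only sees the events that the terminal operation pulls, so a short-circuiting call such as `findFirst()` leaves the accumulator unfinished. A minimal SDK-free sketch of that effect; `ToyAccumulator`, the string events and the `IllegalStateException` are hypothetical stand-ins, not the SDK's types.

```java
import java.util.List;

class PeekDemo {
    // Hypothetical stand-in for MessageAccumulator, not the SDK class.
    static final class ToyAccumulator {
        private final StringBuilder text = new StringBuilder();
        private boolean stopped;

        void accumulate(String event) {
            if (event.equals("message_stop")) {
                stopped = true;
            } else if (event.startsWith("delta:")) {
                text.append(event.substring("delta:".length()));
            }
        }

        String message() {
            if (!stopped) {
                throw new IllegalStateException("stream was not read to its end");
            }
            return text.toString();
        }
    }

    // Assumption: plain strings stand in for RawMessageStreamEvent.
    static final List<String> EVENTS =
        List.of("message_start", "delta:Hello", "delta:, world", "message_stop");

    // forEach pulls every event, so the accumulator sees message_stop.
    static String readToEnd() {
        ToyAccumulator accumulator = new ToyAccumulator();
        EVENTS.stream()
            .peek(accumulator::accumulate)
            .filter(event -> event.startsWith("delta:"))
            .forEach(event -> { });
        return accumulator.message();
    }

    // findFirst stops at the first delta, so message() throws.
    static String stopEarly() {
        ToyAccumulator accumulator = new ToyAccumulator();
        EVENTS.stream()
            .peek(accumulator::accumulate)
            .filter(event -> event.startsWith("delta:"))
            .findFirst();
        return accumulator.message();
    }
}
```

`PeekDemo.readToEnd()` returns `"Hello, world"`, while `PeekDemo.stopEarly()` throws. If you need the final message, end the pipeline with an operation that drains the stream.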

- Tool input that is cut off or isn't valid JSON comes back as `{}`, so check both `stopReason()` and the input's required fields before running a tool.
- For structured output, pass your output class: `accumulator.message(BookList.class)` returns the typed message (`BookList` is an example class).
- The tool runner streams too: `toolRunner.streaming()` yields one `StreamResponse` per turn and still runs the tools. It skips a call that `max_tokens` cut off, but it does run a call whose input is invalid JSON, so validate the input inside the tool.
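
The tool input checks above can be sketched as follows, assuming you have already converted the stop reason to its string value and the tool input to a `Map`. `ToolInputGuard`, its methods and the key names are hypothetical helpers, not SDK API.

```java
import java.util.List;
import java.util.Map;
import java.util.stream.Collectors;

// Hypothetical helper, not part of the SDK.
class ToolInputGuard {
    // Required keys that are absent or null. Use this inside a tool run by the tool runner.
    static List<String> missingKeys(Map<String, ?> input, List<String> required) {
        return required.stream()
            .filter(key -> input.get(key) == null)
            .collect(Collectors.toList());
    }

    // For a manual loop: run the tool only if the turn ended on tool_use
    // (not max_tokens) and every required key is present.
    static boolean shouldRun(String stopReason, Map<String, ?> input, List<String> required) {
        return "tool_use".equals(stopReason) && missingKeys(input, required).isEmpty();
    }
}
```

For example, `ToolInputGuard.shouldRun("tool_use", Map.of(), List.of("city"))` is `false`. The sketch checks required keys rather than `input.isEmpty()` because `{}` is valid input for a tool with no required parameters.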

---

