# Managed Agents - Java

> **Bindings not shown here:** This README covers the most common managed-agents flows for Java. If you need a class, method, namespace, field, or behavior that isn't shown, fetch the Java SDK repo **or the relevant docs page** from `shared/live-sources.md` rather than guess. Do not extrapolate from cURL shapes or another language's SDK.

> **Agents are persistent - create once, reference by ID.** Store the agent ID returned by `client.beta().agents().create` and pass it to every subsequent `client.beta().sessions().create`; do not call `agents().create` in the request path. **Recommended:** define agents and environments as version-controlled files synced with `ant apply` - see `shared/anthropic-cli.md` (its live-docs URL is in `shared/live-sources.md`). The CLI owns the control plane (create/update); your code owns the data plane (sessions with the stored ID). The examples below show in-code creation for when you must provision programmatically; in production the create call belongs in setup, not in the request path.

## Installation

```xml
<dependency>
    <groupId>com.anthropic</groupId>
    <artifactId>anthropic-java</artifactId>
    <version>3.24.0</version>
</dependency>
```

## Client Initialization

```java
import com.anthropic.client.okhttp.AnthropicOkHttpClient;

// Default - resolves credentials from the environment:
// ANTHROPIC_API_KEY, or ANTHROPIC_AUTH_TOKEN, or an `ant auth login` profile.
// Prefer this for local dev; don't hardcode a key.
var client = AnthropicOkHttpClient.fromEnv();
```

---

## Create an Environment

```java
import com.anthropic.models.beta.environments.BetaCloudConfigParams;
import com.anthropic.models.beta.environments.BetaLimitedNetworkParams;
import com.anthropic.models.beta.environments.EnvironmentCreateParams;

var environment = client.beta().environments().create(EnvironmentCreateParams.builder()
    .name("my-dev-env")
    .config(BetaCloudConfigParams.builder()
        .networking(BetaLimitedNetworkParams.builder()
            .allowPackageManagers(true)
            .allowMcpServers(true)
            .build())
        .build())
    .build());
System.out.println("Environment ID: " + environment.id()); // env_...
```

---

## Create an Agent (required first step)

> Warning: **A session needs an agent that already exists.** Model, system, and tools are set on the agent object; a session can override them for that session only, with the `agent_with_overrides` form of `agent` (`shared/managed-agents-core.md` § Override agent configuration for a session). Create the agent first with `client.beta().agents().create()`, then pass it to the session as `.agent(agent.id())` or as the typed `BetaManagedAgentsAgentParams.builder()...build()`.

### Minimal

The examples on this page turn both web tools off. Set `enabled` to true on `web_fetch` / `web_search` only when the job as described needs the web; for a general-purpose or open-ended job, leave them off and tell the user how to switch them on. See `shared/managed-agents-tools.md` § Agent Toolset.

The examples also set the `auto` permission policy (Java SDK 2.63.0+), under which a tool call can pause for your approval; the event loop under Stream Events answers it. When nobody is watching the run, answer `deny`; never answer `allow` to every paused call.

```java
import com.anthropic.models.beta.agents.AgentCreateParams;
import com.anthropic.models.beta.agents.BetaManagedAgentsAgentToolset20260401Params;
import com.anthropic.models.beta.agents.BetaManagedAgentsAgentToolsetDefaultConfigParams;
import com.anthropic.models.beta.agents.BetaManagedAgentsAutoPolicy;
import com.anthropic.models.beta.agents.BetaManagedAgentsModel;
import com.anthropic.models.beta.agents.BetaManagedAgentsWebFetchToolConfigParams;
import com.anthropic.models.beta.agents.BetaManagedAgentsWebSearchToolConfigParams;
import com.anthropic.models.beta.sessions.BetaManagedAgentsAgentParams;
import com.anthropic.models.beta.sessions.BetaManagedAgentsSessionAsyncToolsEnabledParams;
import com.anthropic.models.beta.sessions.SessionCreateParams;

// 1. Create the agent (reusable, versioned)
var agent = client.beta().agents().create(AgentCreateParams.builder()
    .name("Coding Assistant")
    .model(BetaManagedAgentsModel.of("claude-opus-5-6"))
    .system("You are a helpful coding assistant.")
    .addTool(BetaManagedAgentsAgentToolset20260401Params.builder()
        .defaultConfig(BetaManagedAgentsAgentToolsetDefaultConfigParams.builder()
            .permissionPolicy(BetaManagedAgentsAutoPolicy.builder().build())
            .build())
        .addConfig(BetaManagedAgentsWebFetchToolConfigParams.builder().enabled(false).build())
        .addConfig(BetaManagedAgentsWebSearchToolConfigParams.builder().enabled(false).build())
        .build())
    .build());

// 2. Start a session
var session = client.beta().sessions().create(SessionCreateParams.builder()
    .agent(BetaManagedAgentsAgentParams.builder()
        .id(agent.id())
        .version(agent.version())
        .build())
    .environmentId(environment.id())
    .asyncTools(BetaManagedAgentsSessionAsyncToolsEnabledParams.builder().build())
    .title("Quickstart session")
    .build());
System.out.println("Session ID: " + session.id());
// Swap 'default' for your workspace ID if the API key is not in the Default workspace
System.out.println("Trace: https://platform.claude.com/workspaces/default/agents/sessions/" + session.id());
```
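
One way to keep `agents().create` out of the request path is to split writing the ID (setup) from reading it (requests). This is a minimal sketch, assuming a local file is acceptable storage; `AgentIdStore` and its methods are hypothetical and not part of the SDK.

```java
import java.io.IOException;
import java.nio.file.Files;
import java.nio.file.Path;

// Hypothetical helper, not part of the SDK. Assumes a local file holds the agent ID.
final class AgentIdStore {
    // Setup only: record the ID returned when the agent was created
    static void save(Path file, String agentId) throws IOException {
        Files.writeString(file, agentId);
    }

    // Request path: read the stored ID, and fail instead of creating a new agent
    static String load(Path file) throws IOException {
        if (Files.notExists(file)) {
            throw new IllegalStateException("No agent ID at " + file + "; run setup first");
        }
        String agentId = Files.readString(file).strip();
        if (agentId.isEmpty()) {
            throw new IllegalStateException("Empty agent ID at " + file);
        }
        return agentId;
    }
}
```

Setup would call `AgentIdStore.save(path, agent.id())` once, and request code would pass `AgentIdStore.load(path)` to `.agent(...)`. Failing on a missing file means a misconfigured deployment cannot silently create duplicate agents.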

### Updating an Agent

An update that changes the agent creates a new version; the agent object is immutable per version.

```java
import com.anthropic.models.beta.agents.AgentUpdateParams;

var updatedAgent = client.beta().agents().update(agent.id(), AgentUpdateParams.builder()
    .version(agent.version())
    .system("You are a helpful coding agent. Always write tests.")
    .build());
System.out.println("New version: " + updatedAgent.version());

// List all versions
for (var version : client.beta().agents().versions().list(agent.id()).autoPager()) {
    System.out.println("Version " + version.version() + ": " + version.updatedAt());
}

// Archive the agent
var archived = client.beta().agents().archive(agent.id());
System.out.println("Archived at: " + archived.archivedAt().orElseThrow());
```

---

## Send a User Message

```java
import com.anthropic.models.beta.sessions.events.BetaManagedAgentsUserMessageEventParams;
import com.anthropic.models.beta.sessions.events.EventSendParams;

client.beta().sessions().events().send(session.id(), EventSendParams.builder()
    .addEvent(BetaManagedAgentsUserMessageEventParams.builder()
        .addTextContent("Review the auth module")
        .build())
    .build());
```

> Tip: **Stream-first:** Open the stream *before* sending the message. The stream only delivers events that occur after it opens. See [Steering Patterns](../../shared/managed-agents-events.md#steering-patterns).
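
A toy model shows why the order matters. `ToySession` is hypothetical and does not call the SDK; it assumes the worst case, where the reply is emitted the moment the message is sent.

```java
import java.util.ArrayList;
import java.util.List;

// Hypothetical in-memory stand-in for a session, not the SDK
final class ToySession {
    private final List<List<String>> openStreams = new ArrayList<>();

    // A stream starts empty and collects only events emitted after this call
    List<String> openStream() {
        var stream = new ArrayList<String>();
        openStreams.add(stream);
        return stream;
    }

    // Assumption: the reply is emitted immediately, to streams that are already open
    void send(String text) {
        for (var stream : openStreams) {
            stream.add("reply to: " + text);
        }
    }

    // Open, then send: the stream receives the reply
    static List<String> streamFirst() {
        var session = new ToySession();
        var stream = session.openStream();
        session.send("hello");
        return stream; // [reply to: hello]
    }

    // Send, then open: the reply has already been emitted
    static List<String> sendFirst() {
        var session = new ToySession();
        session.send("hello");
        return session.openStream(); // []
    }
}
```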

---

## Stream Events (SSE)

```java
import com.anthropic.models.beta.sessions.events.BetaManagedAgentsAgentEvaluatedPermission;
import com.anthropic.models.beta.sessions.events.BetaManagedAgentsUserToolConfirmationEventParams;
import java.util.Optional;
import java.util.function.BiConsumer;

// Answers a tool call that paused for your decision (always_ask, or auto with no determination)
BiConsumer<String, Boolean> confirm = (toolUseId, allow) ->
    client.beta().sessions().events().send(session.id(), EventSendParams.builder()
        .addEvent(BetaManagedAgentsUserToolConfirmationEventParams.builder()
            .toolUseId(toolUseId)
            .result(allow
                ? BetaManagedAgentsUserToolConfirmationEventParams.Result.ALLOW
                : BetaManagedAgentsUserToolConfirmationEventParams.Result.DENY)
            .build())
        .build());
var ask = Optional.of(BetaManagedAgentsAgentEvaluatedPermission.ASK);

// Open the stream first, then send the user message
try (var stream = client.beta().sessions().events().streamStreaming(session.id())) {
    client.beta().sessions().events().send(session.id(), EventSendParams.builder()
        .addEvent(BetaManagedAgentsUserMessageEventParams.builder()
            .addTextContent("Summarize the repo README")
            .build())
        .build());

    // Iterating the stream directly needs Java SDK 3.3.0+
    for (var event : stream) {
        if (event.isAgentMessage()) {
            event.asAgentMessage().content().forEach(block -> block.text().ifPresent(textBlock -> System.out.print(textBlock.text())));
        } else if (event.isAgentToolUse()) {
            var call = event.asAgentToolUse();
            System.out.println("\n[Using tool: " + call.name() + "]");
            // approve() is yours to write: ask a person or apply your own rule; deny when unattended
            if (call.evaluatedPermission().equals(ask)) confirm.accept(call.id(), approve(event));
        } else if (event.isAgentMcpToolUse()) {
            var call = event.asAgentMcpToolUse();
            if (call.evaluatedPermission().equals(ask)) confirm.accept(call.id(), approve(event));
        } else if (event.isSessionStatusIdle()) {
            // requires_action: waiting on you, keep streaming
            if (!event.asSessionStatusIdle().stopReason().isRequiresAction()) break;
        } else if (event.isSessionError()) {
            System.out.println("\n[Error]"); // work can stay open, so keep streaming
        } else if (event.isSessionStatusTerminated()) {
            break;
        }
    }
}
```
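
The loop leaves `approve()` to you. A minimal sketch, assuming a console prompt is how a person answers: `ConsoleApproval`, its parameters, and the `attended` flag are hypothetical, and every path other than an explicit "y" denies.

```java
import java.io.BufferedReader;
import java.io.IOException;

// Hypothetical helper, not part of the SDK
final class ConsoleApproval {
    // attended: assumed to come from your own config, true only when a person is watching
    static boolean approve(String callSummary, boolean attended, BufferedReader input) {
        if (!attended) return false; // nobody watching: deny without prompting
        System.out.print("Allow " + callSummary + "? [y/N] ");
        try {
            String answer = input.readLine(); // null at end of input
            return answer != null && answer.strip().equalsIgnoreCase("y");
        } catch (IOException e) {
            return false; // no readable answer: deny
        }
    }
}
```

Your `approve(event)` could delegate to this with `event.toString()` as the summary and one shared `BufferedReader` over `System.in`, so the person sees the call itself rather than only the tool name.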

### Reconnecting and Tailing

When reconnecting mid-session, list past events first to dedupe, then tail live events. Answer paused calls as in the loop above, including an `ask` in the history that has no confirmation and no result. The cross-variant `id` field is read from the raw `_json()` value:

```java
import com.anthropic.core.JsonValue;
import java.util.HashSet;
import java.util.Map;
import java.util.Optional;

try (var stream = client.beta().sessions().events().streamStreaming(session.id())) {
    // Stream is open and buffering. List history before tailing live.
    var seenEventIds = new HashSet<String>();
    for (var past : client.beta().sessions().events().list(session.id()).autoPager()) {
        Optional<Map<String, JsonValue>> obj = past._json().orElseThrow().asObject();
        seenEventIds.add(obj.orElseThrow().get("id").asStringOrThrow());
    }

    // Tail live events, skipping anything already seen
    for (var event : stream) {
        Optional<Map<String, JsonValue>> obj = event._json().orElseThrow().asObject();
        if (!seenEventIds.add(obj.orElseThrow().get("id").asStringOrThrow())) continue;
        if (event.isAgentMessage()) {
            event.asAgentMessage().content().forEach(block -> block.text().ifPresent(textBlock -> System.out.print(textBlock.text())));
        } else if (event.isSessionStatusIdle()) {
            // requires_action: keep streaming; answer each call at its own event, as under Stream Events
            if (!event.asSessionStatusIdle().stopReason().isRequiresAction()) break;
        } else if (event.isSessionStatusTerminated()) {
            break;
        }
    }
}
```
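
Finding the `ask` calls still waiting in the history is a set difference: calls that asked, minus calls that a confirmation or result refers to. This sketch assumes each past event has been flattened to a string map; `PendingAsks` and the `refers_to` key are hypothetical, and you would fill `refers_to` from whichever field of the confirmation or result event names the call.

```java
import java.util.HashSet;
import java.util.LinkedHashSet;
import java.util.List;
import java.util.Map;
import java.util.Set;

// Hypothetical helper, not part of the SDK
final class PendingAsks {
    static Set<String> find(List<Map<String, String>> history) {
        var asked = new LinkedHashSet<String>(); // keeps history order
        var settled = new HashSet<String>();
        for (var event : history) {
            if ("ask".equals(event.get("evaluated_permission"))) {
                asked.add(event.get("id"));
            }
            // "refers_to" is a hypothetical key: the call a confirmation or result answers
            String answeredCall = event.get("refers_to");
            if (answeredCall != null) {
                settled.add(answeredCall);
            }
        }
        asked.removeAll(settled);
        return asked;
    }
}
```

Answer each returned ID before tailing. These calls are already in `seenEventIds`, so the live loop skips them.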

---

## Provide Custom Tool Result

Check the `agent.custom_tool_use` event's `evaluated_permission` first: confirm an `ask` before running the tool, and never run or answer a `deny` (`shared/managed-agents-tools.md` § Custom Tools).

```java
import com.anthropic.models.beta.sessions.events.BetaManagedAgentsUserCustomToolResultEventParams;
import com.anthropic.models.beta.sessions.events.EventSendParams;

client.beta().sessions().events().send(session.id(), EventSendParams.builder()
    .addEvent(BetaManagedAgentsUserCustomToolResultEventParams.builder()
        .customToolUseId("sevt_abc123") // the agent.custom_tool_use event's id
        .addTextContent("All 42 tests passed.")
        .build())
    .build());
```
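
The permission check can be kept in one place so no tool runs before it. A sketch with hypothetical names (`CustomToolGate`, `Permission`, and all four callbacks); you map the event's `evaluated_permission` onto the enum yourself.

```java
import java.util.function.BooleanSupplier;
import java.util.function.Consumer;
import java.util.function.Supplier;

// Hypothetical helper, not part of the SDK
final class CustomToolGate {
    // Local mirror of the evaluated_permission values
    enum Permission { ALLOW, ASK, DENY }

    static void handle(Permission permission,
                       BooleanSupplier approve,      // ask a person, or deny when unattended
                       Consumer<Boolean> confirm,    // send the tool confirmation event
                       Supplier<String> runTool,     // execute the tool locally
                       Consumer<String> sendResult) { // send the custom tool result event
        if (permission == Permission.DENY) return; // neither run nor answer
        if (permission == Permission.ASK) {
            boolean allow = approve.getAsBoolean();
            confirm.accept(allow); // confirm before the tool runs
            if (!allow) return;    // run only a call you allow
        }
        sendResult.accept(runTool.get());
    }
}
```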

---

## Poll Events

```java
for (var event : client.beta().sessions().events().list(session.id()).autoPager()) {
    System.out.println(event.type() + ": " + event);
}
```

---

## Upload a File

```java
import com.anthropic.models.beta.files.FileUploadParams;
import com.anthropic.models.beta.sessions.BetaManagedAgentsFileResourceParams;
import java.nio.file.Path;

var dataCsv = Path.of("data.csv");

var file = client.beta().files().upload(FileUploadParams.builder()
    .file(dataCsv)
    .build());
System.out.println("File ID: " + file.id());

// Mount in a session
var session = client.beta().sessions().create(SessionCreateParams.builder()
    .agent(agent.id())
    .environmentId(environment.id())
    .asyncTools(BetaManagedAgentsSessionAsyncToolsEnabledParams.builder().build())
    .addResource(BetaManagedAgentsFileResourceParams.builder()
        .fileId(file.id())
        .mountPath("/data.csv")
        .build())
    .build());
```

### Add and Manage Resources on an Existing Session

```java
import com.anthropic.models.beta.sessions.resources.ResourceAddParams;
import com.anthropic.models.beta.sessions.resources.ResourceDeleteParams;

// Attach an additional file to an open session
var resource = client.beta().sessions().resources().add(session.id(), ResourceAddParams.builder()
    .betaManagedAgentsFileResourceParams(BetaManagedAgentsFileResourceParams.builder()
        .fileId(file.id())
        .build())
    .build());
System.out.println(resource.id()); // "sesrsc_01ABC..."

// List resources on the session - entries are a discriminated union
var listed = client.beta().sessions().resources().list(session.id());
for (var entry : listed.data()) {
    if (entry.isFile()) {
        var fileResource = entry.asFile();
        System.out.println(fileResource.id() + " " + fileResource._type());
    } else if (entry.isGitHubRepository()) {
        var repoResource = entry.asGitHubRepository();
        System.out.println(repoResource.id() + " " + repoResource._type());
    }
}

// Detach a resource
client.beta().sessions().resources().delete(resource.id(), ResourceDeleteParams.builder()
    .sessionId(session.id())
    .build());
```

---

## List and Download Session Files

```java
import com.anthropic.models.beta.files.FileListParams;
import java.nio.file.Files;
import java.nio.file.Path;
import java.nio.file.StandardCopyOption;

var outDir = Files.createDirectories(Path.of("session_files", session.id()));
var page = client.beta().files().list(FileListParams.builder()
    .scopeId(session.id())
    .addBeta("managed-agents-2026-04-01")
    .build());
for (var entry : page.autoPager()) {
    if (!entry.downloadable().orElse(false)) continue; // the list also holds the files you mounted
    // The agent or the uploader chose entry.filename(), so save by file ID.
    try (var download = client.files().download(entry.id())) {
        Files.copy(download.body(), outDir.resolve(entry.id()), StandardCopyOption.REPLACE_EXISTING);
    }
    System.out.println(entry.id() + " " + entry.filename());
}
```
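
Saving by file ID matters because a name like `../notes.txt` or an absolute path would make `outDir.resolve(...)` point outside the output directory. If you need the original names anyway, a minimal sketch of a check (`SafeNames` is hypothetical; it does not handle symlinks or two files sharing a name):

```java
import java.nio.file.InvalidPathException;
import java.nio.file.Path;
import java.util.Optional;

// Hypothetical helper, not part of the SDK
final class SafeNames {
    // Returns a path only when the name lands directly inside outDir
    static Optional<Path> resolveInside(Path outDir, String untrustedName) {
        Path base = outDir.toAbsolutePath().normalize();
        Path target;
        try {
            // normalize() collapses ".." segments so the parent check sees the real location
            target = base.resolve(untrustedName).normalize();
        } catch (InvalidPathException e) {
            return Optional.empty(); // not a legal path on this file system
        }
        return base.equals(target.getParent()) ? Optional.of(target) : Optional.empty();
    }
}
```

Falling back to the ID keeps every file: `SafeNames.resolveInside(outDir, entry.filename()).orElse(outDir.resolve(entry.id()))`.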

Output files can take a few seconds to appear in the list after the session goes idle (`shared/managed-agents-environments.md` § Session outputs).
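
A bounded retry is one way to wait out that delay. This sketch assumes you know roughly how many outputs to expect; `ListRetry` and its parameters are hypothetical, and the attempt count and pause are yours to tune.

```java
import java.time.Duration;
import java.util.List;
import java.util.function.Supplier;

// Hypothetical helper, not part of the SDK
final class ListRetry {
    // Re-fetches until minCount items appear or attempts run out; returns the last result
    static <T> List<T> untilCount(Supplier<List<T>> fetch, int minCount, int attempts, Duration pause)
            throws InterruptedException {
        List<T> items = fetch.get(); // first attempt, no wait
        for (int i = 1; i < attempts && items.size() < minCount; i++) {
            Thread.sleep(pause.toMillis());
            items = fetch.get();
        }
        return items;
    }
}
```

Have `fetch` return only downloadable entries; otherwise the files you mounted count toward `minCount` and end the wait early.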

---

## Session Management

```java
// List environments
var environments = client.beta().environments().list();

// Retrieve a specific environment
var env = client.beta().environments().retrieve(environment.id());

// Archive an environment (read-only, existing sessions continue)
client.beta().environments().archive(environment.id());

// Delete a session
client.beta().sessions().delete(session.id());

// Delete an environment (only if no sessions reference it)
client.beta().environments().delete(environment.id());
```

---

## Verify a Webhook

`unwrap` checks the signature and timestamp and parses the event, or throws `AnthropicWebhookException`. A client built with `fromEnv()` reads the secret from `ANTHROPIC_WEBHOOK_SIGNING_KEY`. Event types and retries are in `shared/managed-agents-webhooks.md`.

```java
import com.anthropic.core.UnwrapWebhookParams;
import com.anthropic.core.http.Headers;

var webhookEvent = client.beta().webhooks().unwrap(UnwrapWebhookParams.builder()
    .body(rawBody) // the request body as received, not re-serialized
    .headers(Headers.builder().putAll(requestHeaders).build()) // Map<String, List<String>>
    .build());
```
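
A sketch of where `rawBody` and `requestHeaders` could come from, assuming the JDK's built-in `com.sun.net.httpserver` and a UTF-8 body. `WebhookEndpoint` and the `verify` callback are hypothetical names; check `shared/managed-agents-webhooks.md` for how responses affect retries.

```java
import com.sun.net.httpserver.HttpHandler;
import java.io.IOException;
import java.io.InputStream;
import java.nio.charset.StandardCharsets;
import java.util.List;
import java.util.Map;
import java.util.function.BiPredicate;

// Hypothetical helper, not part of the SDK
final class WebhookEndpoint {
    // Reads the body once, unparsed, and maps the verdict to a status code
    static int process(InputStream body, Map<String, List<String>> headers,
                       BiPredicate<String, Map<String, List<String>>> verify) throws IOException {
        String rawBody = new String(body.readAllBytes(), StandardCharsets.UTF_8);
        return verify.test(rawBody, headers) ? 200 : 400;
    }

    // Adapter for HttpServer; its request headers are already a Map<String, List<String>>
    static HttpHandler handler(BiPredicate<String, Map<String, List<String>>> verify) {
        return exchange -> {
            try {
                int status = process(exchange.getRequestBody(), exchange.getRequestHeaders(), verify);
                exchange.sendResponseHeaders(status, -1); // -1: no response body
            } finally {
                exchange.close();
            }
        };
    }
}
```

`verify` would call `unwrap`, handle the event, and return `false` on `AnthropicWebhookException`. Parsing and re-serializing the JSON first can change whitespace or key order, and the signature check would then fail.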

---

## MCP Server Integration

```java
import com.anthropic.models.beta.agents.BetaManagedAgentsMcpToolsetParams;
import com.anthropic.models.beta.agents.BetaManagedAgentsUrlMcpServerParams;

// Agent declares MCP server (no auth here - auth goes in a vault)
var agent = client.beta().agents().create(AgentCreateParams.builder()
    .name("GitHub Assistant")
    .model(BetaManagedAgentsModel.of("claude-opus-5-6"))
    .addMcpServer(BetaManagedAgentsUrlMcpServerParams.builder()
        .name("github")
        .url("https://api.githubcopilot.com/mcp/")
        .build())
    .addTool(BetaManagedAgentsAgentToolset20260401Params.builder()
        .defaultConfig(BetaManagedAgentsAgentToolsetDefaultConfigParams.builder()
            .permissionPolicy(BetaManagedAgentsAutoPolicy.builder().build())
            .build())
        .addConfig(BetaManagedAgentsWebFetchToolConfigParams.builder().enabled(false).build())
        .addConfig(BetaManagedAgentsWebSearchToolConfigParams.builder().enabled(false).build())
        .build())
    .addTool(BetaManagedAgentsMcpToolsetParams.builder()
        .mcpServerName("github")
        .build())
    .build());

// Session attaches vault(s) containing credentials for those MCP server URLs
var session = client.beta().sessions().create(SessionCreateParams.builder()
    .agent(BetaManagedAgentsAgentParams.builder()
        .id(agent.id())
        .version(agent.version())
        .build())
    .environmentId(environment.id())
    .asyncTools(BetaManagedAgentsSessionAsyncToolsEnabledParams.builder().build())
    .addVaultId(vault.id())
    .build());
```

`vault` here is the object created under Vaults below. See `shared/managed-agents-tools.md` § Vaults for creating vaults and adding credentials.

---

## Vaults

```java
import com.anthropic.core.JsonValue;
import com.anthropic.models.beta.vaults.VaultCreateParams;
import com.anthropic.models.beta.vaults.credentials.BetaManagedAgentsMcpOAuthCreateParams;
import com.anthropic.models.beta.vaults.credentials.BetaManagedAgentsMcpOAuthRefreshParams;
import com.anthropic.models.beta.vaults.credentials.BetaManagedAgentsMcpOAuthRefreshUpdateParams;
import com.anthropic.models.beta.vaults.credentials.BetaManagedAgentsMcpOAuthUpdateParams;
import com.anthropic.models.beta.vaults.credentials.CredentialCreateParams;
import com.anthropic.models.beta.vaults.credentials.CredentialUpdateParams;
import java.time.OffsetDateTime;

// Create a vault
var vault = client.beta().vaults().create(VaultCreateParams.builder()
    .displayName("Alice")
    .metadata(VaultCreateParams.Metadata.builder()
        .putAdditionalProperty("external_user_id", JsonValue.from("usr_abc123"))
        .build())
    .build());
System.out.println(vault.id()); // "vlt_01ABC..."

// Add an OAuth credential
var credential = client.beta().vaults().credentials().create(vault.id(),
    CredentialCreateParams.builder()
        .displayName("Alice's Slack")
        .auth(BetaManagedAgentsMcpOAuthCreateParams.builder()
            .mcpServerUrl("https://mcp.slack.com/mcp")
            .accessToken("xoxp-...")
            .expiresAt(OffsetDateTime.parse("2026-04-15T00:00:00Z"))
            .refresh(BetaManagedAgentsMcpOAuthRefreshParams.builder()
                .tokenEndpoint("https://slack.com/api/oauth.v2.access")
                .clientId("1234567890.0987654321")
                .scope("channels:read chat:write")
                .refreshToken("xoxe-1-...")
                .clientSecretPostTokenEndpointAuth("abc123...")
                .build())
            .build())
        .build());

// Rotate the credential (e.g., after a token refresh)
client.beta().vaults().credentials().update(credential.id(),
    CredentialUpdateParams.builder()
        .vaultId(vault.id())
        .auth(BetaManagedAgentsMcpOAuthUpdateParams.builder()
            .accessToken("xoxp-new-...")
            .expiresAt(OffsetDateTime.parse("2026-05-15T00:00:00Z"))
            .refresh(BetaManagedAgentsMcpOAuthRefreshUpdateParams.builder()
                .refreshToken("xoxe-1-new-...")
                .build())
            .build())
        .build());

// Archive a vault
client.beta().vaults().archive(vault.id());
```

---

## GitHub Repository Integration

Mount a GitHub repository as a session resource. The resource carries its own authorization token; the vault holds the GitHub MCP credential:

```java
import com.anthropic.models.beta.sessions.BetaManagedAgentsGitHubRepositoryResourceParams;

var session = client.beta().sessions().create(SessionCreateParams.builder()
    .agent(agent.id())
    .environmentId(environment.id())
    .asyncTools(BetaManagedAgentsSessionAsyncToolsEnabledParams.builder().build())
    .addVaultId(vault.id())
    .addResource(BetaManagedAgentsGitHubRepositoryResourceParams.builder()
        .url("https://github.com/org/repo")
        .mountPath("/workspace/repo")
        .authorizationToken("ghp_your_github_token")
        .build())
    .build());
```

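For multiple repositories on the same session, build one resource entry per repository, each with its own mount path. This block only builds the list; attach the entries when you create the session: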

```java
import java.util.List;

var resources = List.of(
    SessionCreateParams.Resource.ofGitHubRepository(BetaManagedAgentsGitHubRepositoryResourceParams.builder()
        .url("https://github.com/org/frontend")
        .mountPath("/workspace/frontend")
        .authorizationToken("ghp_your_github_token")
        .build()),
    SessionCreateParams.Resource.ofGitHubRepository(BetaManagedAgentsGitHubRepositoryResourceParams.builder()
        .url("https://github.com/org/backend")
        .mountPath("/workspace/backend")
        .authorizationToken("ghp_your_github_token")
        .build()));
```

Rotating a repository's authorization token:

```java
import com.anthropic.models.beta.sessions.resources.ResourceUpdateParams;

var listed = client.beta().sessions().resources().list(session.id());
var repoResourceId = listed.data().get(0).asGitHubRepository().id();

client.beta().sessions().resources().update(repoResourceId, ResourceUpdateParams.builder()
    .sessionId(session.id())
    .authorizationToken("ghp_your_new_github_token")
    .build());
```
