# Message Batches - PHP

## Message Batches API

```php
$batch = $client->messages->batches->create(requests: [
    ['customID' => 'req-1', 'params' => ['model' => 'claude-opus-5-6', 'maxTokens' => 1024, 'messages' => [...]]],
    ['customID' => 'req-2', 'params' => [...]],
]);
// Poll until processing has ended; the 30-second interval is an arbitrary choice.
while ($client->messages->batches->retrieve($batch->id)->processingStatus !== 'ended') {
    sleep(30);
}

foreach ($client->messages->batches->resultsStream($batch->id) as $entry) {
    if ($entry->result->type === 'succeeded') {  // or 'errored', 'canceled', 'expired'
        echo $entry->customID, ': ', $entry->result->message->stopReason, "\n";
    }
}
```
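
Polling until `processingStatus === 'ended'` has no upper bound on the wait. A minimal sketch of a bounded poll, assuming `processingStatus` is a plain string as above: `waitForBatch()`, its parameters and defaults, and the fake `$retrieve` callback are hypothetical, not part of the SDK.

```php
<?php

// Hypothetical helper, not an SDK method. $retrieve returns the current batch object.
// The defaults (120 polls, 30 seconds apart) are arbitrary.
function waitForBatch(callable $retrieve, int $maxAttempts = 120, int $intervalSeconds = 30): object
{
    for ($attempt = 1; $attempt <= $maxAttempts; $attempt++) {
        $batch = $retrieve();
        if ($batch->processingStatus === 'ended') {
            return $batch;
        }
        // Skip the sleep after the final attempt.
        if ($attempt < $maxAttempts) {
            sleep($intervalSeconds);
        }
    }
    throw new RuntimeException("Batch had not ended after {$maxAttempts} polls");
}

// Stand-in for retrieve(); 'in_progress' is an assumed not-yet-ended status.
$statuses = ['in_progress', 'in_progress', 'ended'];
$fakeRetrieve = function () use (&$statuses): object {
    return (object) ['processingStatus' => array_shift($statuses)];
};

$done = waitForBatch($fakeRetrieve, intervalSeconds: 0);
echo $done->processingStatus, "\n";  // ended
```

With a real client, the callback would be `fn () => $client->messages->batches->retrieve($batch->id)`.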

Write the request key as `customID` or `custom_id`. A key spelled `customId` is sent exactly as written, so the request ends up with no `custom_id`. On a result, the property is `customID`. Results arrive in any order, so match them to requests on `$entry->customID`.

`resultsStream()` is the only results method; `results()` doesn't exist. `->beta->messages->batches` uses the same names and takes `betas:` on both `create()` and `resultsStream()`.
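
A minimal sketch of the key check and the matching step, assuming entries have the `customID` and `result` properties used above. `requestId()` and `matchResults()` are hypothetical helpers, and the plain objects stand in for what `resultsStream()` yields.

```php
<?php

// Hypothetical helper: accepts the two valid spellings and rejects anything else, such as 'customId'.
function requestId(array $request): string
{
    return $request['customID']
        ?? $request['custom_id']
        ?? throw new InvalidArgumentException("Request needs a 'customID' or 'custom_id' key");
}

// Hypothetical helper: maps each request ID to its result, in request order.
// A request with no matching entry keeps the value null.
function matchResults(array $requests, iterable $entries): array
{
    $matched = array_fill_keys(array_map('requestId', $requests), null);
    foreach ($entries as $entry) {
        $matched[$entry->customID] = $entry->result;
    }
    return $matched;
}

// 'params' is left out because only the IDs matter here.
$requests = [['customID' => 'req-1'], ['custom_id' => 'req-2']];

// Stand-in entries, deliberately out of order.
$entries = [
    (object) ['customID' => 'req-2', 'result' => (object) ['type' => 'errored']],
    (object) ['customID' => 'req-1', 'result' => (object) ['type' => 'succeeded']],
];

$matched = matchResults($requests, $entries);
foreach ($matched as $id => $result) {
    echo $id, ': ', $result?->type ?? 'missing', "\n";
}
// req-1: succeeded
// req-2: errored
```

Running `requestId()` over the requests before `create()` would catch a `customId` typo locally. This version holds every result in memory, so a large batch may be better handled entry by entry inside the `resultsStream()` loop.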

---

