# Client Options - PHP

## Timeouts and retries

`new Client()` has no `timeout:` or `maxRetries:` argument: both are options in `requestOptions:`. The SDK doesn't enforce `'timeout'`, so that option alone has no effect. To get a real timeout, set it on the HTTP client:

```php
use Anthropic\Client;
use GuzzleHttp\Client as GuzzleClient;

$client = new Client(requestOptions: [
    'transporter' => new GuzzleClient(['timeout' => 5.0]),  // seconds
    'maxRetries' => 2,  // the default
]);
```

`requestOptions:` also works per request, on `create()` and the other methods. A timed-out attempt is retried, so wall-clock time can reach the timeout times (`maxRetries` + 1), plus backoff: 15 seconds plus backoff with the values above. Once the retries are used up, the call throws `Anthropic\Core\Exceptions\APIConnectionException`.

On `createStream()`, the timeout limits only the wait for the response to start. To set it per request there, use `'streamingTransporter' => new GuzzleClient(['timeout' => 5.0, 'stream' => true])`, because `'transporter'` is ignored. Keep `'stream' => true`: without it, nothing arrives until the whole response has been received, and the timeout limits the whole stream. To limit a stall mid-stream, also set `'read_timeout'` on the Guzzle client; that error comes from the HTTP client, not the SDK.
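
A minimal sketch of per-request streaming timeouts, with both failure cases handled. The helper `streamWithTimeouts()` and the 30-second value are hypothetical. It also assumes that each event has a `type` property and that a failed read surfaces as a `\RuntimeException` (the class PSR-7 streams throw on read errors), so check both against your versions:

```php
use Anthropic\Client;
use Anthropic\Core\Exceptions\APIConnectionException;
use GuzzleHttp\Client as GuzzleClient;

// Hypothetical helper: prints each event type, returns false if the stream failed.
function streamWithTimeouts(Client $client, string $prompt): bool
{
    try {
        $stream = $client->messages->createStream(
            model: 'claude-opus-5-6',
            maxTokens: 1024,
            messages: [['role' => 'user', 'content' => $prompt]],
            requestOptions: [
                'streamingTransporter' => new GuzzleClient([
                    'timeout' => 5.0,        // wait for the response to start, in seconds
                    'read_timeout' => 30.0,  // stall mid-stream, in seconds (example value)
                    'stream' => true,        // deliver the body as it arrives
                ]),
            ],
        );

        foreach ($stream as $event) {
            echo $event->type, "\n";  // assumption: every event has a `type`
        }

        return true;
    } catch (APIConnectionException $e) {
        // Raised by the SDK, for example when no response started in time.
        error_log('Connection failed: ' . $e->getMessage());
    } catch (\RuntimeException $e) {
        // Assumption: a mid-stream read failure from the HTTP client has this class.
        error_log('Read failed: ' . $e->getMessage());
    }

    return false;
}
```

The second `catch` is there because catching `APIConnectionException` alone would miss the `'read_timeout'` error.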

## Request headers

For a key that isn't scoped to one workspace, pass `workspaceID:` on each `create()` call, or set the header for the whole client with a middleware. The middleware's header also reaches the tool runner and the Managed Agents methods, and a `workspaceID:` on a call still wins over it. Don't use the client's `extraHeaders` for this: the tool runner and the Managed Agents methods send their own `extraHeaders`, which replace the client's.

```php
use Anthropic\Client;
use Psr\Http\Message\RequestInterface;
use Psr\Http\Message\ResponseInterface;

$workspaceMiddleware = function (RequestInterface $request, callable $next): ResponseInterface {
    // Set the header only if it's missing, so a per-call workspaceID: still wins.
    if (!$request->hasHeader('anthropic-workspace-id')) {
        $request = $request->withHeader('anthropic-workspace-id', 'wrkspc_...');
    }

    return $next($request);
};

$client = new Client(requestOptions: ['middleware' => [$workspaceMiddleware]]);
```
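
The per-call alternative can be sketched as below. The helper `createInWorkspace()` and its parameters are hypothetical; only `workspaceID:` on `create()` comes from the description above:

```php
use Anthropic\Client;

// Hypothetical helper: sends one message in the given workspace.
function createInWorkspace(Client $client, string $workspaceId, string $prompt): object
{
    return $client->messages->create(
        model: 'claude-opus-5-6',
        maxTokens: 1024,
        messages: [['role' => 'user', 'content' => $prompt]],
        workspaceID: $workspaceId,  // wins over the middleware's header
    );
}
```

With a client that has the middleware, this lets most calls use the middleware's workspace while a few name another one.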

## Raw responses and headers

Methods called through `->raw` return the HTTP response. They take one array of the usual camelCase keys, not named arguments, and calling `parse()` on the response gives the normal result:

```php
use Anthropic\Client;

$client = new Client();

$response = $client->messages->raw->create([
    'model' => 'claude-opus-5-6',
    'maxTokens' => 1024,
    'messages' => [['role' => 'user', 'content' => 'Hello']],
]);

// Read the rate-limit headers from the HTTP response.
echo $response->getHeaderLine('anthropic-ratelimit-requests-remaining'), "\n";
echo $response->getHeaderLine('anthropic-ratelimit-tokens-reset'), "\n";
$message = $response->parse();  // the same result as $client->messages->create()
```

`$client->beta->messages->raw` works the same way, with `'betas'` as a key. There is no `withRawResponse()`. On an error, read the headers from the exception's `$e->response`.
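
A sketch that combines the beta call with the error path, reading the same header either way. The helper `requestsRemaining()` is hypothetical. It assumes that HTTP error statuses throw `Anthropic\Core\Exceptions\APIStatusException` and that `$e->response` may be null:

```php
use Anthropic\Client;
use Anthropic\Core\Exceptions\APIStatusException;

// Hypothetical helper: sends one beta request and returns the
// remaining-requests header, or '' if the header is absent.
function requestsRemaining(Client $client, array $betas): string
{
    $header = 'anthropic-ratelimit-requests-remaining';

    try {
        $response = $client->beta->messages->raw->create([
            'model' => 'claude-opus-5-6',
            'maxTokens' => 1024,
            'messages' => [['role' => 'user', 'content' => 'Hello']],
            'betas' => $betas,
        ]);

        return $response->getHeaderLine($header);
    } catch (APIStatusException $e) {  // assumption: the class for HTTP error statuses
        // Assumption: the response may be null, hence the nullsafe call.
        return $e->response?->getHeaderLine($header) ?? '';
    }
}
```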

## List paging

A list call returns a page, and `foreach` over a page yields pages, not items. Use `pagingEachItem()` to fetch every item, or `getItems()` for the current page only:

```php
// Yields every model across all pages.
foreach ($client->models->list()->pagingEachItem() as $model) {
    echo $model->id, "\n";
}
```
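
To work one page at a time, the two behaviors can be combined: `foreach` yields pages, and `getItems()` gives each page's items. The helper `modelIdsByPage()` is hypothetical, and the sketch assumes `getItems()` returns an array:

```php
use Anthropic\Client;

// Hypothetical helper: returns one list of model IDs per page.
function modelIdsByPage(Client $client): array
{
    $pages = [];

    foreach ($client->models->list() as $page) {  // each $page is a page, not a model
        // Assumption: getItems() returns an array.
        $pages[] = array_map(fn ($model) => $model->id, $page->getItems());
    }

    return $pages;
}
```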

`$client->models->retrieve($id)` fetches one model; its `maxInputTokens` is the context window.
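
A minimal sketch of that lookup. The helper `contextWindow()` is hypothetical, and the nullable return type is a cautious assumption in case the field is unset for a model:

```php
use Anthropic\Client;

// Hypothetical helper: returns the model's context window in tokens.
// Assumption: maxInputTokens is an int that may be null.
function contextWindow(Client $client, string $id): ?int
{
    return $client->models->retrieve($id)->maxInputTokens;
}
```

For example, `contextWindow($client, 'claude-opus-5-6')` avoids hard-coding the limit.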
