# Files API - PHP

## Files API

> **Out of beta.** Use `$client->files` with no beta header. This requires SDK 0.43.0 or later. `shared/beta-header-migration.md` explains how to migrate older code off `files-api-2025-04-14`.

```php
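use Anthropic\Client;
use Anthropic\Core\FileParam;

// Assumes the API key is in the ANTHROPIC_API_KEY environment variable.
$client = new Client(apiKey: getenv('ANTHROPIC_API_KEY'));

// Upload the file, wrapping the open handle in a FileParam.
$file = $client->files->upload(
    file: FileParam::fromResource(fopen('upload_me.txt', 'r'), contentType: 'text/plain'),
);

// Reference the uploaded file by its ID in a document block.
$message = $client->messages->create(
    model: 'claude-opus-5-6',
    maxTokens: 1024,
    messages: [['role' => 'user', 'content' => [
        ['type' => 'document', 'source' => ['type' => 'file', 'fileID' => $file->id]],
        ['type' => 'text', 'text' => 'Summarize this document.'],
    ]]],
);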
```

`file:` takes a `FileParam` or a string: a raw `fopen()` handle is a `TypeError`, and a plain string is uploaded as the file's contents, not opened as a path. For content already in memory, use `FileParam::fromString($content, 'name.txt', contentType: 'text/plain')`.
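
Because a path string would be uploaded as the file's contents, it can help to keep "upload from a path" in one place. A minimal sketch; `uploadFromPath` and its parameters are hypothetical names, not part of the SDK.

```php
<?php

use Anthropic\Core\FileParam;

/**
 * Hypothetical helper (not part of the SDK): uploads the file stored at $path.
 */
function uploadFromPath(object $client, string $path, string $contentType = 'text/plain'): object
{
    // Open the path here so it never reaches `file:` as a plain string.
    $handle = fopen($path, 'rb');
    if ($handle === false) {
        throw new RuntimeException("Cannot open {$path}");
    }

    // Wrap the handle: passing it to `file:` directly is a TypeError.
    return $client->files->upload(
        file: FileParam::fromResource($handle, contentType: $contentType),
    );
}
```

Call it as `$file = uploadFromPath($client, 'upload_me.txt');`. An unreadable path then fails locally, before any request is sent.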

### Set an expiry

`expiresInSeconds` sets when a file expires: a whole number of seconds from 3,600 (1 hour) to 7,776,000 (90 days), counted from the upload. It can't be changed later.
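
Since the value is fixed at upload, it may be worth computing and range-checking it first. A minimal sketch, assuming both bounds are inclusive; `expirySeconds` and the two constants are hypothetical names, not part of the SDK.

```php
<?php

// Hypothetical constants holding the documented range.
const MIN_EXPIRY_SECONDS = 3_600;      // 1 hour
const MAX_EXPIRY_SECONDS = 7_776_000;  // 90 days

/**
 * Hypothetical helper (not part of the SDK): converts days and hours
 * into a whole number of seconds and rejects out-of-range values.
 */
function expirySeconds(int $days = 0, int $hours = 0): int
{
    $seconds = $days * 86_400 + $hours * 3_600;

    // Assumption: both bounds are inclusive.
    if ($seconds < MIN_EXPIRY_SECONDS || $seconds > MAX_EXPIRY_SECONDS) {
        throw new InvalidArgumentException("Expiry of {$seconds}s is outside 1 hour to 90 days");
    }

    return $seconds;
}

echo expirySeconds(days: 1), "\n"; // prints 86400
```

The return value can be passed directly as `expiresInSeconds`.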

```php
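use Anthropic\Core\FileParam;

$content = 'Example report text.'; // placeholder in-memory content
$temporary = $client->files->upload(
    file: FileParam::fromString($content, 'report.txt', contentType: 'text/plain'),
    expiresInSeconds: 86400, // 1 day
);
// The nullsafe operator skips format() when the file has no expiry.
echo $temporary->expiresAt?->format(DATE_ATOM), "\n";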
```

`expiresAt` is `null` for a file with no expiry. Use `$client->files` with no beta header, as here: requests that send `files-api-2025-04-14` get the field back only when an expiry is set. A message that references an expired file fails. Expiry isn't a guaranteed-deletion control: before relying on it for data handling, read the File expiration section of `https://platform.claude.com/docs/en/build-with-claude/files.md`.
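
To avoid sending a message that references an expired file, one option is to check `expiresAt` first. A minimal sketch, assuming `expiresAt` is a `DateTimeInterface` or `null`; `isExpired`, the safety margin, and the sample dates are hypothetical, not part of the SDK.

```php
<?php

/**
 * Hypothetical helper (not part of the SDK): true when the file has expired
 * or will expire within $marginSeconds of $now.
 * Assumption: expiresAt is a DateTimeInterface, or null for no expiry.
 */
function isExpired(?DateTimeInterface $expiresAt, DateTimeInterface $now, int $marginSeconds = 60): bool
{
    if ($expiresAt === null) {
        return false; // no expiry was set at upload
    }

    // The margin covers a file that expires between this check and the request.
    return $expiresAt->getTimestamp() <= $now->getTimestamp() + $marginSeconds;
}

// Sample dates, for illustration only.
$now = new DateTimeImmutable('2025-01-02T00:00:00+00:00');
var_dump(isExpired(new DateTimeImmutable('2025-01-01T00:00:00+00:00'), $now)); // bool(true)
var_dump(isExpired(null, $now)); // bool(false)
```

With an uploaded file, call `isExpired($temporary->expiresAt, new DateTimeImmutable())`. Since the expiry can't be changed, a `true` result means uploading the content again. The check relies on the local clock, so still handle a failed request.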
