# OpenTelemetry Tracing - PHP

Code for the steps in `shared/opentelemetry.md`. Read that file first: it covers what to check before adding tracing, the install table, the option table, content modes, API tracing and its destinations, and the span reference.

## Register a tracer provider

This example prints each span to the console. Register the tracer provider before the first call that should be traced.

```php
use Anthropic\Client;
use OpenTelemetry\API\Trace\Propagation\TraceContextPropagator;
use OpenTelemetry\SDK\Sdk;
use OpenTelemetry\SDK\Trace\SpanExporter\ConsoleSpanExporterFactory;
use OpenTelemetry\SDK\Trace\SpanProcessor\SimpleSpanProcessor;
use OpenTelemetry\SDK\Trace\TracerProvider;

$tracerProvider = new TracerProvider(
    new SimpleSpanProcessor((new ConsoleSpanExporterFactory())->create()),
);
Sdk::builder()
    ->setTracerProvider($tracerProvider)
    // When configured in code, OpenTelemetry for PHP registers no propagator by default, so set one.
    ->setPropagator(TraceContextPropagator::getInstance())
    ->buildAndRegisterGlobal();

$client = new Client();
```
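
A missing propagator is easy to overlook because spans are still created. A minimal sketch of a startup check, assuming Composer's autoloader is already loaded: it registers a provider and a propagator, then confirms that the global propagator handles the `traceparent` header. The exporter-less provider and the exception message are illustrative choices.

```php
use OpenTelemetry\API\Globals;
use OpenTelemetry\API\Trace\Propagation\TraceContextPropagator;
use OpenTelemetry\SDK\Sdk;
use OpenTelemetry\SDK\Trace\TracerProvider;

// Assumption: Composer's autoloader is already loaded.
Sdk::builder()
    // Illustrative: no exporter, since only the propagator is checked here.
    ->setTracerProvider(new TracerProvider())
    ->setPropagator(TraceContextPropagator::getInstance())
    ->buildAndRegisterGlobal();

// fields() lists the header names the registered propagator reads and writes.
$fields = Globals::propagator()->fields();

if (!in_array('traceparent', $fields, true)) {
    throw new \RuntimeException('No W3C trace context propagator is registered.');
}
```
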

## Configure the SDK

```php
use Anthropic\Client;

// Use a specific tracer provider ($tracerProvider from the previous section) and record content.
$client = new Client(
    openTelemetry: ['tracerProvider' => $tracerProvider, 'traces' => ['contentMode' => 'content']],
);

// Turn spans off for one client.
$quietClient = new Client(openTelemetry: false);

// Set a conversation ID in the request options of one call.
$message = $client->messages->create(
    maxTokens: 1024,
    messages: [['role' => 'user', 'content' => 'Hello, Claude']],
    model: 'claude-opus-5-6',
    requestOptions: ['openTelemetry' => ['conversationId' => 'conv_42']],
);
```

## Connect API spans to your own traces

Call the SDK while one of your own spans is active, so your span contains the SDK span, which in turn contains the API span.

```php
use OpenTelemetry\API\Globals;

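// Assumes $client is a traced Client and $session is an existing session.
$tracer = Globals::tracerProvider()->getTracer('my-service');
$span = $tracer->spanBuilder('summarize_issues')->startSpan();
// Make the span current so spans started inside the try block become its children.
$scope = $span->activate();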

try {
    $client->beta->sessions->events->send(
        $session->id,
        events: [
            [
                'type' => 'user.message',
                'content' => [['type' => 'text', 'text' => 'Summarize the open issues']],
            ],
        ],
    );
} finally {
    $scope->detach();
    $span->end();
}
```
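
The nesting depends on `activate()`: a span started while another is active takes it as its parent. A minimal sketch that shows this without a network call, assuming Composer's autoloader is loaded. It swaps in an in-memory exporter, and `sdk_call_stand_in` is a hypothetical span that stands in for the SDK span.

```php
use OpenTelemetry\SDK\Trace\SpanExporter\InMemoryExporter;
use OpenTelemetry\SDK\Trace\SpanProcessor\SimpleSpanProcessor;
use OpenTelemetry\SDK\Trace\TracerProvider;

// Assumption: Composer's autoloader is already loaded.
$exporter = new InMemoryExporter();
$provider = new TracerProvider(new SimpleSpanProcessor($exporter));
$tracer = $provider->getTracer('my-service');

$parent = $tracer->spanBuilder('summarize_issues')->startSpan();
$scope = $parent->activate();

try {
    // Hypothetical stand-in for the span the SDK would start during a call.
    $tracer->spanBuilder('sdk_call_stand_in')->startSpan()->end();
} finally {
    $scope->detach();
    $parent->end();
}

// Spans are exported as they end, so the inner span comes first.
[$inner, $outer] = $exporter->getSpans();
$isNested = $inner->getParentSpanId() === $outer->getSpanId();
```

If the outer span is started but never activated, the inner span does not take it as its parent.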

Without the SDK (raw HTTP or another client), inject the active span's trace context into the request headers. The call modifies the `$headers` array in place:

`TraceContextPropagator::getInstance()->inject($headers)`
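
A minimal sketch of that call in context, assuming Composer's autoloader is loaded and the request is sent with cURL. The helper `withTraceContext` and the span name `call_claude` are hypothetical, and the standalone provider is only there to keep the example self-contained.

```php
use OpenTelemetry\API\Trace\Propagation\TraceContextPropagator;
use OpenTelemetry\API\Trace\SpanKind;
use OpenTelemetry\SDK\Trace\TracerProvider;

// Hypothetical helper: add trace context, then format as "Name: value" lines.
function withTraceContext(array $headers): array
{
    // Adds a traceparent entry when a valid span is active.
    TraceContextPropagator::getInstance()->inject($headers);

    $lines = [];
    foreach ($headers as $name => $value) {
        $lines[] = "{$name}: {$value}";
    }

    return $lines;
}

// Assumption: a standalone provider; a real app would use its registered one.
$provider = new TracerProvider();
$span = $provider->getTracer('my-service')
    ->spanBuilder('call_claude') // hypothetical span name
    ->setSpanKind(SpanKind::KIND_CLIENT)
    ->startSpan();
$scope = $span->activate();

try {
    $headerLines = withTraceContext(['content-type' => 'application/json']);
    // Send the request here, while the span is still open.
} finally {
    $scope->detach();
    $span->end();
}
```

Add the request's other headers to the input array, then pass `$headerLines` to `curl_setopt()` as `CURLOPT_HTTPHEADER`. Inject once per request, inside the active span: with no active span, no `traceparent` header is added.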

After the SDK setup, if you haven't already, offer to set up Claude API tracing when `shared/opentelemetry.md` -> SDK tracing vs API tracing calls for it.
