# Streaming - PHP

## Streaming

> **Requires SDK v0.5.0+.** v0.4.0 and earlier took a single `$params` array, so on those versions a call with named parameters throws `Unknown named parameter $model`. Upgrade with `composer require "anthropic-ai/sdk"`.

```php
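use Anthropic\Client;
use Anthropic\Messages\RawContentBlockDeltaEvent;
use Anthropic\Messages\TextDelta;

// Assumes the API key is in the ANTHROPIC_API_KEY environment variable.
$client = new Client(apiKey: getenv('ANTHROPIC_API_KEY') ?: null);

$stream = $client->messages->createStream(
    model: 'claude-opus-5-6',
    maxTokens: 64000,
    messages: [
        ['role' => 'user', 'content' => 'Write a haiku'],
    ],
);

foreach ($stream as $event) {
    // Print text deltas as they arrive; skip every other event and delta type.
    if ($event instanceof RawContentBlockDeltaEvent && $event->delta instanceof TextDelta) {
        echo $event->delta->text;
    }
}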
```

### The final message

Don't join deltas yourself. `MessageAccumulator` builds the complete message, including the parsed tool input, the stop reason, and usage:

```php
use Anthropic\Lib\Streaming\MessageAccumulator;

// Assumes $client is an Anthropic\Client and $tools holds your tool definitions.
$stream = $client->messages->createStream(
    model: 'claude-opus-5-6',
    maxTokens: 64000,
    tools: $tools,
    messages: [['role' => 'user', 'content' => 'Check the stock level of item A-100']],
);

$accumulator = MessageAccumulator::forMessages();  // for ->beta->messages: forBetaMessages()
foreach ($stream as $event) {
    $accumulator->accumulate($event);  // pass every event, not just the deltas
}
// Don't treat a partial message as the final one.
if (!$accumulator->isComplete()) {
    throw new RuntimeException('The stream ended early');
}

$message = $accumulator->message();
echo $message->usage->outputTokens, "\n";
```
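
To show text live and still get the final message, one loop can do both jobs. A minimal sketch using the SDK classes named on this page; the helper `streamAndCollect` and its `$onText` callback are hypothetical, not part of the SDK:

```php
<?php

use Anthropic\Lib\Streaming\MessageAccumulator;
use Anthropic\Messages\RawContentBlockDeltaEvent;
use Anthropic\Messages\TextDelta;

// Hypothetical helper (not an SDK function): forwards each text delta to
// $onText and returns the accumulated message once the stream ends.
function streamAndCollect(iterable $stream, callable $onText): object
{
    $accumulator = MessageAccumulator::forMessages();

    foreach ($stream as $event) {
        // The accumulator receives every event, whatever its type.
        $accumulator->accumulate($event);

        // Only text deltas go to the callback.
        if ($event instanceof RawContentBlockDeltaEvent && $event->delta instanceof TextDelta) {
            $onText($event->delta->text);
        }
    }

    if (!$accumulator->isComplete()) {
        throw new RuntimeException('The stream ended early');
    }

    return $accumulator->message();
}
```

For example, `$message = streamAndCollect($stream, function (string $text): void { echo $text; });` prints the text as it streams and leaves the full message in `$message`.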

Tool input that isn't valid JSON comes back empty on the accumulated message, so validate the input before running the tool. To show the input as it arrives, read `$event->delta->partialJSON` (`JSON` in capitals) when the delta is an `InputJSONDelta`. On `->beta->messages`, use the `Beta`-prefixed event and delta classes in `Anthropic\Beta\Messages`.
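
A minimal sketch of both steps, displaying fragments and validating the result. It assumes `InputJSONDelta` lives in `Anthropic\Messages` next to `TextDelta` and that empty input arrives as an empty array; the two helper functions and the `item_id` field are hypothetical:

```php
<?php

use Anthropic\Messages\InputJSONDelta;  // namespace is an assumption
use Anthropic\Messages\RawContentBlockDeltaEvent;

// Hypothetical helper: returns the raw JSON fragment of a tool input delta,
// or null for any other event. Fragments are for display, not for parsing.
function toolInputFragment(object $event): ?string
{
    if ($event instanceof RawContentBlockDeltaEvent && $event->delta instanceof InputJSONDelta) {
        return $event->delta->partialJSON;
    }

    return null;
}

// Hypothetical validator for a stock tool with one required string field, item_id.
// Returns a list of problems; an empty list means the input passed these checks.
function stockInputErrors(array $input): array
{
    // Assumption: input that was not valid JSON shows up as an empty array.
    if ($input === []) {
        return ['input is empty, possibly because it was not valid JSON'];
    }

    $itemId = $input['item_id'] ?? null;
    if (!is_string($itemId) || $itemId === '') {
        return ['item_id must be a non-empty string'];
    }

    return [];
}
```

Call `echo toolInputFragment($event) ?? '';` inside the `foreach` loop, then run the validator on the tool input from the accumulated message. An empty array is legitimate for a tool that takes no parameters, so check against each tool's required fields instead of rejecting empty input everywhere.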

`parsedOutput()` returns `null` on an accumulated message. To get a `StructuredOutputModel` (`Person` here), decode the text block yourself: `Person::fromArray(json_decode($block->text, true))`.
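
A minimal sketch of that decoding step. The `Person` class here is a hypothetical stand-in for your own `StructuredOutputModel`, `personFromContent` and the sample data are hypothetical, and it assumes text blocks have `type` set to `'text'`:

```php
<?php

// Hypothetical stand-in for your StructuredOutputModel, so the sketch runs alone.
final class Person
{
    public function __construct(public string $name, public int $age)
    {
    }

    public static function fromArray(array $data): self
    {
        return new self($data['name'], $data['age']);
    }
}

// Hypothetical helper: decodes the last text block into a Person.
function personFromContent(array $content): Person
{
    foreach (array_reverse($content) as $block) {
        // Assumption: text blocks expose type === 'text' and a text property.
        if ($block->type !== 'text') {
            continue;
        }

        // Throws JsonException on malformed JSON instead of returning null.
        $data = json_decode($block->text, true, 512, JSON_THROW_ON_ERROR);
        if (!is_array($data)) {
            throw new UnexpectedValueException('Expected a JSON object');
        }

        return Person::fromArray($data);
    }

    throw new RuntimeException('The message has no text block');
}

// Sample blocks standing in for the content of an accumulated message.
$content = [(object) ['type' => 'text', 'text' => '{"name": "Ada", "age": 36}']];
$person = personFromContent($content);
echo $person->name, "\n";  // prints "Ada"
```

Without `JSON_THROW_ON_ERROR`, `json_decode` returns `null` for truncated or malformed text, and the failure surfaces later and further from its cause.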

---

