# Managed Agents - PHP

> **Bindings not shown here:** This README covers the most common managed-agents flows for PHP. If you need a class, method, namespace, field, or behavior that isn't shown, fetch the PHP SDK repo **or the relevant docs page** from `shared/live-sources.md` rather than guess. Do not extrapolate from cURL shapes or another language's SDK.

> **Agents are persistent - create once, reference by ID.** Store the agent ID returned by `$client->beta->agents->create` and pass it to every subsequent `->sessions->create`; do not call `agents->create` in the request path. **Recommended:** define agents and environments as version-controlled files synced with `ant apply` - see `shared/anthropic-cli.md` (its live-docs URL is in `shared/live-sources.md`). The CLI owns the control plane (create/update); your code owns the data plane (sessions with the stored ID). The examples below show in-code creation for when you must provision programmatically; in production the create call belongs in setup, not in the request path.

## Installation

```bash
composer require "anthropic-ai/sdk" "guzzlehttp/guzzle"
```

The examples on this page need PHP SDK 1.0.0+; earlier versions require a `type:` argument on most `::with()` calls.

## Client Initialization

```php
use Anthropic\Client;

// Default - resolves credentials from the environment:
// ANTHROPIC_API_KEY, or ANTHROPIC_AUTH_TOKEN, or an `ant auth login` profile.
// Prefer this for local dev; don't hardcode a key.
$client = new Client();

// Explicit API key (only when you must inject a specific key)
$client = new Client(apiKey: 'your-api-key');
```

---

## Create an Environment

```php
$environment = $client->beta->environments->create(
    name: 'my-dev-env',
    config: ['type' => 'cloud', 'networking' => ['type' => 'limited', 'allow_package_managers' => true, 'allow_mcp_servers' => true]],
);
echo "Environment ID: {$environment->id}\n"; // env_...
```

---

## Create an Agent (required first step)

> Warning: **A session needs an agent that already exists.** `model`/`system`/`tools` are set on the agent object; a session can override them for that session only, with the `agent_with_overrides` form of `agent` (`shared/managed-agents-core.md` § Override agent configuration for a session). Create the agent first, once, with `$client->beta->agents->create()` - the session then takes `agent: $agent->id` or the typed `BetaManagedAgentsAgentParams::with(id: $agent->id, version: $agent->version)`.

### Minimal

The examples on this page turn both web tools off. Set `enabled` to true on `web_fetch` / `web_search` only when the job as described needs the web (a general-purpose or open-ended job stays off; tell the user how to switch it on) - see `shared/managed-agents-tools.md` § Agent Toolset. They also set the `auto` permission policy, under which a call can pause for your approval - the event loop under Stream Events answers it. When nobody is watching the run, answer `deny`; never answer `allow` to every paused call.

```php
use Anthropic\Beta\Agents\BetaManagedAgentsAgentToolset20260401Params;
use Anthropic\Beta\Agents\BetaManagedAgentsAgentToolsetDefaultConfigParams;
use Anthropic\Beta\Agents\BetaManagedAgentsAutoPolicy;
use Anthropic\Beta\Agents\BetaManagedAgentsWebFetchToolConfigParams;
use Anthropic\Beta\Agents\BetaManagedAgentsWebSearchToolConfigParams;

// 1. Create the agent (reusable, versioned)
$agent = $client->beta->agents->create(
    name: 'Coding Assistant',
    model: 'claude-opus-5-6',
    system: 'You are a helpful coding assistant.',
    tools: [
        BetaManagedAgentsAgentToolset20260401Params::with(
            defaultConfig: BetaManagedAgentsAgentToolsetDefaultConfigParams::with(
                permissionPolicy: BetaManagedAgentsAutoPolicy::with(),
            ),
            configs: [
                BetaManagedAgentsWebFetchToolConfigParams::with(enabled: false),
                BetaManagedAgentsWebSearchToolConfigParams::with(enabled: false),
            ],
        ),
    ],
);

// 2. Start a session
$session = $client->beta->sessions->create(
    agent: ['type' => 'agent', 'id' => $agent->id, 'version' => $agent->version],
    environmentID: $environment->id,
    asyncTools: ['type' => 'enabled'],
    title: 'Quickstart session',
);
echo "Session ID: {$session->id}\n";
// Swap 'default' for your workspace ID if the API key is not in the Default workspace
echo "Trace: https://platform.claude.com/workspaces/default/agents/sessions/{$session->id}\n";
```
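
In production, step 1 runs once at setup and only step 2 runs per request. A minimal sketch of the request path, assuming the IDs were stored in environment variables: the names `AGENT_ID`, `AGENT_VERSION`, `ENVIRONMENT_ID` and the helper `sessionArgs()` are hypothetical, and the version is assumed to be an integer.

```php
/**
 * Hypothetical helper: builds the named arguments for sessions->create
 * from IDs that were stored at setup time.
 */
function sessionArgs(array $env, string $title): array
{
    // Hypothetical variable names; fail loudly instead of creating a new agent
    foreach (['AGENT_ID', 'AGENT_VERSION', 'ENVIRONMENT_ID'] as $key) {
        if (($env[$key] ?? '') === '') {
            throw new RuntimeException("Missing {$key}; run agent setup first");
        }
    }

    return [
        'agent' => [
            'type' => 'agent',
            'id' => $env['AGENT_ID'],
            'version' => (int) $env['AGENT_VERSION'], // assumed to be an integer
        ],
        'environmentID' => $env['ENVIRONMENT_ID'],
        'asyncTools' => ['type' => 'enabled'],
        'title' => $title,
    ];
}

// Usage (string keys unpack as named arguments on PHP 8.1+):
// $session = $client->beta->sessions->create(...sessionArgs(getenv(), 'Request session'));
```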

### Updating an Agent

An update that changes the agent creates a new version; the agent object is immutable per version.

```php
$updatedAgent = $client->beta->agents->update(
    $agent->id,
    version: $agent->version,
    system: 'You are a helpful coding agent. Always write tests.',
);
echo "New version: {$updatedAgent->version}\n";

// List all versions
foreach ($client->beta->agents->versions->list($agent->id)->pagingEachItem() as $version) {
    echo "Version {$version->version}: {$version->updatedAt->format(DateTimeInterface::ATOM)}\n";
}

// Archive the agent
$archived = $client->beta->agents->archive($agent->id);
echo "Archived at: {$archived->archivedAt->format(DateTimeInterface::ATOM)}\n";
```

---

## Send a User Message

```php
$client->beta->sessions->events->send(
    $session->id,
    events: [
        [
            'type' => 'user.message',
            'content' => [['type' => 'text', 'text' => 'Review the auth module']],
        ],
    ],
);
```

> Tip: **Stream-first:** Open the stream *before* sending the message. The stream only delivers events that occur after it opens. See [Steering Patterns](../../shared/managed-agents-events.md#steering-patterns).

---

## Stream Events (SSE)

> Note: **Streaming transporter:** PHP's default buffered PSR-18 client never returns for the open-ended session event stream. Use a streaming Guzzle transporter for `streamStream()` calls - other calls keep the default client.

```php
use Anthropic\Beta\Sessions\Events\ManagedAgentsUserToolConfirmationEventParams;

$streamingClient = new GuzzleHttp\Client(['stream' => true]);

// Open the stream first, then send the user message
$stream = $client->beta->sessions->events->streamStream(
    $session->id,
    requestOptions: ['transporter' => $streamingClient],
);
$client->beta->sessions->events->send(
    $session->id,
    events: [
        [
            'type' => 'user.message',
            'content' => [['type' => 'text', 'text' => 'Summarize the repo README']],
        ],
    ],
);

foreach ($stream as $event) {
    match ($event->type) {
        'agent.message' => array_walk(
            $event->content,
            static fn($block) => $block->type === 'text' ? print($block->text) : null,
        ),
        'agent.tool_use' => print("\n[Using tool: {$event->name}]\n"),
        'session.error' => printf("\n[Error: %s]", $event->error?->message ?? 'unknown'),
        default => null,
    };
    if (in_array($event->type, ['agent.tool_use', 'agent.mcp_tool_use'], true) && $event->evaluatedPermission === 'ask') {
        // Paused for your decision (always_ask, or auto with no determination)
        $client->beta->sessions->events->send(
            $session->id,
            events: [
                ManagedAgentsUserToolConfirmationEventParams::with(
                    // you write approve(): ask a person or apply your own rule; deny when unattended
                    result: approve($event) ? 'allow' : 'deny',
                    toolUseID: $event->id,
                ),
            ],
        );
    }
    // requires_action: waiting on you, keep streaming
    if ($event->type === 'session.status_idle' && $event->stopReason->type !== 'requires_action') {
        break;
    }
    if ($event->type === 'session.status_terminated') {
        break;
    }
}
$stream->close();
```
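
The loop leaves `approve()` to you. One possible sketch for a CLI script, assuming that a terminal on stdin means a person is watching and that `agent.mcp_tool_use` events expose `name` like `agent.tool_use` events do; `isYes()` is a hypothetical helper.

```php
/** Hypothetical helper: only an explicit "y" counts as approval. */
function isYes(string|false $answer): bool
{
    return $answer !== false && strtolower(trim($answer)) === 'y';
}

/**
 * Asks a person at the terminal; denies when nobody can answer.
 *
 * @param resource|null $input defaults to stdin
 */
function approve(object $event, $input = null): bool
{
    $input ??= fopen('php://stdin', 'r');

    // Assumption: no terminal on the input means the run is unattended
    if (!stream_isatty($input)) {
        return false;
    }

    // Assumption: both tool-use event types carry a name
    echo "\nAllow tool '{$event->name}'? [y/N] ";
    return isYes(fgets($input));
}
```

Every path other than a typed `y` (empty line, end of input, no terminal) returns `false`, so the default answer is `deny`.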

### Reconnecting and Tailing

When reconnecting mid-session, open the stream first, list past events so you can dedupe against them, then tail live events. Answer paused calls as in the loop above, including any `ask` in the history that has no confirmation and no result.

```php
$stream = $client->beta->sessions->events->streamStream(
    $session->id,
    requestOptions: ['transporter' => $streamingClient],
);

// Stream is open and buffering. List history before tailing live.
$seenEventIds = [];
foreach ($client->beta->sessions->events->list($session->id)->pagingEachItem() as $event) {
    $seenEventIds[$event->id] = true;
}

// Tail live events, skipping anything already seen
foreach ($stream as $event) {
    if (isset($seenEventIds[$event->id])) {
        continue;
    }
    $seenEventIds[$event->id] = true;
    match ($event->type) {
        'agent.message' => array_walk(
            $event->content,
            static fn($block) => $block->type === 'text' ? print($block->text) : null,
        ),
        default => null,
    };
    // requires_action: keep streaming; answer each call at its own event, as under Stream Events
    if ($event->type === 'session.status_idle' && $event->stopReason->type !== 'requires_action') {
        break;
    }
}
$stream->close();
```
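
Finding the unanswered `ask` calls in the history can be sketched as a set difference. `pendingAsks()` is a hypothetical helper, and the event types `user.tool_confirmation`, `agent.tool_result`, `agent.mcp_tool_result` and the properties `toolUseID` / `mcpToolUseID` on listed events are assumptions; check them against the SDK before relying on this.

```php
/**
 * Hypothetical helper: returns tool calls that paused with `ask`
 * and have neither a confirmation nor a result in the history.
 */
function pendingAsks(iterable $history): array
{
    $asks = [];
    $answered = [];
    foreach ($history as $event) {
        if (in_array($event->type, ['agent.tool_use', 'agent.mcp_tool_use'], true)) {
            if ($event->evaluatedPermission === 'ask') {
                $asks[$event->id] = $event;
            }
        } elseif (in_array($event->type, ['user.tool_confirmation', 'agent.tool_result'], true)) {
            $answered[$event->toolUseID] = true; // assumed type and property names
        } elseif ($event->type === 'agent.mcp_tool_result') {
            $answered[$event->mcpToolUseID] = true; // assumed type and property names
        }
    }

    // Keep the asks whose ID never appeared among the answers
    return array_values(array_diff_key($asks, $answered));
}

// Usage:
// $pending = pendingAsks($client->beta->sessions->events->list($session->id)->pagingEachItem());
```

Collecting both sets before comparing them keeps the result independent of the order in which the history is listed.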

---

## Provide Custom Tool Result

Check the event's `evaluated_permission` (`$event->evaluatedPermission`) first: on `ask`, confirm the call before running the tool; on `deny`, do not run the tool and do not answer the call (`shared/managed-agents-tools.md` § Custom Tools).

```php
// $event is the agent.custom_tool_use event
$client->beta->sessions->events->send(
    $session->id,
    events: [
        [
            'type' => 'user.custom_tool_result',
            'customToolUseID' => $event->id,
            'content' => [['type' => 'text', 'text' => 'All 42 tests passed.']],
        ],
    ],
);
```
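
The permission check can be kept in one place. A minimal sketch with a hypothetical `customToolReply()` helper: `$confirm` is assumed to obtain and send the confirmation for an `ask` (returning `true` on allow), and `$run` is assumed to execute your tool and return its text output.

```php
/**
 * Hypothetical helper: returns the result event to send,
 * or null when the tool must not run.
 */
function customToolReply(object $event, callable $confirm, callable $run): ?array
{
    // deny: do not run the tool and send nothing
    if ($event->evaluatedPermission === 'deny') {
        return null;
    }

    // ask: run only after $confirm (assumed to send the confirmation) allows it
    if ($event->evaluatedPermission === 'ask' && !$confirm($event)) {
        return null;
    }

    return [
        'type' => 'user.custom_tool_result',
        'customToolUseID' => $event->id,
        'content' => [['type' => 'text', 'text' => $run($event)]],
    ];
}

// Usage:
// $reply = customToolReply($event, $confirm, $run);
// if ($reply !== null) {
//     $client->beta->sessions->events->send($session->id, events: [$reply]);
// }
```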

---

## Poll Events

```php
foreach ($client->beta->sessions->events->list($session->id)->pagingEachItem() as $event) {
    echo "{$event->type}: {$event->id}\n";
}
```

---

## Upload a File

```php
use Anthropic\Beta\Sessions\BetaManagedAgentsFileResourceParams;
use Anthropic\Core\FileParam;

$csvPath = 'data.csv';
$file = $client->files->upload(
    file: FileParam::fromResource(fopen($csvPath, 'r'), contentType: 'text/csv'),
);
echo "File ID: {$file->id}\n";

// Mount in a session
$session = $client->beta->sessions->create(
    agent: $agent->id,
    environmentID: $environment->id,
    asyncTools: ['type' => 'enabled'],
    resources: [
        BetaManagedAgentsFileResourceParams::with(
            fileID: $file->id,
            mountPath: '/data.csv',
        ),
    ],
);
```

### Add and Manage Resources on an Existing Session

```php
// Attach an additional file to an open session
$resource = $client->beta->sessions->resources->add(
    $session->id,
    type: 'file',
    fileID: $file->id,
);
echo "{$resource->id}\n"; // "sesrsc_01ABC..."

// List resources on the session
$listed = $client->beta->sessions->resources->list($session->id);
foreach ($listed->data as $entry) {
    if ($entry->type === 'memory_store') continue; // has no id
    echo "{$entry->id} {$entry->type}\n";
}

// Detach a resource
$client->beta->sessions->resources->delete($resource->id, sessionID: $session->id);
```

---

## List and Download Session Files

```php
$files = $client->beta->files->list(
    scopeID: 'sesn_abc123',
    betas: ['managed-agents-2026-04-01'],
);
$content = $client->beta->files->download($files->data[0]->id);
file_put_contents('output.txt', $content);
```

---

## Session Management

```php
// List environments
$environments = $client->beta->environments->list();

// Retrieve a specific environment
$env = $client->beta->environments->retrieve($environment->id);

// Archive an environment (read-only, existing sessions continue)
$client->beta->environments->archive($environment->id);

// Delete a session
$client->beta->sessions->delete($session->id);

// Delete an environment (only if no sessions reference it, so delete those first)
$client->beta->environments->delete($environment->id);
```

---

## Verify a Webhook

`$client->beta->webhooks->unwrap(file_get_contents('php://input'), getallheaders())` checks the signature against `ANTHROPIC_WEBHOOK_SIGNING_KEY` and returns the typed event, or throws `Anthropic\Core\Exceptions\WebhookException`. See `shared/managed-agents-webhooks.md`.
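
A minimal sketch of an endpoint around that call. `handleWebhook()` and `$onEvent` are hypothetical. It returns 400 when verification fails and 204 otherwise; any 2xx acknowledges a delivery.

```php
use Anthropic\Core\Exceptions\WebhookException;

/**
 * Hypothetical helper: verifies the delivery, hands the typed event
 * to $onEvent, and returns the HTTP status to send.
 */
function handleWebhook(object $webhooks, string $body, array $headers, callable $onEvent): int
{
    try {
        $event = $webhooks->unwrap($body, $headers);
    } catch (WebhookException) {
        return 400; // verification failed; the unverified payload is never processed
    }

    $onEvent($event);
    return 204; // any 2xx acknowledges the delivery
}

// Usage:
// http_response_code(handleWebhook(
//     $client->beta->webhooks,
//     file_get_contents('php://input'),
//     getallheaders(),
//     $onEvent,
// ));
```

Only `unwrap()` sits inside the `try`, so a failure in your own handler is not reported as a bad signature.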

---

## MCP Server Integration

```php
use Anthropic\Beta\Agents\BetaManagedAgentsAgentToolset20260401Params;
use Anthropic\Beta\Agents\BetaManagedAgentsAgentToolsetDefaultConfigParams;
use Anthropic\Beta\Agents\BetaManagedAgentsAutoPolicy;
use Anthropic\Beta\Agents\BetaManagedAgentsMCPToolsetParams;
use Anthropic\Beta\Agents\BetaManagedAgentsURLMCPServerParams;
use Anthropic\Beta\Agents\BetaManagedAgentsWebFetchToolConfigParams;
use Anthropic\Beta\Agents\BetaManagedAgentsWebSearchToolConfigParams;
use Anthropic\Beta\Sessions\BetaManagedAgentsAgentParams;

// Agent declares MCP server (no auth here - auth goes in a vault)
$agent = $client->beta->agents->create(
    name: 'GitHub Assistant',
    model: 'claude-opus-5-6',
    mcpServers: [
        BetaManagedAgentsURLMCPServerParams::with(
            name: 'github',
            url: 'https://api.githubcopilot.com/mcp/',
        ),
    ],
    tools: [
        BetaManagedAgentsAgentToolset20260401Params::with(
            defaultConfig: BetaManagedAgentsAgentToolsetDefaultConfigParams::with(
                permissionPolicy: BetaManagedAgentsAutoPolicy::with(),
            ),
            configs: [
                BetaManagedAgentsWebFetchToolConfigParams::with(enabled: false),
                BetaManagedAgentsWebSearchToolConfigParams::with(enabled: false),
            ],
        ),
        BetaManagedAgentsMCPToolsetParams::with(
            mcpServerName: 'github',
        ),
    ],
);

// Session attaches vault(s) containing credentials for those MCP server URLs
// ($vault is created under Vaults)
$session = $client->beta->sessions->create(
    agent: BetaManagedAgentsAgentParams::with(
        id: $agent->id,
        version: $agent->version,
    ),
    environmentID: $environment->id,
    asyncTools: ['type' => 'enabled'],
    vaultIDs: [$vault->id],
);
```

See `shared/managed-agents-tools.md` § Vaults for creating vaults and adding credentials.

---

## Vaults

```php
// Create a vault
$vault = $client->beta->vaults->create(
    displayName: 'Alice',
    metadata: ['external_user_id' => 'usr_abc123'],
);
echo $vault->id . "\n"; // "vlt_01ABC..."

// Add an OAuth credential
$credential = $client->beta->vaults->credentials->create(
    vaultID: $vault->id,
    displayName: "Alice's Slack",
    auth: [
        'type' => 'mcp_oauth',
        'mcp_server_url' => 'https://mcp.slack.com/mcp',
        'access_token' => 'xoxp-...',
        'expires_at' => '2026-04-15T00:00:00Z',
        'refresh' => [
            'token_endpoint' => 'https://slack.com/api/oauth.v2.access',
            'client_id' => '1234567890.0987654321',
            'scope' => 'channels:read chat:write',
            'refresh_token' => 'xoxe-1-...',
            'token_endpoint_auth' => [
                'type' => 'client_secret_post',
                'client_secret' => 'abc123...',
            ],
        ],
    ],
);

// Rotate the credential (e.g., after a token refresh)
$client->beta->vaults->credentials->update(
    $credential->id,
    vaultID: $vault->id,
    auth: [
        'type' => 'mcp_oauth',
        'access_token' => 'xoxp-new-...',
        'expires_at' => '2026-05-15T00:00:00Z',
        'refresh' => ['refresh_token' => 'xoxe-1-new-...'],
    ],
);

// Archive a vault
$client->beta->vaults->archive($vault->id);
```
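
When rotating, `expires_at` is an absolute timestamp, while OAuth token responses usually report a lifetime in seconds (`expires_in`). A small sketch of the conversion, assuming such a response; `rotationAuth()` is a hypothetical helper.

```php
/** Hypothetical helper: builds the `auth` argument for a credential rotation. */
function rotationAuth(string $accessToken, string $refreshToken, int $expiresIn, ?int $now = null): array
{
    $now ??= time();

    return [
        'type' => 'mcp_oauth',
        'access_token' => $accessToken,
        // UTC timestamp in the same format as the expires_at values used when creating the credential
        'expires_at' => gmdate('Y-m-d\TH:i:s\Z', $now + $expiresIn),
        'refresh' => ['refresh_token' => $refreshToken],
    ];
}

// Usage ($token is an assumed decoded OAuth token response):
// $client->beta->vaults->credentials->update(
//     $credential->id,
//     vaultID: $vault->id,
//     auth: rotationAuth($token['access_token'], $token['refresh_token'], $token['expires_in']),
// );
```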

---

## GitHub Repository Integration

Mount a GitHub repository as a session resource. The repository's token goes in `authorization_token`; the vault holds the GitHub MCP credential:

```php
$session = $client->beta->sessions->create(
    agent: $agent->id,
    environmentID: $environment->id,
    asyncTools: ['type' => 'enabled'],
    vaultIDs: [$vault->id],
    resources: [
        [
            'type' => 'github_repository',
            'url' => 'https://github.com/org/repo',
            'mount_path' => '/workspace/repo',
            'authorization_token' => 'ghp_your_github_token',
        ],
    ],
);
```

To mount multiple repositories on the same session, give each its own `mount_path` and pass the list as `resources: $resources`:

```php
$resources = [
    [
        'type' => 'github_repository',
        'url' => 'https://github.com/org/frontend',
        'mount_path' => '/workspace/frontend',
        'authorization_token' => 'ghp_your_github_token',
    ],
    [
        'type' => 'github_repository',
        'url' => 'https://github.com/org/backend',
        'mount_path' => '/workspace/backend',
        'authorization_token' => 'ghp_your_github_token',
    ],
];
```
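
The same list can be built without hardcoding the token. A sketch, assuming each repository mounts at `/workspace/<repo name>` and the token lives in a `GITHUB_TOKEN` environment variable; both that name and `githubResources()` are hypothetical.

```php
/** Hypothetical helper: one github_repository resource per URL. */
function githubResources(array $urls, string $token): array
{
    return array_map(
        static fn(string $url): array => [
            'type' => 'github_repository',
            'url' => $url,
            // Assumption: mount under /workspace using the last URL segment
            'mount_path' => '/workspace/' . basename($url),
            'authorization_token' => $token,
        ],
        $urls,
    );
}

// Usage (GITHUB_TOKEN is an assumed variable name):
// $resources = githubResources(
//     ['https://github.com/org/frontend', 'https://github.com/org/backend'],
//     getenv('GITHUB_TOKEN') ?: throw new RuntimeException('GITHUB_TOKEN is not set'),
// );
```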

Rotating a repository's authorization token:

```php
$listed = $client->beta->sessions->resources->list($session->id);
$repoResourceId = $listed->data[0]->id;

$client->beta->sessions->resources->update(
    $repoResourceId,
    sessionID: $session->id,
    authorizationToken: 'ghp_your_new_github_token',
);
```
