# Message Batches API - Python

The Batches API (`POST /v1/messages/batches`) processes Messages API requests asynchronously at 50% of standard prices.
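
To see what the discount means in dollars, here is a minimal sketch. The helper name and the per-million-token prices are hypothetical placeholders (check current pricing for your model), and it ignores the separate rates for cached tokens.

```python
BATCH_DISCOUNT = 0.5  # Batches are billed at 50% of standard prices


def estimate_batch_cost(input_tokens, output_tokens, input_price, output_price):
    """Hypothetical helper: prices are standard USD rates per million tokens."""
    standard_cost = (input_tokens * input_price + output_tokens * output_price) / 1_000_000
    return standard_cost * BATCH_DISCOUNT


# Assumed example prices: $3 input / $15 output per million tokens
print(estimate_batch_cost(2_000_000, 500_000, 3.0, 15.0))  # 6.75
```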

## Key Facts

- Up to 100,000 requests or 256 MB per batch
- Most batches complete within 1 hour; requests not processed within 24 hours expire
- Results are available for 29 days after the batch is created
- 50% cost reduction on all token usage
- Most Messages API features are supported (vision, tools, caching, etc.)
- A batch request can't set `stream`, `speed`, `fallbacks`, or `max_tokens: 0`, and can't use async tools (the wait tool, or `status` on a `tool_result`)
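
A workload larger than either limit has to be split across several batches. Below is a minimal sketch: `chunk_requests` is a hypothetical helper, requests are assumed to be JSON-serializable dicts, and the 250 MB budget is an assumed safety margin because the local size estimate may not match the exact request body.

```python
import json

MAX_REQUESTS = 100_000
MAX_BYTES = 250_000_000  # Assumed headroom below the 256 MB limit


def chunk_requests(requests, max_requests=MAX_REQUESTS, max_bytes=MAX_BYTES):
    """Hypothetical helper: yield lists of requests that fit both limits."""
    chunk, chunk_bytes = [], 0
    for request in requests:
        # Approximate serialized size of this request
        size = len(json.dumps(request).encode("utf-8"))
        if size > max_bytes:
            raise ValueError(f"{request['custom_id']} is too large for one batch")
        # Flush the current chunk if adding this request would break a limit
        if chunk and (len(chunk) >= max_requests or chunk_bytes + size > max_bytes):
            yield chunk
            chunk, chunk_bytes = [], 0
        chunk.append(request)
        chunk_bytes += size
    if chunk:
        yield chunk
```

Each yielded list can then be passed as `requests=` to its own `client.messages.batches.create(...)` call.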

---

## Create a Batch

```python
import anthropic
from anthropic.types.message_create_params import MessageCreateParamsNonStreaming
from anthropic.types.messages.batch_create_params import Request

client = anthropic.Anthropic()

message_batch = client.messages.batches.create(
    requests=[
        Request(
            custom_id="request-1",
            params=MessageCreateParamsNonStreaming(
                model="claude-opus-5-6",
                max_tokens=16000,
                messages=[{"role": "user", "content": "Summarize climate change impacts"}]
            )
        ),
        Request(
            custom_id="request-2",
            params=MessageCreateParamsNonStreaming(
                model="claude-opus-5-6",
                max_tokens=16000,
                messages=[{"role": "user", "content": "Explain quantum computing basics"}]
            )
        ),
    ]
)

print(f"Batch ID: {message_batch.id}")
print(f"Status: {message_batch.processing_status}")
```
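
Catching unsupported parameters locally is cheaper than waiting for a batch to come back with errors. This sketch checks the restrictions listed under Key Facts, plus duplicate `custom_id` values. `preflight` is a hypothetical helper, it assumes requests and content blocks are plain dicts, and it does not try to detect the wait tool.

```python
UNSUPPORTED_KEYS = ("stream", "speed", "fallbacks")


def preflight(requests):
    """Hypothetical helper: return (custom_id, problem) pairs; empty means none found."""
    problems, seen = [], set()
    for request in requests:
        custom_id, params = request["custom_id"], request["params"]
        if custom_id in seen:
            problems.append((custom_id, "duplicate custom_id"))
        seen.add(custom_id)
        # Conservative assumption: flag these keys whatever their value
        for key in UNSUPPORTED_KEYS:
            if key in params:
                problems.append((custom_id, f"unsupported parameter: {key}"))
        if params.get("max_tokens") == 0:
            problems.append((custom_id, "max_tokens must not be 0"))
        for message in params.get("messages", []):
            if isinstance(message["content"], str):
                continue  # Plain-text messages have no content blocks to inspect
            for block in message["content"]:
                if block.get("type") == "tool_result" and "status" in block:
                    problems.append((custom_id, "tool_result must not set status"))
    return problems
```

An empty list is not a guarantee the API will accept every request; it only rules out these known cases.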

---

## Poll for Completion

```python
import time

while True:
    batch = client.messages.batches.retrieve(message_batch.id)
    if batch.processing_status == "ended":
        break
    print(f"Status: {batch.processing_status}, processing: {batch.request_counts.processing}")
    time.sleep(60)

print("Batch complete!")
print(f"Succeeded: {batch.request_counts.succeeded}")
print(f"Errored: {batch.request_counts.errored}")
```
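
A fixed-interval loop with no exit condition can block forever. One possible variant adds exponential backoff and a client-side deadline. `wait_for_batch` is a hypothetical helper, and the delay values and 25-hour default (slightly past the 24-hour window) are assumptions to tune.

```python
import time


def wait_for_batch(client, batch_id, timeout=25 * 3600, first_delay=10.0, max_delay=300.0):
    """Hypothetical helper: poll until the batch ends or `timeout` seconds pass."""
    deadline = time.monotonic() + timeout
    delay = first_delay
    while True:
        batch = client.messages.batches.retrieve(batch_id)
        if batch.processing_status == "ended":
            return batch
        remaining = deadline - time.monotonic()
        if remaining <= 0:
            raise TimeoutError(f"Batch {batch_id} still {batch.processing_status}")
        time.sleep(min(delay, remaining))  # Never sleep past the deadline
        delay = min(delay * 2, max_delay)  # Double the delay, up to the cap
```

Usage: `batch = wait_for_batch(client, message_batch.id)`. A `TimeoutError` only stops the local wait; the batch itself is not canceled.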

---

## Retrieve Results

> **Note:** The example below uses `match/case` syntax, which requires Python 3.10+. On earlier versions, use an `if/elif` chain instead. Results may not come back in request order, so match them by `custom_id`.

```python
for result in client.messages.batches.results(message_batch.id):
    match result.result.type:
        case "succeeded":
            msg = result.result.message
            text = next((b.text for b in msg.content if b.type == "text"), "")
            print(f"[{result.custom_id}] {text[:100]}")
        case "errored":
            api_error = result.result.error.error
            if api_error.type == "invalid_request_error":
                print(f"[{result.custom_id}] Validation error - fix request and retry")
            else:
                print(f"[{result.custom_id}] Server error - safe to retry")
        case "canceled":
            print(f"[{result.custom_id}] Canceled")
        case "expired":
            print(f"[{result.custom_id}] Expired - resubmit")
```
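
The same branching can be written as an `if/elif` chain for Python versions before 3.10. This sketch groups results by next action instead of printing them. `triage_results` and its bucket names are hypothetical, and treating every non-validation error as retryable is a simplifying assumption.

```python
def triage_results(results):
    """Hypothetical helper: bucket batch results by what to do next."""
    buckets = {"succeeded": {}, "fix": [], "retry": [], "canceled": []}
    for result in results:
        outcome = result.result
        if outcome.type == "succeeded":
            # Keep the first text block, or "" if there is none
            text = next((b.text for b in outcome.message.content if b.type == "text"), "")
            buckets["succeeded"][result.custom_id] = text
        elif outcome.type == "errored":
            is_invalid = outcome.error.error.type == "invalid_request_error"
            # Assumption: any other error type is worth retrying
            buckets["fix" if is_invalid else "retry"].append(result.custom_id)
        elif outcome.type == "expired":
            buckets["retry"].append(result.custom_id)
        elif outcome.type == "canceled":
            buckets["canceled"].append(result.custom_id)
    return buckets
```

Usage: `buckets = triage_results(client.messages.batches.results(message_batch.id))`, then resubmit the original requests whose IDs are in `buckets["retry"]` as a new batch.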

---

## Cancel a Batch

```python
cancelled = client.messages.batches.cancel(message_batch.id)
print(f"Status: {cancelled.processing_status}")  # "canceling"
```
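
Cancellation is not immediate, so final counts are only meaningful once the batch has ended. A minimal sketch, where `cancel_and_wait` is a hypothetical helper and the 10-second interval is an assumption:

```python
import time


def cancel_and_wait(client, batch_id, poll_interval=10.0):
    """Hypothetical helper: request cancellation, then poll until the batch ends."""
    batch = client.messages.batches.cancel(batch_id)
    while batch.processing_status != "ended":
        time.sleep(poll_interval)
        batch = client.messages.batches.retrieve(batch_id)
    return batch
```

Requests that finished before the cancellation took effect may still appear as `succeeded`, so check `batch.request_counts` and the results before resubmitting anything.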

---

## List Batches (auto-pagination)

Iterating the return value of any `list()` call auto-paginates across all pages; `limit` sets the page size, not the total. Do not index into `.data` if you want the full set, since it holds only the current page:

```python
for batch in client.messages.batches.list(limit=20):
    print(batch.id, batch.processing_status)
```

For manual control, keep the object `list()` returns (call it `first_page`) and use `first_page.has_next_page()` / `first_page.get_next_page()` / `first_page.next_page_info()`; `first_page.data` holds the current page's items and `first_page.last_id` is the cursor.
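
Manual paging is useful when you want to cap how many pages are fetched. A minimal sketch using the page methods above; `collect_batch_ids` and its default page counts are hypothetical.

```python
def collect_batch_ids(client, page_size=20, max_pages=3):
    """Hypothetical helper: fetch at most `max_pages` pages; return (ids, cursor)."""
    page = client.messages.batches.list(limit=page_size)
    ids = []
    for page_number in range(1, max_pages + 1):
        ids.extend(batch.id for batch in page.data)  # Current page only
        if page_number == max_pages or not page.has_next_page():
            break
        page = page.get_next_page()
    return ids, page.last_id
```

The returned cursor can be passed as `after_id` to a later `list()` call to continue from where this one stopped.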

---

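## Batch with Prompt Caching

Give every request an identical prefix and mark its last block with `cache_control`. Batch requests are processed asynchronously and concurrently, so cache hits are best-effort rather than guaranteed.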

```python
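# Placeholder inputs (hypothetical): replace with your own document and questions
large_document_text = "<full document text>"  # Must meet the model's minimum cacheable length
questions = ["What are the major themes?", "How does the narrator change?"]

shared_system = [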
    {"type": "text", "text": "You are a literary analyst."},
    {
        "type": "text",
        "text": large_document_text,  # Shared across all requests
        "cache_control": {"type": "ephemeral"}
    }
]

message_batch = client.messages.batches.create(
    requests=[
        Request(
            custom_id=f"analysis-{i}",
            params=MessageCreateParamsNonStreaming(
                model="claude-opus-5-6",
                max_tokens=16000,
                system=shared_system,
                messages=[{"role": "user", "content": question}]
            )
        )
        for i, question in enumerate(questions)
    ]
)
```
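
To check how much of the shared prefix was actually served from cache, you can total the usage fields on the succeeded results. In this sketch `cache_summary` is a hypothetical helper and `read_ratio` is one reasonable definition of a hit rate, not an API-provided metric.

```python
def cache_summary(results):
    """Hypothetical helper: total input-token usage across succeeded results."""
    totals = {"read": 0, "written": 0, "uncached": 0}
    for result in results:
        if result.result.type != "succeeded":
            continue  # Only succeeded results carry a message with usage
        usage = result.result.message.usage
        # The cache fields may be None, so default them to 0
        totals["read"] += usage.cache_read_input_tokens or 0
        totals["written"] += usage.cache_creation_input_tokens or 0
        totals["uncached"] += usage.input_tokens
    all_input = sum(totals.values())
    # Share of all input tokens that were read from cache
    totals["read_ratio"] = totals["read"] / all_input if all_input else 0.0
    return totals
```

Usage, once the batch has ended: `cache_summary(client.messages.batches.results(message_batch.id))`.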

---

## Full End-to-End Example

```python
import time

import anthropic
from anthropic.types.message_create_params import MessageCreateParamsNonStreaming
from anthropic.types.messages.batch_create_params import Request

client = anthropic.Anthropic()

# 1. Prepare requests
items_to_classify = [
    "The product quality is excellent!",
    "Terrible customer service, never again.",
    "It's okay, nothing special.",
]

requests = [
    Request(
        custom_id=f"classify-{i}",
        params=MessageCreateParamsNonStreaming(
            model="claude-haiku-5-5",
            # Claude Haiku 5.5 thinks by default, and thinking counts toward max_tokens
            max_tokens=1024,
            output_config={"effort": "low"},
            messages=[{
                "role": "user",
                "content": f"Classify as positive/negative/neutral (one word): {text}"
            }]
        )
    )
    for i, text in enumerate(items_to_classify)
]

# 2. Create batch
batch = client.messages.batches.create(requests=requests)
print(f"Created batch: {batch.id}")

# 3. Wait for completion
while True:
    batch = client.messages.batches.retrieve(batch.id)
    if batch.processing_status == "ended":
        break
    time.sleep(10)

# 4. Collect results
results = {}
for result in client.messages.batches.results(batch.id):
    if result.result.type == "succeeded":
        msg = result.result.message
        results[result.custom_id] = next((b.text for b in msg.content if b.type == "text"), "")

for custom_id, classification in sorted(results.items()):
    print(f"{custom_id}: {classification}")
```
