# Files API - Python

The Files API lets you upload a file once and use it in many Messages API requests. Reference the file by its `file_id` in a content block instead of re-sending its contents on every call.

The Files API is out of beta: use `client.files` with no beta header. This requires SDK 0.124.0 or later. `shared/beta-header-migration.md` explains how to migrate older code off `files-api-2025-04-14`.
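
One way to check the version requirement at startup is sketched here. `supports_client_files` is a hypothetical helper (not part of the SDK), and it assumes a `major.minor.patch` version string, ignoring any pre-release suffix.

```python
import re

MIN_SDK_VERSION = (0, 124, 0)


def supports_client_files(version: str) -> bool:
    """Hypothetical helper: True if `version` is 0.124.0 or later."""
    # Assumption: the version starts with major.minor.patch; any suffix is ignored
    match = re.match(r"(\d+)\.(\d+)\.(\d+)", version)
    if match is None:
        raise ValueError(f"Unrecognized version string: {version!r}")
    return tuple(int(part) for part in match.groups()) >= MIN_SDK_VERSION
```

Call it as `supports_client_files(anthropic.__version__)`. It compares integer tuples because plain string comparison would rank `"0.99.0"` above `"0.124.0"`.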

## Key Facts

- Maximum file size: 500 MB
- Total storage: 1 TB per organization
- Files persist until deleted or until their optional expiry
- File operations (upload, list, delete) are free; content used in messages is billed as input tokens
- Not available on Amazon Bedrock or Google Vertex AI
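
The size limit can be checked locally before sending any bytes. This is a minimal sketch: `check_upload_size` is a hypothetical helper, and it assumes "500 MB" means 500,000,000 bytes (the smaller, more conservative reading).

```python
from pathlib import Path

# Assumption: 500 MB is read as decimal megabytes
MAX_FILE_BYTES = 500 * 1000 * 1000


def check_upload_size(path, max_bytes: int = MAX_FILE_BYTES) -> int:
    """Hypothetical helper: return the file size, or raise if it exceeds the limit."""
    size = Path(path).stat().st_size
    if size > max_bytes:
        raise ValueError(f"{path} is {size} bytes; the limit is {max_bytes}")
    return size
```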

---

## Upload a File

The `file` argument accepts a `(filename, content, content_type)` tuple, an open binary file object, or a `pathlib.Path` (or any `PathLike`). When you pass a path, the SDK reads the file for you, and the read is async-safe with `AsyncAnthropic`.

```python
import anthropic
from pathlib import Path

client = anthropic.Anthropic()

uploaded = client.files.upload(
    file=("report.pdf", open("report.pdf", "rb"), "application/pdf"),
)
# or: client.files.upload(file=Path("report.pdf"))
print(f"File ID: {uploaded.id}")
print(f"Size: {uploaded.size_bytes} bytes")
```
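
Because paths are async-safe, several uploads can run concurrently. A minimal sketch, assuming `client` is an `AsyncAnthropic` instance whose `files.upload` is awaitable; `upload_all` is a hypothetical helper name.

```python
import asyncio
from pathlib import Path


async def upload_all(client, paths) -> list:
    """Hypothetical helper: upload files concurrently and return their IDs."""
    # Assumption: client is an AsyncAnthropic instance
    uploads = await asyncio.gather(
        *(client.files.upload(file=Path(p)) for p in paths)
    )
    # gather returns results in the same order as its inputs
    return [u.id for u in uploads]
```

Run it with `asyncio.run(upload_all(anthropic.AsyncAnthropic(), ["a.pdf", "b.pdf"]))` (file names are placeholders). If one upload raises, others may already have completed, so list and clean up leftovers if that matters.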

### Set an Expiry

`expires_in_seconds` sets when a file expires: a whole number of seconds from 3,600 (1 hour) to 7,776,000 (90 days), counted from the upload. It can't be changed later.

```python
temporary = client.files.upload(
    file=Path("report.pdf"),
    expires_in_seconds=86400,
)
print(f"Expires at: {temporary.expires_at}")
```

`expires_at` is `None` for a file with no expiry. Use `client.files` with no beta header, as here: requests that send `files-api-2025-04-14` receive `expires_at` only when an expiry is set. A message that references an expired file fails. Expiry isn't a guaranteed-deletion control: before relying on it for data handling, read the "File expiration" section of `https://platform.claude.com/docs/en/build-with-claude/files.md`.
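
The expiry rules can be sketched as two small checks: one validates the allowed range before upload, the other tests a file before referencing it in a message. Both `expiry_seconds` and `is_expired` are hypothetical helpers, and the sketch assumes the SDK returns `expires_at` as a timezone-aware `datetime` (or `None`).

```python
from datetime import datetime, timedelta, timezone

MIN_EXPIRY = 3_600      # 1 hour
MAX_EXPIRY = 7_776_000  # 90 days


def expiry_seconds(ttl: timedelta) -> int:
    """Hypothetical helper: convert a timedelta to a valid expires_in_seconds value."""
    seconds = int(ttl.total_seconds())  # drop any fractional second
    if not MIN_EXPIRY <= seconds <= MAX_EXPIRY:
        raise ValueError(f"expiry must be {MIN_EXPIRY}-{MAX_EXPIRY}s, got {seconds}")
    return seconds


def is_expired(file, now=None) -> bool:
    """Hypothetical helper: True if the file has an expiry that has passed."""
    if file.expires_at is None:  # no expiry was set
        return False
    # Assumption: expires_at is a timezone-aware datetime
    return file.expires_at <= (now or datetime.now(timezone.utc))
```

For example, pass `expires_in_seconds=expiry_seconds(timedelta(days=1))` to `client.files.upload`, and re-upload when `is_expired(temporary)` is true.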

---

## Use a File in Messages

### PDF / Text Document

```python
response = client.messages.create(
    model="claude-opus-5-6",
    max_tokens=16000,
    messages=[{
        "role": "user",
        "content": [
            {"type": "text", "text": "Summarize the key findings in this report."},
            {
                "type": "document",
                "source": {"type": "file", "file_id": uploaded.id},
                "title": "Q4 Report",           # optional
                "citations": {"enabled": True}   # optional, enables citations
            }
        ]
    }],
)
for block in response.content:
    if block.type == "text":
        print(block.text)
```
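
With citations enabled, the supporting passages come back attached to the response's text blocks. A minimal sketch for reading them, assuming each text block has a `citations` list (or `None`) whose entries carry `cited_text`; `collect_citations` is a hypothetical helper.

```python
def collect_citations(response) -> list:
    """Hypothetical helper: return (claim, cited passage) pairs from a response."""
    pairs = []
    for block in response.content:
        if block.type != "text":
            continue
        # Assumption: uncited text blocks have citations set to None or an empty list
        for citation in block.citations or []:
            pairs.append((block.text, citation.cited_text))
    return pairs
```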

### Image

```python
image_file = client.files.upload(
    file=("photo.png", open("photo.png", "rb"), "image/png"),
)

response = client.messages.create(
    model="claude-opus-5-6",
    max_tokens=16000,
    messages=[{
        "role": "user",
        "content": [
            {"type": "text", "text": "What's in this image?"},
            {
                "type": "image",
                "source": {"type": "file", "file_id": image_file.id}
            }
        ]
    }],
)
for block in response.content:
    if block.type == "text":
        print(block.text)
```
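
Apart from the `document` block's optional `title` and `citations`, the `document` and `image` blocks differ only in their `type`, so the block can be chosen from the file's MIME type. This sketch uses a hypothetical `file_block` helper.

```python
# These MIME types map to document and image blocks respectively
DOCUMENT_TYPES = {"application/pdf", "text/plain"}
IMAGE_TYPES = {"image/jpeg", "image/png", "image/gif", "image/webp"}


def file_block(file) -> dict:
    """Hypothetical helper: build a content block from file metadata."""
    if file.mime_type in DOCUMENT_TYPES:
        block_type = "document"
    elif file.mime_type in IMAGE_TYPES:
        block_type = "image"
    else:
        raise ValueError(f"No block type for {file.mime_type}")
    return {"type": block_type, "source": {"type": "file", "file_id": file.id}}
```

Pass it a metadata object with `id` and `mime_type`, such as the result of `client.files.retrieve_metadata(...)`, and put the returned dict in the message's `content` list.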

---

## Manage Files

### List Files

Iterate the list result directly: the SDK auto-paginates across all pages. Use `.data` only if you want just the first page.

```python
for f in client.files.list():
    print(f"{f.id}: {f.filename} ({f.size_bytes} bytes)")
```
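
Auto-pagination matters whenever a result depends on every file. As a sketch, the hypothetical `listed_bytes` helper totals the size of all files the client can list; summing over `.data` instead would undercount once there is more than one page.

```python
def listed_bytes(client) -> int:
    """Hypothetical helper: total size of every file returned by files.list()."""
    # Iterating the result (not .data) walks all pages
    return sum(f.size_bytes for f in client.files.list())
```

The total covers only the files visible to this client, so it may be lower than the organization-wide usage that the 1 TB limit applies to.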

### Get File Metadata

```python
file_info = client.files.retrieve_metadata("file_011CNha8iCJcU1wXNR6q4V8w")
print(f"Filename: {file_info.filename}")
print(f"MIME type: {file_info.mime_type}")
```

### Delete a File

```python
client.files.delete("file_011CNha8iCJcU1wXNR6q4V8w")
```
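
Since files persist until deleted (or until they expire), a context manager is one way to avoid leaving short-lived uploads behind. A minimal sketch; `temporary_upload` is a hypothetical helper, not an SDK feature.

```python
from contextlib import contextmanager
from pathlib import Path


@contextmanager
def temporary_upload(client, path):
    """Hypothetical helper: upload a file and delete it when the block exits."""
    uploaded = client.files.upload(file=Path(path))
    try:
        yield uploaded
    finally:
        # Runs on normal exit and when the with block raises
        client.files.delete(uploaded.id)
```

Use it as `with temporary_upload(client, "report.pdf") as f:` and reference `f.id` inside the block. Cleanup does not run if the process is killed, so `expires_in_seconds` can serve as a backstop.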

### Download a File

Only files created by the code execution tool or skills can be downloaded; files you uploaded yourself cannot.

```python
file_content = client.files.download("file_011CNha8iCJcU1wXNR6q4V8w")
file_content.write_to_file("output.txt")
```

To read the content in memory instead, call `file_content.read()` for bytes or `file_content.text()` for text (both are methods).
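
To save a generated file under its own name, combine the metadata and download calls. A minimal sketch: `save_generated_file` is a hypothetical helper, and it treats the reported filename as untrusted to prevent path traversal.

```python
from pathlib import Path


def save_generated_file(client, file_id: str, out_dir) -> Path:
    """Hypothetical helper: download a file into out_dir using its reported name."""
    metadata = client.files.retrieve_metadata(file_id)
    # The name is untrusted, so keep only its final path component
    name = Path(metadata.filename).name
    if name in ("", ".."):
        name = file_id  # fall back to the ID when no usable name remains

    destination = Path(out_dir) / name
    destination.parent.mkdir(parents=True, exist_ok=True)
    client.files.download(file_id).write_to_file(destination)
    return destination
```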

---

## Full End-to-End Example

Upload a document once, then ask multiple questions about it:

```python
import anthropic

client = anthropic.Anthropic()

# 1. Upload once
uploaded = client.files.upload(
    file=("contract.pdf", open("contract.pdf", "rb"), "application/pdf"),
)
print(f"Uploaded: {uploaded.id}")

# 2. Ask multiple questions using the same file_id
questions = [
    "What are the key terms and conditions?",
    "What is the termination clause?",
    "Summarize the payment schedule.",
]

for question in questions:
    response = client.messages.create(
        model="claude-opus-5-6",
        max_tokens=16000,
        messages=[{
            "role": "user",
            "content": [
                {"type": "text", "text": question},
                {
                    "type": "document",
                    "source": {"type": "file", "file_id": uploaded.id}
                }
            ]
        }],
    )
    print(f"\nQ: {question}")
    text = next((b.text for b in response.content if b.type == "text"), "")
    print(f"A: {text[:200]}")

# 3. Clean up when done
client.files.delete(uploaded.id)
```
