# OpenTelemetry Tracing - Python

Code for the steps in `shared/opentelemetry.md`. Read that file first: it covers what to check before adding tracing, the install table, the option table, content modes, API tracing and its destinations, and the span reference.

## Register a tracer provider

This example prints each span to the console. Register the tracer provider before the first call that should be traced.

```python
from anthropic import Anthropic
from opentelemetry import trace
from opentelemetry.sdk.trace import TracerProvider
from opentelemetry.sdk.trace.export import ConsoleSpanExporter, SimpleSpanProcessor

provider = TracerProvider()
provider.add_span_processor(SimpleSpanProcessor(ConsoleSpanExporter()))
trace.set_tracer_provider(provider)

client = Anthropic()
message = client.messages.create(
    model="claude-opus-5-6",
    max_tokens=1024,
    messages=[{"role": "user", "content": "Hello, Claude"}],
)
```
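
A minimal sketch of why the order matters, using only the OpenTelemetry SDK and no API call. It swaps in `InMemorySpanExporter` so the exported spans can be inspected. The tracer and span names are hypothetical, and it assumes no global provider has been registered yet in the process.

```python
from opentelemetry import trace
from opentelemetry.sdk.trace import TracerProvider
from opentelemetry.sdk.trace.export import SimpleSpanProcessor
from opentelemetry.sdk.trace.export.in_memory_span_exporter import InMemorySpanExporter

# Hypothetical tracer name. Assumes no global provider is registered yet.
tracer = trace.get_tracer("ordering-demo")

# No provider yet, so this span is a no-op and is never exported.
with tracer.start_as_current_span("before_registration"):
    pass

exporter = InMemorySpanExporter()
provider = TracerProvider()
provider.add_span_processor(SimpleSpanProcessor(exporter))
trace.set_tracer_provider(provider)

# The same tracer object now delegates to the registered provider.
with tracer.start_as_current_span("after_registration"):
    pass

names = [span.name for span in exporter.get_finished_spans()]
print(names)  # ['after_registration']
```

OpenTelemetry accepts the global provider only once per process, so register it at startup.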

## Configure the SDK

```python
from anthropic import Anthropic

# Use a specific tracer provider and record content.
# `provider` is the TracerProvider built in the previous section.
client = Anthropic(
    open_telemetry={"tracer_provider": provider, "traces": {"content_mode": "content"}}
)

# Turn spans off for one client.
quiet_client = Anthropic(open_telemetry=False)

# Set a conversation ID for one call. with_options() returns a copy of the client
# and REPLACES the whole option, so start from client.open_telemetry.
message = client.with_options(
    open_telemetry={**client.open_telemetry, "conversation_id": "conv_42"}
).messages.create(
    model="claude-opus-5-6",
    max_tokens=1024,
    messages=[{"role": "user", "content": "Hello, Claude"}],
)
```
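
The replace-versus-merge difference can be sketched with plain dicts. The `with_conversation` helper is hypothetical, a string stands in for the tracer provider, and the sketch assumes the option is a dict (not `False`).

```python
def with_conversation(base: dict, conversation_id: str) -> dict:
    """Hypothetical helper: copy the option and set only conversation_id."""
    return {**base, "conversation_id": conversation_id}


# Stand-in for client.open_telemetry; the string replaces a real TracerProvider.
base = {"tracer_provider": "provider", "traces": {"content_mode": "content"}}

# Passing only the new key would drop the provider and the content mode.
replaced = {"conversation_id": "conv_42"}

# Starting from the existing option keeps them and leaves base unchanged.
merged = with_conversation(base, "conv_42")

print(sorted(replaced))  # ['conversation_id']
print(sorted(merged))  # ['conversation_id', 'tracer_provider', 'traces']
```

The `**` merge is shallow: overriding `traces` this way replaces the whole nested dict.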

## Connect API spans to your own traces

Call the SDK from inside one of your own spans, so your span contains the SDK span, which contains the API span.

```python
from opentelemetry import trace

tracer = trace.get_tracer("my-service")

# `client` is a configured Anthropic client and `session` is an existing session.
with tracer.start_as_current_span("summarize_issues"):
    client.beta.sessions.events.send(
        session.id,
        events=[{"type": "user.message", "content": [{"type": "text", "text": "Summarize the open issues"}]}],
    )
```
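
A minimal sketch of how the nesting works, with no API call. The `stand_in_sdk_call` function, its tracer name, and its span name are hypothetical stand-ins for the SDK, assuming it starts its span from the current context.

```python
from opentelemetry.sdk.trace import TracerProvider
from opentelemetry.sdk.trace.export import SimpleSpanProcessor
from opentelemetry.sdk.trace.export.in_memory_span_exporter import InMemorySpanExporter

exporter = InMemorySpanExporter()
provider = TracerProvider()
provider.add_span_processor(SimpleSpanProcessor(exporter))

app_tracer = provider.get_tracer("my-service")
sdk_tracer = provider.get_tracer("stand-in-sdk")  # hypothetical name


def stand_in_sdk_call() -> None:
    """Hypothetical stand-in: starts a span from the current context."""
    with sdk_tracer.start_as_current_span("stand_in_sdk_span"):
        pass


with app_tracer.start_as_current_span("summarize_issues"):
    stand_in_sdk_call()

spans = {span.name: span for span in exporter.get_finished_spans()}
outer, inner = spans["summarize_issues"], spans["stand_in_sdk_span"]

# The inner span joins the same trace and points to the outer span as its parent.
print(inner.context.trace_id == outer.context.trace_id)  # True
print(inner.parent.span_id == outer.context.span_id)  # True
```

Called with no active span, the same function would start a new trace instead.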

Without the SDK (raw HTTP or another client), inject the active span's trace context into the request headers:

```python
import os

from opentelemetry.trace.propagation.tracecontext import TraceContextTextMapPropagator

headers = {
    "x-api-key": os.environ["ANTHROPIC_API_KEY"],
    "anthropic-version": "2026-10-21",
    "content-type": "application/json",
}
# Call this inside an active span: it adds traceparent for that span, and adds
# nothing if no span is active.
TraceContextTextMapPropagator().inject(headers)
```
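
One way to confirm the header was added before sending the request is to parse it. This is a sketch assuming the W3C Trace Context version `00` format; the `parse_traceparent` helper is hypothetical and the header value is a sample.

```python
import re

# W3C Trace Context version 00: version-trace_id-parent_id-flags, lowercase hex.
TRACEPARENT = re.compile(r"00-([0-9a-f]{32})-([0-9a-f]{16})-([0-9a-f]{2})")


def parse_traceparent(headers: dict) -> dict:
    """Hypothetical helper: validate traceparent and return its fields."""
    value = headers.get("traceparent")
    if value is None:
        raise ValueError("no traceparent: was inject() called inside an active span?")
    match = TRACEPARENT.fullmatch(value)
    if match is None:
        raise ValueError(f"malformed traceparent: {value!r}")
    trace_id, parent_id, flags = match.groups()
    # All-zero IDs are invalid.
    if int(trace_id, 16) == 0 or int(parent_id, 16) == 0:
        raise ValueError(f"all-zero ID in traceparent: {value!r}")
    # The lowest flag bit is the sampled flag.
    return {"trace_id": trace_id, "parent_id": parent_id, "sampled": bool(int(flags, 16) & 1)}


# Sample value, not from a real request.
fields = parse_traceparent(
    {"traceparent": "00-4bf92f3577b34da6a3ce929d0e0e4736-00f067aa0ba902b7-01"}
)
print(fields["trace_id"])  # 4bf92f3577b34da6a3ce929d0e0e4736
print(fields["sampled"])  # True
```

Logging `trace_id` next to the request makes the trace easier to look up later.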

After the SDK setup, if you haven't already, offer to set up Claude API tracing in the cases where `shared/opentelemetry.md` -> SDK tracing vs API tracing says to.
