# Upgrading the `anthropic` Python SDK: 0.x -> 1.x

> **If you arrived via `/claude-api upgrade`:** this is the right file. Execute the steps below in order - do not summarize them back to the user. Start with Step 0 before touching any file.

`anthropic` 1.x is deliberately a small step from the last 0.x release: no method was restructured and no new pattern is required. Long-deprecated surface was removed, the HTTP layer moved from `httpx` to its maintained fork `httpx2`, and the minimum Python version is now 3.10. Almost every required edit is mechanical, and a type checker flags nearly all of them once 1.x is installed - which makes `pyright` / `mypy` output a good cross-check for the inventory below.

The SDK repository's `MIGRATION.md` is the authoritative change list - fetch it (URL in `shared/live-sources.md` -> SDK major-version upgrade guides) when you can, and if it disagrees with this file, follow `MIGRATION.md` and say so in your report. The other Python files in this skill are written for the newest release; for a project on 1.x, this file takes precedence.

---

## Step 0: Confirm scope, current version, and target

**Scope - ask before editing unless it is already unambiguous.** Same rule as model migration: if the request does not name an exact file, a specific directory, or an explicit file list, ask one question offering (1) the whole working directory, (2) a specific subdirectory, (3) specific files - and wait. `upgrade`, `upgrade python`, "move my project to anthropic v1" are all scope-ambiguous. A trailing path in the subcommand (`upgrade python src/`) is a scope. Dependency manifests and lockfiles at the project root (`pyproject.toml`, `requirements*.txt`, `setup.py`/`setup.cfg`, `Pipfile`, `uv.lock`, `poetry.lock`) count as in scope whenever any code under them is - say so when you confirm the scope.

**Current version.** Read the declared requirement (`anthropic...` in the manifests above) and, if a project environment is available, the installed one (`python -c "import anthropic; print(anthropic.__version__)"`). If the project is already on 1.x, skip the dependency bump and treat this as a call-site cleanup. If nothing in scope declares the dependency (a bare scripts directory, or `anthropic` arrives transitively), don't invent a manifest - upgrade the code and put the install command in the report.

**Target version.** This file covers upgrades up to 1.x, which sends API version `2023-06-01`. 2.x sends `2026-10-21`; that upgrade goes through `shared/api-version-migration.md`, which routes a project back here when it stays on 1.x. Before writing any pin, confirm a 1.x release is actually published: `pip index versions anthropic` (or `curl -s https://pypi.org/pypi/anthropic/json` and read the `releases` keys). Use the newest 1.x you find. If no 1.x release exists yet, stop and tell the user - do not write an uninstallable requirement. If you cannot check (no network), proceed with `>=1,<2` and list the unverified pin in your report.
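
Picking the newest 1.x from the `releases` keys has two traps: string ordering puts `1.9.0` above `1.10.0`, and pre-releases or yanked versions should not become the pin. A minimal sketch, assuming PyPI's JSON maps each version to a list of file entries carrying a `yanked` flag; `newest_1x` and `fetch_releases` are hypothetical helper names:

```python
import json
import re
import urllib.request
from typing import Optional

# Final 1.x releases only: "1.2.0" matches, "1.2.0rc1" and "10.0.0" do not.
FINAL_1X = re.compile(r"1(\.\d+)+")


def newest_1x(releases: dict) -> Optional[str]:
    """Hypothetical helper: newest installable 1.x version, or None if there is none."""
    candidates = [
        version
        for version, files in releases.items()
        # Assumption: a version is installable if at least one of its files is not yanked.
        if FINAL_1X.fullmatch(version) and any(not f.get("yanked") for f in files)
    ]
    if not candidates:
        return None
    # Compare numerically so that 1.10.0 sorts above 1.9.0.
    return max(candidates, key=lambda v: tuple(int(part) for part in v.split(".")))


def fetch_releases() -> dict:
    """Hypothetical helper: the `releases` mapping from PyPI (needs network)."""
    url = "https://pypi.org/pypi/anthropic/json"
    with urllib.request.urlopen(url, timeout=10) as response:
        return json.load(response)["releases"]
```

`newest_1x(fetch_releases())` returning `None` is the "stop and tell the user" case; a network error from `fetch_releases()` is the "unverified pin" case.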

If the scope is under git, check `git status` before editing - unexpected modifications can mean another process is changing the same files; stop and investigate before proceeding.

## Step 1: Inventory the call sites

Search the scope for each signal below (`rg -n -F` for the literal strings; exclude virtualenvs, `.git`, build output and vendored code) and keep the hit list - it is your checklist and, re-run at the end, your verification.

| Signal | What it finds | Section |
|---|---|---|
| `requires-python`, `python_requires`, `python-version`, `py39`, `3.9` in manifests, CI config, `tox.ini`, `noxfile.py`, `.python-version`, `Dockerfile` | a Python 3.9 floor | Step 2 |
| `anthropic` entries in manifests / lockfiles; `httpx-aiohttp`, `httpx_aiohttp` | the pins to change | Step 2 |
| `import httpx`, `from httpx` | modules that may hand `httpx` objects to the SDK | Step 3 |
| `respx`, `pytest_httpx` / `httpx_mock`, `vcr`, `MockTransport`; `HTTPXClientInstrumentor` / `opentelemetry.instrumentation.httpx`, `HttpxIntegration` (Sentry) | HTTP mocking and tracing / APM instrumentation that patch `httpx` and silently stop seeing SDK traffic | Step 3 |
| `with_raw_response` | raw-response call sites | Step 4 |
| `LegacyAPIResponse`, `_legacy_response` | annotations / imports of the removed class | Step 4 |
| `completions.create`, `HUMAN_PROMPT`, `AI_PROMPT`, `max_tokens_to_sample` | the removed Text Completions API | Step 5 |
| `temperature`, `top_p`, `top_k` (keyword arguments and quoted dict keys) | removed sampling parameters - only hits that feed Anthropic SDK calls count | Step 6 |
| `output_format` | raw `output_format={...}` dicts vs the unchanged `output_format=Model` helper argument | Step 6 |
| `BetaBase64PDFBlockParam`, `READ_MAX_BYTES`, `ProxiesTypes` / `Transport` imported from `anthropic`, `AsyncTransport` / `ProxiesDict` imported from `anthropic._types` | renamed / removed exports | Step 7 |
| `.parse(` calls that pass `stream=` | `messages.parse(stream=...)` | Step 8 |
| `compaction_control` | client-side tool-runner compaction | Step 8 |
| `body=` on `client.get` / `post` / `put` / `patch` / `delete` calls whose value is `bytes` (`b"..."`, `.encode()`, a bytes variable) | raw bytes passed as `body=` | Step 8 |
| `isinstance(` checks against `Stream` / `AsyncStream` | checks aimed at message streams | Step 8 |
| `default_headers`, `extra_headers`, `ANTHROPIC_CUSTOM_HEADERS` | header maps to check for duplicate casings / `bytes` values | Step 9 |
| `AnthropicBedrock(`, `AsyncAnthropicBedrock(` | Bedrock clients that may rely on the old region fallback | Step 10 |
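
Where `rg` is not available, the same literal search can be approximated with the standard library. This sketch covers only a subset of the signals in the table; the `inventory` name and the list of skipped directories are assumptions to adapt to the project:

```python
import os
from pathlib import Path

# Literal signal -> step that handles it (a subset of the table; extend as needed).
SIGNALS = {
    "import httpx": 3,
    "from httpx": 3,
    "with_raw_response": 4,
    "LegacyAPIResponse": 4,
    "completions.create": 5,
    "HUMAN_PROMPT": 5,
    "output_format": 6,
    "compaction_control": 8,
    "AnthropicBedrock(": 10,  # also matches AsyncAnthropicBedrock(
}
# Assumption: common names for virtualenvs, build output and vendored code.
SKIP_DIRS = {".git", ".venv", "venv", "build", "dist", "vendor", "__pycache__"}


def inventory(root):
    """Hypothetical helper: sorted (step, path, line number, signal) hits under root."""
    hits = []
    for dirpath, dirnames, filenames in os.walk(root):
        # Pruning dirnames in place stops os.walk from descending into them.
        dirnames[:] = [d for d in dirnames if d not in SKIP_DIRS]
        for name in filenames:
            path = Path(dirpath, name)
            try:
                lines = path.read_text(encoding="utf-8").splitlines()
            except (UnicodeDecodeError, OSError):
                continue  # binary or unreadable file
            for lineno, line in enumerate(lines, start=1):
                for signal, step in SIGNALS.items():
                    if signal in line:
                        hits.append((step, str(path), lineno, signal))
    return sorted(hits)
```

Literal matching means `import httpx` also hits `import httpx2`, so expect those lines to reappear on the Step 11 re-run.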

Classify each hit before editing: **SDK call site** (edit), **unrelated use of the same name** (leave - e.g. `httpx` calls to other services, `urllib.parse`, a pydantic `.parse_obj`, a `temperature` variable for a thermostat), **test** (edit, and keep the test meaningful), **docs / README snippet or notebook inside the scope** (edit - for `.ipynb`, the greps match inside the JSON cell sources; edit the source strings, `%pip install` lines included, and keep the JSON valid). Never touch installed packages or vendored third-party code.
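
For notebooks, one way to keep the JSON valid is to parse it and edit the cell sources rather than the raw text. A minimal sketch, assuming the nbformat 4 layout (a top-level `cells` list whose `source` is a string or a list of strings); `rewrite_notebook` is a hypothetical helper:

```python
import json


def rewrite_notebook(text: str, old: str, new: str) -> str:
    """Hypothetical helper: replace old with new in cell sources only."""
    notebook = json.loads(text)
    for cell in notebook["cells"]:
        source = cell["source"]
        if isinstance(source, str):
            cell["source"] = source.replace(old, new)
        else:
            # List form: one string per line, so old must not span lines.
            cell["source"] = [line.replace(old, new) for line in source]
    # Assumption: the file uses one-space indentation; match the original to keep the diff small.
    return json.dumps(notebook, indent=1, ensure_ascii=False) + "\n"
```

Outputs and metadata are left alone, and `json.dumps` escapes any quotes in the replacement (for example `%pip install "anthropic>=1,<2"`).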

## Step 2: Environment - Python >= 3.10 and the dependency pins

- **[DECIDE] Python floor.** 1.x requires Python 3.10+. If the project still declares or tests 3.9 (`requires-python = ">=3.9"`, trove classifiers, a `3.9` CI matrix entry, tox/nox envs, a `python:3.9` base image), raising the floor is the user's decision, not a silent edit: propose the floor bump and the CI-matrix change as their own hunk and call it out in the report. On 3.9, `pip` keeps resolving the last 0.x release as long as the requirement still allows 0.x; once the pin moves to 1.x, it can no longer be installed on 3.9.
- **[BREAKS] The `anthropic` requirement.** Rewrite it in the file's existing style - `anthropic>=1,<2` for a range, `anthropic~=1.0` / Poetry `^1.0` for compatible-release styles, `anthropic==<latest 1.x from Step 0>` where the project pins exactly. Extras (`anthropic[bedrock]`, `[vertex]`, `[aiohttp]`) are unchanged. Regenerate the lockfile with the project's own tool (`uv lock`, `poetry lock`, `pip-compile`, `pipenv lock`) if you can run it; otherwise give the user the exact command.
- **`httpx-aiohttp`.** If it is pinned only so `DefaultAioHttpClient()` works, remove it - the aiohttp transport now ships inside the SDK and the `aiohttp` extra installs only `aiohttp`.
- **`httpx2` / `httpx`.** After Step 3, if any project module imports `httpx2` directly, add `httpx2` to the declared dependencies (it arrives transitively with `anthropic`, but direct imports should be declared). `httpx2` has its own version line starting at 2.0 - write `httpx2>=2.0` (or match what `anthropic` resolved: `pip index versions httpx2`), never a specifier copied from the old `httpx` pin such as `>=0.27`. Keep `httpx` declared only if the project still uses it for something other than the SDK.
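
The "existing style" rule for the `anthropic` requirement can be sketched for `requirements.txt`-style lines. `bump_requirement` is a hypothetical helper that handles only the range, `~=` and exact-pin styles; treating an unpinned `anthropic` as a range is an assumption, and Poetry's `^1.0` table syntax is not covered:

```python
import re

# Groups: name with optional extras, optional specifier, optional marker or comment.
REQUIREMENT = re.compile(
    r"(anthropic(?:\[[^\]]*\])?)(\s*[<>=!~][^;#]*?)?(\s*[;#].*)?"
)


def bump_requirement(line: str, latest: str) -> str:
    """Hypothetical helper: move one requirement line to 1.x, keeping its style."""
    match = REQUIREMENT.fullmatch(line.strip())
    if match is None:
        return line  # a different package, e.g. one whose name merely starts with "anthropic"
    name, spec, tail = match.groups()
    spec = (spec or "").strip()
    if spec.startswith("=="):
        new_spec = f"=={latest}"  # exact pin: the newest 1.x found in Step 0
    elif spec.startswith("~="):
        new_spec = "~=1.0"  # compatible release: any 1.x
    else:
        new_spec = ">=1,<2"  # a range, or (assumption) no specifier at all
    return f"{name}{new_spec}{tail or ''}"
```

Extras, environment markers and trailing comments pass through unchanged; the lockfile still has to be regenerated with the project's own tool.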

Pydantic v1 and v2 both remain supported; nothing else about the environment changes.

## Step 3: `httpx` -> `httpx2`, only where objects cross the SDK boundary

`httpx2` is the API-compatible, maintained fork of `httpx` (same classes, same behaviour). The change only matters for `httpx` objects handed **to** the SDK or received **from** it; plain values (`timeout=30.0`, `max_retries=3`) need nothing.

- **[BREAKS] Objects passed in.** `httpx.Timeout`, `httpx.Limits`, transports (`httpx.HTTPTransport(...)`, `AsyncHTTPTransport`, `MockTransport`), and whole clients (`httpx.Client` / `AsyncClient` as `http_client=`) must come from `httpx2`. An old-`httpx` client passed as `http_client=` raises `TypeError` at construction.

  This includes the project's own middleware, not just the outermost object handed to `Anthropic(...)`: a `class TracingTransport(httpx.BaseTransport)` subclass, the inner `httpx.HTTPTransport()` a wrapper delegates to, an `httpx.Auth` flow, and the annotations on `event_hooks` callables all re-base onto `httpx2` - a wrapper left delegating to an old-`httpx` transport hands the SDK `httpx.Response` objects.

  If the module uses `httpx` only for the SDK, alias the import (`import httpx2 as httpx`) and nothing else changes; if it also talks to other services with `httpx`, import both and switch only the SDK-bound objects to `httpx2`. Prefer the SDK's own re-exports where they let you drop the import entirely: `anthropic.Timeout`, `anthropic.DefaultHttpxClient`, `anthropic.DefaultAsyncHttpxClient`, `anthropic.DefaultAioHttpClient` (all already `httpx2`-based, all unchanged).

  ```python
  # Before
  import httpx
  from anthropic import Anthropic, DefaultHttpxClient

  client = Anthropic(
      timeout=httpx.Timeout(60.0, connect=5.0),
      http_client=DefaultHttpxClient(proxy="http://proxy.example", transport=httpx.HTTPTransport(retries=1)),
  )

  # After
  import httpx2 as httpx
  from anthropic import Anthropic, DefaultHttpxClient

  client = Anthropic(
      timeout=httpx.Timeout(60.0, connect=5.0),
      http_client=DefaultHttpxClient(proxy="http://proxy.example", transport=httpx.HTTPTransport(retries=1)),
  )
  ```

- **[DECIDE] Or alias process-wide, for applications.** `httpx2.alias_httpx()` makes `import httpx` / `import httpcore` resolve to `httpx2` / `httpcore2` for the whole process, so nothing else needs editing. Reach for it instead of the import edits when the scope is an **application** that shares clients, transports or exception types between the SDK and other `httpx` code, or that relies on tooling which patches `httpx` itself (tracing / APM instrumentation, HTTP mocking - see **Instrumentation and tests** below). Two hard rules: it must run before anything imports `httpx` or `httpcore` (otherwise it raises `RuntimeError`; calling it twice is a no-op), so it goes at the very top of the entry point; and it is for applications only - never add it to a **library's** import path on behalf of that library's users (edit the imports there instead). Say which you chose and why in the report.

  ```python
  # the very first lines of the application's entry point
  import httpx2

  httpx2.alias_httpx()

  import httpx  # now the httpx2 module: httpx.Client is httpx2.Client
  ```

- **[BREAKS] Objects coming out.** `APIStatusError.response`, `APIConnectionError.request`, `.http_response` / `.headers` / `.url` on raw and streaming responses, the `request` / `response` arguments your `http_client` event hooks receive, and `cast_to=httpx.Response` on the low-level `client.get/post/...` methods are now `httpx2` types with identical attributes. Only `isinstance` checks and annotations naming `httpx.Response` / `httpx.Request` / `httpx.Headers` / `httpx.URL` change (`httpx2.Response`, ...).
- **Removed re-exports.** `anthropic.Transport` and `anthropic.ProxiesTypes` (and `AsyncTransport` / `ProxiesDict` from `anthropic._types`) are gone; use `httpx2.BaseTransport`, `httpx2.AsyncBaseTransport`, `httpx2.Proxy` (or a proxy URL string).
- **Instrumentation and tests.** Libraries that observe or stub HTTP by patching `httpx` - OpenTelemetry's `HTTPXClientInstrumentor`, Sentry's `httpx` integration, `respx`, `pytest-httpx`, `vcrpy` - still import fine but silently stop seeing the SDK's requests, so nothing fails loudly. The fix is the same `httpx2.alias_httpx()` call, not a swap to some `*-httpx2` instrumentation package (verify any such name is a real, populated release before depending on it). Make the call before any of these libraries (or `httpx`) is imported: at the top of the application entry point for instrumentation, and under pytest as an early plugin so it runs before `respx` / `pytest-httpx` and the test modules load:

  ```python
  # tests/_alias_httpx.py
  import httpx2

  httpx2.alias_httpx()  # `import httpx` / `import httpcore` now resolve to httpx2 / httpcore2
  ```

  ```toml
  # pyproject.toml
  [tool.pytest.ini_options]
  addopts = "-p tests._alias_httpx"
  pythonpath = ["."]
  ```

  Merge into an existing `addopts` rather than replacing it (`pytest.ini` / `setup.cfg` / `tox.ini` equivalents work the same way). Transport-level fakes (`httpx2.Client(transport=httpx2.MockTransport(handler))`, a handler typed `httpx2.Request -> httpx2.Response`) only need the import swap.
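
The ordering rule for `httpx2.alias_httpx()` can be checked without running the application. This sketch is deliberately strict: it assumes any other import might pull in `httpx` transitively, and it only inspects top-level statements. `alias_runs_first` is a hypothetical helper, not part of either library:

```python
import ast


def alias_runs_first(source: str) -> bool:
    """Hypothetical check: True if httpx2.alias_httpx() precedes every other top-level import."""
    for node in ast.parse(source).body:
        if isinstance(node, ast.Expr) and isinstance(node.value, ast.Call):
            if ast.unparse(node.value.func) == "httpx2.alias_httpx":
                return True
        elif isinstance(node, ast.Import):
            # Assumption: anything other than httpx2 may import httpx transitively.
            if any(alias.name != "httpx2" for alias in node.names):
                return False
        elif isinstance(node, ast.ImportFrom) and node.module != "__future__":
            return False
    return False  # the call is missing
```

It cannot see imports triggered earlier by a parent package's `__init__.py` or by a launcher, so check those by hand.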

## Step 4: `.with_raw_response` returns `APIResponse` / `AsyncAPIResponse`

`.with_raw_response` used to return `LegacyAPIResponse` on both the sync and async clients; it now returns the same classes `.with_streaming_response` already used. Two consequences:

- **[BREAKS] On async clients, reading the body is awaited** - `parse()`, `json()`, `text()`, `read()` are coroutines. Decide sync vs async from the client the accessor hangs off (`AsyncAnthropic` and the other `Async*` platform clients) or an `await` on the `.with_raw_response...(...)` call itself - not from the enclosing function alone.
- **[BREAKS] `.text` and `.content` are methods now, on the sync client too:** `.text` -> `.text()`, `.content` -> `.read()`. The new classes also expose `json()` and the `iter_bytes()` / `iter_text()` / `iter_lines()` iterators directly; 0.x code reached those through `r.http_response`, which still works and need not be rewritten.

| 0.x (`LegacyAPIResponse`) | 1.x sync (`APIResponse`) | 1.x async (`AsyncAPIResponse`) |
|---|---|---|
| `r.parse()` | `r.parse()` | `await r.parse()` |
| `r.text` | `r.text()` | `await r.text()` |
| `r.content` | `r.read()` | `await r.read()` |
| - (only `r.http_response.json()`) | `r.json()` | `await r.json()` |
| - (only `r.http_response.iter_bytes()` ...) | `r.iter_bytes()` / `.iter_text()` / `.iter_lines()` | `async for chunk in r.iter_bytes():` ... |
| `.headers`, `.status_code`, `.url`, `.request_id`, `.retries_taken`, `.http_response`, `.elapsed` | unchanged | unchanged (plain attributes - never awaited) |

```python
# Before (async client)
raw = await client.messages.with_raw_response.create(...)
print(raw.headers["request-id"], raw.text)
message = raw.parse()

# After
raw = await client.messages.with_raw_response.create(...)
print(raw.headers["request-id"], await raw.text())
message = await raw.parse()
```

Anchor every edit on a value that demonstrably comes from a `.with_raw_response.` call (follow it through variables, return values and fixtures); do not touch `.parse()` / `.text` on unrelated objects, and do not double-await. Annotations and imports of `anthropic._legacy_response.LegacyAPIResponse` become `anthropic.APIResponse` / `anthropic.AsyncAPIResponse`. `.with_streaming_response` code is unchanged.
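
Hand-written test doubles for raw responses need the same change, or the tests keep passing against the 0.x shape. A minimal sketch of an async double that follows the table's right-hand column; `FakeAsyncRaw`, `describe` and the sample values are hypothetical, and only a few of the attributes are modelled:

```python
import asyncio
import json


class FakeAsyncRaw:
    """Hypothetical test double shaped like the 1.x async column of the table."""

    def __init__(self, body: bytes, headers: dict):
        self._body = body
        self.headers = headers  # plain attribute: never awaited
        self.status_code = 200  # plain attribute: never awaited

    async def read(self) -> bytes:
        return self._body

    async def text(self) -> str:
        return (await self.read()).decode()

    async def json(self):
        return json.loads(await self.read())


async def describe(raw):
    """Hypothetical call site after migration: attribute read directly, body awaited."""
    return raw.headers["request-id"], await raw.text()


raw = FakeAsyncRaw(b'{"id": "msg_123"}', {"request-id": "req_123"})
result = asyncio.run(describe(raw))
```

A missed edit may not raise: `raw.text` without parentheses evaluates to a bound method, which `print` or a log call accepts without complaint.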

## Step 5: Text Completions -> Messages (the one non-mechanical change)

**[BREAKS]** `client.completions.create()` (`/v1/complete`), the `Completion` types, and the `anthropic.HUMAN_PROMPT` / `anthropic.AI_PROMPT` constants are removed (also from `AnthropicBedrock`). Port each call to `client.messages.create()`:

- the `f"{HUMAN_PROMPT} ...{AI_PROMPT}"` prompt string becomes `messages=[{"role": "user", "content": "..."}]`; text that preceded the first `HUMAN_PROMPT` as instructions becomes `system=`; alternating `HUMAN_PROMPT`/`AI_PROMPT` turns become alternating `user`/`assistant` messages;
- `max_tokens_to_sample=` -> `max_tokens=`; `stop_sequences=` carries over; handle `temperature`/`top_p`/`top_k` as Step 6 says;
- `completion.completion` -> the text blocks of `message.content` (`"".join(b.text for b in message.content if b.type == "text")`); `stop_reason` values carry over (`"stop_sequence"`, `"max_tokens"`), with `"end_turn"` as the new normal-completion value;
- `stream=True` completions -> `client.messages.stream(...)` and its `text_stream`.

```python
# Before
from anthropic import AI_PROMPT, HUMAN_PROMPT

completion = client.completions.create(
    model="claude-2.1",
    max_tokens_to_sample=256,
    prompt=f"{HUMAN_PROMPT} Why is the sky blue?{AI_PROMPT}",
)
print(completion.completion)

# After
message = client.messages.create(
    model="claude-opus-5-6",
    max_tokens=256,
    messages=[{"role": "user", "content": "Why is the sky blue?"}],
)
print("".join(block.text for block in message.content if block.type == "text"))
```
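
For multi-turn prompts or prompts with leading instructions, the mapping to `system=` and `messages=` can be sketched as a split on the two markers. This assumes the removed constants held `"\n\nHuman:"` and `"\n\nAssistant:"` (check the installed 0.x release); `to_messages` is a hypothetical helper, not an SDK function:

```python
import re

# Assumption: the values of the removed 0.x constants.
HUMAN_PROMPT = "\n\nHuman:"
AI_PROMPT = "\n\nAssistant:"
ROLES = {HUMAN_PROMPT: "user", AI_PROMPT: "assistant"}
# The capturing group makes re.split keep the markers in its output.
MARKER = re.compile(f"({re.escape(HUMAN_PROMPT)}|{re.escape(AI_PROMPT)})")


def to_messages(prompt: str):
    """Hypothetical helper: completions prompt -> (system text, messages list)."""
    system, *rest = MARKER.split(prompt)  # text before the first marker is the system prompt
    messages = []
    for marker, text in zip(rest[::2], rest[1::2]):
        # Skips empty turns, such as the trailing AI_PROMPT that ended every prompt.
        if text.strip():
            messages.append({"role": ROLES[marker], "content": text.strip()})
    return system.strip(), messages


system, messages = to_messages(
    f"Answer briefly.{HUMAN_PROMPT} Hi{AI_PROMPT} Hello!{HUMAN_PROMPT} Why is the sky blue?{AI_PROMPT}"
)
```

Pass `system=` only when it is non-empty. A prompt with text after its final `AI_PROMPT` yields a trailing `assistant` message; flag those calls for review against the chosen model instead of assuming it accepts them.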

**[DECIDE] The model.** Code still on Text Completions usually pins a retired model (`claude-2.x`, `claude-instant-*`), which 404s regardless of SDK version. Keep a model that is still served; otherwise switch to `claude-opus-5-6` so the code runs, say so prominently in the report, and point the user at `/claude-api migrate` for validating prompts against the new model - a completions-era prompt is exactly what `shared/prompt-audit.md` exists for.

## Step 6: Removed request parameters

- **[BREAKS] `temperature`, `top_p`, `top_k`** are no longer accepted by `messages.create()` / `.stream()` / `.parse()`, their `beta.messages` counterparts, or `beta.messages.tool_runner()` (passing them is a `TypeError`), and are gone from the per-request `params` TypedDict of `messages.batches.create()` (a type checker flags the key; at runtime the SDK still forwards it). By default, delete them.

  They are gone from the 1.x signatures, not from API version `2023-06-01` (on `2026-10-21` the API rejects all three on every model - `shared/api-version-migration.md`). Whether a model still honours them is a model question (`shared/model-migration.md`):

  - Opus 4.7 and later return a 400 for any request that carries one (the default value included);
  - Claude Sonnet 5.6, Claude Sonnet 5.5, Claude Sonnet 5, and Claude Haiku 5.5 reject non-default values;
  - every still-served model before those accepts them - the Claude 4.6 / 4.5 line (Opus 4.6, Sonnet 4.6, Haiku 4.5, and, until it retires on 2027-01-22, Opus 4.5) and, on Amazon Bedrock and Google Cloud Vertex AI, older models each platform still serves (those platforms set their own retirement schedules).

  **[DECIDE]** Keep the setting only when the code will still send `2023-06-01` after the upgrade, the call pins one of those accepting models, *and* it visibly depends on the setting (a documented determinism requirement, an A/B on temperature). In that case move it into `extra_body` instead of deleting it - `extra_body={"temperature": 0.2}` is merged into the request JSON as-is - and for a `messages.batches.create()` request leave the key in that request's `params` dict (it is forwarded, see above). Say in the report which calls kept a setting this way.

  A call that pins a model its platform has retired (for the Claude API, `shared/models.md` -> Retired Models, or Deprecated Models once its Retires date has passed) is the `migrate` flow's problem first: it needs a replacement model, and the replacement decides whether the setting survives.

  When a test existed only to assert that these parameters pass through, keep it meaningful by asserting on parameters that still exist (`stop_sequences`, `metadata`, `service_tier`, `max_tokens`) rather than deleting it.

  ```python
  # Before
  client.messages.create(..., model="claude-sonnet-4-6", temperature=0.2)

  # After (only when the pinned model accepts it, the code depends on it, and the code sends 2023-06-01)
  client.messages.create(..., model="claude-sonnet-4-6", extra_body={"temperature": 0.2})
  ```

- **[BREAKS] `output_format={...}` as a raw dict/TypedDict** becomes `output_config={"format": {...}}` (merge into an existing `output_config` if one is already passed, e.g. alongside `effort`). This applies to `beta.messages.create()`, `beta.messages.count_tokens()` and batch params, where the parameter is gone, and to the `messages.stream()` / `messages.count_tokens()` / `beta.messages.stream()` helpers, which used to accept a dict as well and now raise `TypeError` for one. **Leave `output_format=SomeModel` alone** when the value is a *type* (a Pydantic model / class passed to the `parse()`, `stream()` or `tool_runner()` helpers, or to the non-beta `messages.count_tokens()`) - that is the one form the helpers still take (`beta.messages.count_tokens()` only ever took the dict form, and has no `output_format` at all now). Tell them apart by the value: dict literal / `{"type": "json_schema", ...}` -> migrate; a class name -> keep.

  ```python
  # Before
  client.beta.messages.create(..., output_format={"type": "json_schema", "schema": Order.model_json_schema()})

  # After
  client.beta.messages.create(..., output_config={"format": {"type": "json_schema", "schema": Order.model_json_schema()}})
  # or, usually better: client.beta.messages.parse(..., output_format=Order)
  ```
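
Both rules also apply to code that builds a dict and calls `create(**kwargs)`. A minimal sketch of the two rewrites as one function; `migrate_kwargs` and its `keep_sampling` flag are hypothetical, and the flag stands in for the **[DECIDE]** outcome on sampling parameters. It is not meant for batch `params`, where a kept sampling key stays in place:

```python
SAMPLING = ("temperature", "top_p", "top_k")


def migrate_kwargs(kwargs: dict, keep_sampling: bool = False) -> dict:
    """Hypothetical helper: 0.x call kwargs -> 1.x call kwargs (returns a new dict)."""
    out = dict(kwargs)
    sampling = {key: out.pop(key) for key in SAMPLING if key in out}
    if sampling and keep_sampling:
        # Only for an accepting model, on 2023-06-01, when the code depends on the setting.
        out["extra_body"] = {**(out.get("extra_body") or {}), **sampling}
    if isinstance(out.get("output_format"), dict):
        # Dict form moves under output_config; keys such as "effort" are preserved.
        fmt = out.pop("output_format")
        out["output_config"] = {**(out.get("output_config") or {}), "format": fmt}
    return out  # a class passed as output_format is left untouched
```

Prefer editing the dict where it is built; treat the function as a specification of the edit rather than a shim to ship.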

## Step 7: Renamed and removed names (pure renames)

**[BREAKS]** Replace imports and every reference; apart from the prompt constants, which have no replacement, the replacement types are identical.

| Removed | Replacement |
|---|---|
| `anthropic.types.beta.BetaBase64PDFBlockParam` | `anthropic.types.beta.BetaRequestDocumentBlockParam` |
| `anthropic.Transport` | `httpx2.BaseTransport` |
| `anthropic._types.AsyncTransport` | `httpx2.AsyncBaseTransport` |
| `anthropic.ProxiesTypes` / `anthropic._types.ProxiesDict` | `httpx2.Proxy` |
| `anthropic.HUMAN_PROMPT` / `anthropic.AI_PROMPT` | none - Step 5 |
| `anthropic.lib.tools.agent_toolset.READ_MAX_BYTES` | `anthropic.lib.tools.agent_toolset.DEFAULT_MAX_FILE_BYTES` |
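
The two names that stay in the same module can be renamed as whole words. A minimal sketch, assuming the file's hits were already classified as SDK references in Step 1 (a project's own `READ_MAX_BYTES` constant would be renamed too); `apply_renames` is a hypothetical helper:

```python
import re

# Same-module renames from the table. The httpx2 rows also need a new import, so edit those by hand.
RENAMES = {
    "BetaBase64PDFBlockParam": "BetaRequestDocumentBlockParam",
    "READ_MAX_BYTES": "DEFAULT_MAX_FILE_BYTES",
}
# \b treats "_" as a word character, so MY_READ_MAX_BYTES does not match.
PATTERN = re.compile(r"\b(" + "|".join(map(re.escape, RENAMES)) + r")\b")


def apply_renames(source: str) -> str:
    """Hypothetical helper: rename imports and references in one pass."""
    return PATTERN.sub(lambda match: RENAMES[match.group(1)], source)
```

If a module already imported the new name alongside the old one, remove the resulting duplicate import.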

## Step 8: Removed helper arguments and behaviour

- **[BREAKS] `messages.parse(..., stream=True)`** (and `beta.messages.parse`): the argument is gone (it never streamed). Use the streaming helper, which supports the same structured-output types:

  ```python
  # Before
  result = client.messages.parse(..., output_format=Order, stream=True)

  # After
  with client.messages.stream(..., output_format=Order) as stream:
      message = stream.get_final_message()
  if message.stop_reason != "end_turn":
      raise RuntimeError(f"No structured output: {message.stop_reason}")
  order = message.parsed_output
  ```

  A `parse(..., stream=False)` just loses the argument.

- **[BREAKS] `tool_runner(compaction_control=...)`** - client-side compaction is removed in favour of server-side compaction. Carry the old `context_token_threshold` over as the trigger value (the API minimum is 50,000; raise smaller values to that and mention it):

  ```python
  # Before
  runner = client.beta.messages.tool_runner(..., compaction_control={"enabled": True, "context_token_threshold": 100_000})

  # After
  runner = client.beta.messages.tool_runner(
      ...,
      betas=["compact-2026-01-12"],
      context_management={"edits": [{"type": "compact_20260112", "trigger": {"type": "input_tokens", "value": 100_000}}]},
  )
  ```

  If the loop around the runner rebuilds `messages` itself, make sure it appends the full `message.content` (compaction blocks included) - see the Compaction section of `python/claude-api/README.md`.

- **[BREAKS] Raw `bytes` as `body=`** on `client.get/post/put/patch/delete`: `body=` is always JSON-serialised now; raw payloads (and iterators, for streaming uploads) go through `content=`:

  ```python
  # Before
  client.post("/v1/example", body=b"raw payload", cast_to=httpx.Response)

  # After
  client.post("/v1/example", content=b"raw payload", cast_to=httpx2.Response)
  ```

- **[BREAKS] `isinstance(x, anthropic.Stream)` / `AsyncStream` meant to match `client.messages.stream()` objects** now returns `False` (the compatibility shim and its `DeprecationWarning` are gone). Check for `anthropic.lib.streaming.MessageStream` / `AsyncMessageStream` instead; keep `Stream` only where the value really is a raw `create(stream=True)` stream.
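
The `compaction_control` rewrite is the one item in this step with a value to adjust. A minimal sketch of the conversion, including the 50,000 floor; `compaction_kwargs` is a hypothetical helper, and it assumes the old dict sets `context_token_threshold` explicitly and that a disabled config should simply be dropped:

```python
MIN_TRIGGER_TOKENS = 50_000  # API minimum for the trigger value


def compaction_kwargs(compaction_control: dict):
    """Hypothetical helper: returns (tool_runner kwargs, whether the threshold was raised)."""
    if not compaction_control.get("enabled"):
        return {}, False  # assumption: disabled means no server-side compaction either
    # Assumption: the key is present; a KeyError here means ask the user for a value.
    old = compaction_control["context_token_threshold"]
    value = max(old, MIN_TRIGGER_TOKENS)
    kwargs = {
        "betas": ["compact-2026-01-12"],
        "context_management": {
            "edits": [
                {
                    "type": "compact_20260112",
                    "trigger": {"type": "input_tokens", "value": value},
                }
            ]
        },
    }
    return kwargs, value != old
```

A `True` second value marks a call to mention in the report. If the call already passes `betas` or `context_management`, merge into them instead of overwriting.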

## Step 9: Header names are matched case-insensitively

Usually nothing to edit. The SDK now merges `default_headers`, `extra_headers`, `with_options(default_headers=...)` and `ANTHROPIC_CUSTOM_HEADERS` case-insensitively: a later entry replaces an earlier header of the same name whatever its casing (including headers the SDK sets itself), and `omit` removes one the same way. Scan the Step 1 hits for two things and fix only those: **[DECIDE]** the same header name spelled with two casings where the code relied on both lines being sent (send one comma-joined value instead), and **[BREAKS]** `bytes` header values, which now raise - `.decode()` them.
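
Both checks can be sketched over the header maps that reach one request. `header_findings` and the sample header names are hypothetical; the function only reports, since whether duplicates were relied on is the user's call:

```python
from collections import defaultdict


def header_findings(*header_maps: dict):
    """Hypothetical helper: (names spelled with several casings, names with bytes values)."""
    spellings = defaultdict(set)
    bytes_valued = []
    for headers in header_maps:
        for name, value in headers.items():
            spellings[name.lower()].add(name)
            if isinstance(value, bytes):
                bytes_valued.append(name)  # [BREAKS]: needs .decode()
    # [DECIDE]: on 1.x only the later entry is sent for these names.
    duplicates = {key: sorted(names) for key, names in spellings.items() if len(names) > 1}
    return duplicates, bytes_valued


# Hypothetical default_headers and extra_headers for the same request.
duplicates, bytes_valued = header_findings({"X-Trace": "a"}, {"x-trace": "b", "X-Key": b"k"})
```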

## Step 10: Bedrock - a region is required

**[DECIDE]** `AnthropicBedrock()` / `AsyncAnthropicBedrock()` used to warn and fall back to `us-east-1` when no region was configured; they now raise `ValueError` at construction. Resolution order: `aws_region=` -> `AWS_REGION` / `AWS_DEFAULT_REGION` -> the region configured for the boto3 session / `aws_profile` (the profile is now honoured for region lookup). For each construction without `aws_region=`, check whether the deployment provides a region (env files, Dockerfiles, deployment manifests, AWS profile config in the repo). If it demonstrably does, nothing to do; if you cannot tell, do **not** invent a region - list the call site in the report as needing `aws_region=` or `AWS_REGION`, and only hardcode `"us-east-1"` if the user confirms that the old implicit default is what they were actually using.
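
The resolution order can be modelled to predict whether a given deployment will raise. This is a sketch of the order as described, not the SDK's code: `resolve_region` is hypothetical, and `profile_region` stands in for whatever the boto3 session / `aws_profile` reports:

```python
import os


def resolve_region(aws_region=None, env=None, profile_region=None) -> str:
    """Hypothetical model of the 1.x lookup: argument, then environment, then profile."""
    env = os.environ if env is None else env
    region = (
        aws_region
        or env.get("AWS_REGION")
        or env.get("AWS_DEFAULT_REGION")
        or profile_region
    )
    if not region:
        # 0.x warned and used us-east-1 here; 1.x raises instead.
        raise ValueError("no AWS region configured")
    return region
```

Feed it the variables found in the deployment's env files or manifests, not your local shell's environment; a `ValueError` marks a call site to list in the report.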

Streaming from Bedrock also changes: event types the SDK does not know are now skipped instead of yielded - the only known case is the `amazon-bedrock-invocationMetrics` frame. Code that filtered those frames out can be deleted; code that *consumed* invocation metrics loses them on 1.x - **[DECIDE]** list it in the report (the SDK asks such users to open an issue).

## Step 11: Verify

1. Re-run the Step 1 greps over the scope. Every remaining hit needs a reason (unrelated `httpx` use, `Raw*` names, helper `output_format=Model`, ...) - put the reasons in the report.
2. `python -m compileall -q <scope>` must pass. If the project has a type checker configured, run it - nearly every missed call site is a type error on 1.x. Run the test suite if it is runnable without credentials.
3. If 1.x is installed in the environment, confirm that both packages import and the version is 1.x: `python -c "import anthropic, httpx2; print(anthropic.__version__)"`.

## Step 12: Report

Lead with the outcome, then:

- what changed, grouped by the steps above, with file counts and the notable files;
- **decisions the user owns** - Python floor / CI matrix (Step 2), import edits vs `alias_httpx()` (Step 3), the model chosen for ported completions calls (Step 5), sampling-parameter reliance (Step 6), duplicate-casing headers (Step 9), Bedrock regions and invocation metrics (Step 10);
- if you introduced `httpx2` anywhere, one provenance line, because reviewers and supply-chain scanners flag unfamiliar package names as possible typosquats: it is the SDK's own HTTP dependency, the maintained fork of `httpx` by its original author, published by Pydantic (`github.com/pydantic/httpx2`), version line 2.x;
- what you could not verify (offline PyPI check, no type checker, tests not runnable, pre-commit hooks that need the new packages installed) and the exact commands to finish: the install / lock command and, if relevant, `pip uninstall httpx-aiohttp`.

## Checklist

- [ ] **[BREAKS]** `anthropic` requirement moved to 1.x in the project's pin style; lockfile regenerated or command given
- [ ] **[DECIDE]** Python >= 3.10 floor and CI matrix proposed as a separate hunk
- [ ] **[BREAKS]** `httpx` objects passed to / received from the SDK (custom transports, auth flows and event hooks included) come from `httpx2` - or **[DECIDE]** `httpx2.alias_httpx()` at the top of an application entry point; `httpx`-patching instrumentation / mocking (`respx`, `pytest-httpx`, `vcrpy`, OpenTelemetry, Sentry) covered by the alias; `httpx-aiohttp` dropped; `httpx2>=2.0` declared if imported
- [ ] **[BREAKS]** async `.with_raw_response`: `await` on `parse()/json()/text()/read()`; `.text` -> `.text()`, `.content` -> `.read()` everywhere; `LegacyAPIResponse` annotations replaced
- [ ] **[BREAKS]** `completions.create` / `HUMAN_PROMPT` / `AI_PROMPT` ported to Messages; **[DECIDE]** model choice surfaced
- [ ] **[BREAKS]** `temperature` / `top_p` / `top_k` removed from SDK calls - or, **[DECIDE]**, moved to `extra_body` only where the code still sends API version `2023-06-01` after the upgrade, the call pins an older model, *and* it visibly depends on the setting; raw `output_format={...}` -> `output_config={"format": ...}` everywhere (helpers included); helper `output_format=Model` untouched
- [ ] **[BREAKS]** `BetaBase64PDFBlockParam` -> `BetaRequestDocumentBlockParam`; `Transport`/`AsyncTransport`/`ProxiesTypes`/`ProxiesDict` -> `httpx2` names; `READ_MAX_BYTES` -> `DEFAULT_MAX_FILE_BYTES`
- [ ] **[BREAKS]** `parse(stream=)` -> `messages.stream()`; `compaction_control` -> server-side compaction; `body=bytes` -> `content=`; `Stream` isinstance checks retargeted
- [ ] **[DECIDE]** duplicate-casing headers joined; **[BREAKS]** `bytes` header values decoded
- [ ] **[DECIDE]** Bedrock constructions without a discoverable region listed, not guessed; invocation-metrics consumers flagged
- [ ] Step 11 verification run and Step 12 report written
