# Streaming - Python

## Quick Start

```python
import anthropic

client = anthropic.Anthropic()  # reads ANTHROPIC_API_KEY from the environment

with client.messages.stream(
    model="claude-opus-5-6",
    max_tokens=64000,
    messages=[{"role": "user", "content": "Write a story"}]
) as stream:
    for text in stream.text_stream:
        print(text, end="", flush=True)
```

### Async

```python
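import asyncio

import anthropic

async_client = anthropic.AsyncAnthropic()

async def main():
    async with async_client.messages.stream(
        model="claude-opus-5-6",
        max_tokens=64000,
        messages=[{"role": "user", "content": "Write a story"}]
    ) as stream:
        async for text in stream.text_stream:
            print(text, end="", flush=True)

asyncio.run(main())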
```

### Low-level: `stream=True`

`messages.stream()` (above) is the recommended helper - it accumulates state and exposes `text_stream` / `get_final_message()`. If you only need the raw event iterator and want lower memory use, pass `stream=True` to `messages.create()` instead:

```python
for event in client.messages.create(
    model="claude-opus-5-6",
    max_tokens=64000,
    messages=[{"role": "user", "content": "Write a story"}],
    stream=True,
):
    print(event.type)
```

This form does not accumulate a final message: there is no `text_stream` or `get_final_message()`, so you assemble whatever you need from the events yourself.
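
A minimal sketch of collecting the text from raw events, assuming the `content_block_delta` / `text_delta` event shape used elsewhere in this file. `collect_text` is a hypothetical helper, and `fake_events` stands in for a real stream so the example runs offline:

```python
from types import SimpleNamespace as NS


def collect_text(events):
    """Hypothetical helper: join the text deltas from a raw event iterator."""
    parts = []
    for event in events:
        # Check the delta type too, so thinking and tool-input deltas are skipped
        if event.type == "content_block_delta" and event.delta.type == "text_delta":
            parts.append(event.delta.text)
    return "".join(parts)


# Stand-in events (assumption: same attribute names as the SDK's raw events)
fake_events = [
    NS(type="message_start"),
    NS(type="content_block_delta", delta=NS(type="thinking_delta", thinking="plan")),
    NS(type="content_block_delta", delta=NS(type="text_delta", text="Once ")),
    NS(type="content_block_delta", delta=NS(type="text_delta", text="upon")),
    NS(type="message_stop"),
]
print(collect_text(fake_events))  # Once upon
```

With a real client, pass the result of `client.messages.create(..., stream=True)` in place of `fake_events`.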

---

## Handling Different Content Types

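Claude may return text, thinking, or tool-use blocks. Branch on the block type at `content_block_start` and on the delta type at `content_block_delta`. The example in this section covers text and thinking; tool use is covered in Streaming with Tool Use.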

> **Fable / Mythos 5/5.1/5.2 / Opus 4.6+ / Sonnet 4.6+:** Use `thinking={"type": "adaptive"}`. On Opus 5+ and Sonnet 5+, omitting `thinking` entirely also gives you adaptive thinking (Claude Opus 5.6, Claude Sonnet 5.6, and Claude Opus 5.5 accept no other setting - `disabled` and `budget_tokens` both return a 400 error). On older models, use `thinking={"type": "enabled", "budget_tokens": N}` instead. On Claude Opus 5.6 and Claude Sonnet 5.6, a summary arrives only when its thinking block finishes.

```python
with client.messages.stream(
    model="claude-opus-5-6",
    max_tokens=64000,
    # display opt-in: default is omitted (empty thinking text) on Fable 5/5.1/5.2,
    # Mythos 5/5.1/5.2, Opus 4.7+, and Sonnet 5+
    thinking={"type": "adaptive", "display": "summarized"},
    messages=[{"role": "user", "content": "Analyze this problem"}]
) as stream:
    for event in stream:
        if event.type == "content_block_start":
            if event.content_block.type == "thinking":
                print("\n[Thinking...]")
            elif event.content_block.type == "text":
                print("\n[Response:]")

        elif event.type == "content_block_delta":
            if event.delta.type == "thinking_delta":
                print(event.delta.thinking, end="", flush=True)
            elif event.delta.type == "text_delta":
                print(event.delta.text, end="", flush=True)
```
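
If one code path serves both newer and older models, the choice between the two `thinking` forms can live in one place. A minimal sketch: `thinking_param`, its `supports_adaptive` flag, and the default budget are hypothetical, and the check that the budget stays below `max_tokens` is an assumption to confirm for your model:

```python
def thinking_param(supports_adaptive, max_tokens, budget_tokens=16000):
    """Hypothetical helper: build the value for the `thinking` argument."""
    if supports_adaptive:
        # Opt in to summaries so the thinking text is not empty
        return {"type": "adaptive", "display": "summarized"}
    # Assumption: the thinking budget must be smaller than max_tokens
    if budget_tokens >= max_tokens:
        raise ValueError("budget_tokens must be less than max_tokens")
    return {"type": "enabled", "budget_tokens": budget_tokens}


print(thinking_param(True, 64000))   # {'type': 'adaptive', 'display': 'summarized'}
print(thinking_param(False, 64000))  # {'type': 'enabled', 'budget_tokens': 16000}
```

Passing an explicit flag avoids parsing model names, which change between releases.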

---

## Streaming with Tool Use

The Python tool runner supports streaming: pass `stream=True` to `client.beta.messages.tool_runner(...)` and each iteration yields a stream you consume event by event, with `get_final_message()` returning the accumulated message for that turn (see `shared/tool-use-concepts.md` -> Tool Runner vs Manual Loop). Declare tool-runner tools with `@beta_tool(eager_input_streaming=True)` so their inputs stream as they are generated (default rule: `shared/tool-use-concepts.md` -> Eager input streaming).

The runner never calls your function on unparseable input. Instead, the `ValueError` surfaces while you iterate the per-turn stream, so wrap the `for ... in runner` loop in a `try` and, on failure, start a new runner from a history you mirror while iterating. For each yielded stream, in this order:

1. Take `message = stream.get_final_message()` and append it (the assistant turn).
2. Check its `stop_reason`. On anything but `tool_use` or `pause_turn`, stop right there and never call `generate_tool_call_response()` for that turn (it executes the tools).
3. Only for a turn that continues, append `runner.generate_tool_call_response()` (the matching `tool_result` user turn) when it is not `None` (a paused turn has none).

The mirror is necessary because the Python runner exposes no `params` read and a consumed runner cannot be iterated again. It must be complete because the API rejects a history missing the tool-result half of a continued turn. From `anthropic` 1.1.0 the runner resumes `pause_turn` itself (earlier releases: `tool-use.md` -> Server tools with the tool runner); a truncated text answer is simply the final message.
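
The mirror-and-restart order described above can be sketched as follows. `run_with_restarts`, `make_runner`, and the restart cap are hypothetical; `FakeRunner` and `FakeStream` are stand-ins that imitate only the runner calls named above, so the example runs offline:

```python
from types import SimpleNamespace as NS


def run_with_restarts(make_runner, messages, max_restarts=2):
    """Hypothetical helper: mirror the history and restart on unparseable tool input."""
    history = list(messages)
    failures = 0
    while True:
        runner = make_runner(list(history))  # a consumed runner cannot be reused
        try:
            for stream in runner:
                for event in stream:  # ValueError surfaces here
                    if event.type == "text":
                        print(event.text, end="", flush=True)
                message = stream.get_final_message()
                failures = 0  # the cap counts consecutive failures
                history.append({"role": "assistant", "content": message.content})
                if message.stop_reason not in ("tool_use", "pause_turn"):
                    return history  # final turn: do not execute any tools
                tool_response = runner.generate_tool_call_response()
                if tool_response is not None:  # a paused turn has none
                    history.append(tool_response)
            return history
        except ValueError:
            failures += 1
            if failures > max_restarts:
                raise


class FakeStream:  # stand-in for one per-turn stream (assumption)
    def __init__(self, stop_reason, broken=False):
        self.stop_reason, self.broken = stop_reason, broken

    def __iter__(self):
        if self.broken:
            raise ValueError("unparseable tool input")
        return iter([])

    def get_final_message(self):
        return NS(content=f"<{self.stop_reason}>", stop_reason=self.stop_reason)


class FakeRunner:  # stand-in for the tool runner (assumption)
    def __init__(self, streams):
        self.streams = streams

    def __iter__(self):
        return iter(self.streams)

    def generate_tool_call_response(self):
        return {"role": "user", "content": "<tool_result>"}


# The first runner fails on its second turn; the second runner finishes.
scripts = iter([
    [FakeStream("tool_use"), FakeStream("tool_use", broken=True)],
    [FakeStream("end_turn")],
])
history = run_with_restarts(lambda msgs: FakeRunner(next(scripts)),
                            [{"role": "user", "content": "task"}])
print([m["role"] for m in history])  # ['user', 'assistant', 'user', 'assistant']
```

With a real client, `make_runner` would call `client.beta.messages.tool_runner(...)` with `stream=True` and `messages` set to the mirrored history it receives.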

Use the manual-loop pattern below only when you're not using the tool runner and need per-token streaming with tools. Set `"eager_input_streaming": True` on each user-defined tool. With eager streaming the server no longer validates the input, so handle three cases from the Python SDK's tolerant parser:

1. **Truncated input** - It returns a partial object; check `stop_reason == "max_tokens"`.
2. **Malformed JSON** - It can return a silently truncated object; validate the parsed input before running the tool.
3. **JSON it cannot parse at all** - It raises `ValueError` **from the stream iterator**, so that guard wraps the stream, not the final-message read.

Schema validation is not path validation: the model-supplied `path` is untrusted output, so confine it to a project root before writing (`shared/tool-use-concepts.md` -> the text-editor security note):

```python
import json
from pathlib import Path

import anthropic

client = anthropic.Anthropic()
ROOT = Path.cwd().resolve()

tools = [
    {
        "name": "write_file",
        "description": "Write text to a file at the given path",
        "eager_input_streaming": True,  # stream large inputs as generated
        "input_schema": {
            "type": "object",
            "properties": {
                "path": {"type": "string"},
                "contents": {"type": "string"},
            },
            "required": ["path", "contents"],
        },
    }
]

task = "Write a short README.md for this project"  # placeholder prompt
messages = [{"role": "user", "content": task}]
json_retries = 0

while True:
    try:
        with client.messages.stream(
            model="claude-opus-5-6",
            max_tokens=64000,
            tools=tools,
            messages=messages,
        ) as stream:
            for event in stream:
                if event.type == "text":
                    print(event.text, end="", flush=True)
                elif event.type == "input_json":
                    # Tool input fragment - arrives immediately with eager streaming
                    print(event.partial_json, end="", flush=True)
            response = stream.get_final_message()
        json_retries = 0  # the cap is on consecutive failures of one turn
    except ValueError:
        # JSON the SDK could not parse at all. It raised before the tool_use
        # block completed, so there is no tool_use_id to answer; re-issue the
        # turn (bounded). API errors are not ValueError and propagate.
        json_retries += 1
        if json_retries > 2:
            raise
        continue

    # Server-side tool hit its iteration limit: append the turn and re-send
    if response.stop_reason == "pause_turn":
        messages.append({"role": "assistant", "content": response.content})
        continue

    if response.stop_reason == "schema_enforcement_failed":
        raise RuntimeError("output never matched the schema")

    tool_uses = [b for b in response.content if b.type == "tool_use"]
    if response.stop_reason in ("end_turn", "refusal") or not tool_uses:
        # end_turn, a text-only answer, or a refusal (which can cut a
        # tool_use off mid-input): nothing to run
        break
    if response.stop_reason == "max_tokens":
        # A truncated tool input parses as a valid partial object; don't run it.
        raise RuntimeError("tool input truncated; retry with a higher max_tokens")
    if response.stop_reason != "tool_use":
        raise RuntimeError(f"stopped early: {response.stop_reason}")

    # The SDK's tolerant parser can return a silently truncated or mistyped
    # input (for example at an unescaped inner quote), so validate first.
    tool_results = []
    for block in tool_uses:
        args = block.input
        if not (isinstance(args, dict) and isinstance(args.get("path"), str)
                and isinstance(args.get("contents"), str)):
            tool_results.append({"type": "tool_result", "tool_use_id": block.id, "is_error": True,
                                 "content": json.dumps({"INVALID_JSON": json.dumps(args)})})
            continue
        # `path` is untrusted model output: resolve it and reject anything that
        # escapes the project root (`..`, absolute paths, symlinks) before the
        # write - schema validation alone does not check this.
        target = (ROOT / args["path"]).resolve()
        if not target.is_relative_to(ROOT):
            tool_results.append({"type": "tool_result", "tool_use_id": block.id, "is_error": True,
                                 "content": "path escapes the project root"})
            continue
        # run_tool is your own dispatcher, not an SDK function
        tool_results.append({"type": "tool_result", "tool_use_id": block.id,
                             "content": run_tool(block.name, {**args, "path": str(target)})})
    messages.append({"role": "assistant", "content": response.content})
    messages.append({"role": "user", "content": tool_results})
```
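
The loop calls `run_tool` without defining it. One minimal sketch, assuming a name-to-handler table and a string result for the `tool_result` content; `HANDLERS`, the handler body, and the message formats are hypothetical:

```python
import tempfile
from pathlib import Path


def write_file(args):
    """Hypothetical handler: assumes `path` was already confined to the project root."""
    target = Path(args["path"])
    target.parent.mkdir(parents=True, exist_ok=True)  # create missing directories
    target.write_text(args["contents"], encoding="utf-8")
    return f"wrote {len(args['contents'])} characters to {target.name}"


HANDLERS = {"write_file": write_file}  # hypothetical dispatch table


def run_tool(name, args):
    """Look up the handler by tool name and return its result as a string."""
    handler = HANDLERS.get(name)
    if handler is None:
        return f"unknown tool: {name}"
    return handler(args)


# Demo in a throwaway directory
with tempfile.TemporaryDirectory() as tmp:
    demo_path = Path(tmp) / "notes" / "a.txt"
    result = run_tool("write_file", {"path": str(demo_path), "contents": "hello"})
    written = demo_path.read_text(encoding="utf-8")
print(result)  # wrote 5 characters to a.txt
```

This sketch lets `OSError` propagate; catch it in the loop and send an `is_error` result if the model should see write failures.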

---

## Getting the Final Message

```python
with client.messages.stream(
    model="claude-opus-5-6",
    max_tokens=64000,
    messages=[{"role": "user", "content": "Hello"}]
) as stream:
    for text in stream.text_stream:
        print(text, end="", flush=True)

    # Get full message after streaming
    final_message = stream.get_final_message()
    print(f"\n\nTokens used: {final_message.usage.output_tokens}")
```

The SDK assembles the text, tool inputs and usage, so don't collect them from events yourself.
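
A minimal sketch of reading the assembled message, assuming `text` blocks expose `.text` and `tool_use` blocks expose `.name` and `.input` as in the tool loop above. `split_content` is a hypothetical helper and `fake_message` is a stand-in for the result of `get_final_message()`:

```python
from types import SimpleNamespace as NS


def split_content(message):
    """Hypothetical helper: return (joined text, list of (tool name, input))."""
    text = "".join(b.text for b in message.content if b.type == "text")
    tool_calls = [(b.name, b.input) for b in message.content if b.type == "tool_use"]
    return text, tool_calls


# Stand-in for a final message (assumption: same attribute names as the SDK's blocks)
fake_message = NS(content=[
    NS(type="text", text="Saving the file."),
    NS(type="tool_use", name="write_file", input={"path": "a.txt", "contents": "hi"}),
])
text, tool_calls = split_content(fake_message)
print(text)  # Saving the file.
```

Filtering by `type` is safer than indexing `content[0]`, which may be a thinking or tool-use block.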

---

## Error Handling in Streams

```python
import anthropic

client = anthropic.Anthropic()

try:
    with client.messages.stream(
        model="claude-opus-5-6",
        max_tokens=64000,
        messages=[{"role": "user", "content": "Write a story"}]
    ) as stream:
        for text in stream.text_stream:
            print(text, end="", flush=True)
except anthropic.APIConnectionError:
    print("\nConnection lost. Please retry.")
except anthropic.RateLimitError:  # subclass of APIStatusError, so catch it first
    print("\nRate limited. Please wait and retry.")
except anthropic.APIStatusError as e:
    print(f"\nAPI error: {e.status_code}")
```
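
When a stream fails midway, you may have incomplete content, so save the text as it arrives. A minimal sketch: `read_with_partial` and its `recoverable` argument are hypothetical, and the built-in `ConnectionError` stands in for whichever exceptions you treat as recoverable:

```python
def read_with_partial(text_stream, recoverable):
    """Hypothetical helper: return (text received so far, whether the stream finished)."""
    parts = []
    try:
        for text in text_stream:
            parts.append(text)
    except recoverable:
        return "".join(parts), False  # interrupted: the content is incomplete
    return "".join(parts), True


def dropped_stream():
    # Stand-in for stream.text_stream that loses its connection (assumption)
    yield "Once "
    yield "upon"
    raise ConnectionError("connection lost")


partial, finished = read_with_partial(dropped_stream(), ConnectionError)
print(partial, finished)  # Once upon False
```

With a real stream, pass `stream.text_stream` and a tuple of exception types. A mid-stream drop raises `anthropic.APIConnectionError`, or its subclass `anthropic.APITimeoutError` for a timeout; earlier SDK releases raised the underlying HTTP library's own error, so check what your SDK version raises.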

---

## Stream Event Types

| Event Type            | Description                                  | When it fires                              |
| --------------------- | -------------------------------------------- | ------------------------------------------ |
| `message_start`       | Message metadata                             | Once at the beginning                      |
| `content_block_start` | New content block beginning                  | When a text/thinking/tool_use block starts |
| `content_block_delta` | Incremental content update                   | For each token/chunk                       |
| `content_block_stop`  | Content block complete                       | When a block finishes                      |
| `message_delta`       | Message-level updates (`stop_reason`, usage) | After the content blocks                   |
| `message_stop`        | Message complete                             | Once at the end                            |
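
A minimal sketch of where each piece of metadata lives in a raw stream, assuming `message_start` carries the input token count and the usage on `message_delta` is a running total. `stream_stats` is a hypothetical helper, and the stand-in events use placeholder token counts:

```python
from types import SimpleNamespace as NS


def stream_stats(events):
    """Hypothetical helper: pull block types, usage, and stop_reason from raw events."""
    stats = {"blocks": [], "input_tokens": None, "output_tokens": None, "stop_reason": None}
    for event in events:
        if event.type == "message_start":
            stats["input_tokens"] = event.message.usage.input_tokens
        elif event.type == "content_block_start":
            stats["blocks"].append(event.content_block.type)
        elif event.type == "message_delta":
            stats["stop_reason"] = event.delta.stop_reason
            # Assumption: the count is cumulative, so overwrite rather than add
            stats["output_tokens"] = event.usage.output_tokens
    return stats


# Stand-in events in the order the table lists them; token counts are placeholders
sample = [
    NS(type="message_start", message=NS(usage=NS(input_tokens=10))),
    NS(type="content_block_start", content_block=NS(type="text")),
    NS(type="content_block_delta", delta=NS(type="text_delta", text="Hi")),
    NS(type="content_block_stop"),
    NS(type="message_delta", delta=NS(stop_reason="end_turn"), usage=NS(output_tokens=3)),
    NS(type="message_stop"),
]
stats = stream_stats(sample)
print(stats["stop_reason"])  # end_turn
```

This is mainly useful with `stream=True`; `messages.stream()` already exposes the same values on the final message.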

---

## Best Practices

1. **Always flush output** - Use `flush=True` to show tokens immediately
2. **Handle partial responses** - If the stream is interrupted, treat the content received so far as incomplete
3. **Track token usage** - Read it from the `message_delta` event or from `usage` on the final message
4. **Use timeouts** - Set `timeout` on the client, or per request with `client.with_options(timeout=...)`
5. **Default to streaming** - Call `get_final_message()` for the complete response; you get timeout protection without handling individual events
6. **Large `max_tokens` without streaming raises `ValueError`** - The SDK refuses non-streaming requests it estimates will exceed ~10 minutes, because idle connections drop. To avoid the guard, stream (`messages.stream()` or `stream=True`) or explicitly override `timeout`.
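
The timeout and default-to-streaming practices can be combined in one small wrapper. A minimal sketch: `complete` and its default timeout are hypothetical, and `FakeClient` is a stand-in that imitates only `with_options` and `messages.stream` so the example runs offline:

```python
from contextlib import contextmanager
from types import SimpleNamespace as NS


def complete(client, timeout=120.0, **request):
    """Hypothetical helper: stream the request but return only the final message."""
    with client.with_options(timeout=timeout).messages.stream(**request) as stream:
        return stream.get_final_message()  # consumes the stream for you


class FakeClient:  # stand-in for anthropic.Anthropic() (assumption)
    def with_options(self, timeout):
        self.timeout = timeout
        return self

    @property
    def messages(self):
        return self

    @contextmanager
    def stream(self, **request):
        self.request = request
        yield NS(get_final_message=lambda: NS(stop_reason="end_turn"))


fake = FakeClient()
message = complete(fake, model="claude-opus-5-6", max_tokens=64000,
                   messages=[{"role": "user", "content": "Hello"}])
print(message.stop_reason)  # end_turn
```

Callers get a complete message as they would from `messages.create()`, without tripping the large-`max_tokens` guard.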
