# Managed Agents - Python

> **Bindings not shown here:** This README covers the most common managed-agents flows for Python. If you need a class, method, namespace, field, or behavior that isn't shown, fetch the Python SDK repo **or the relevant docs page** from `shared/live-sources.md` rather than guess. Do not extrapolate from cURL shapes or another language's SDK.

> **Agents are persistent - create once, reference by ID.** Store the agent ID returned by `agents.create` and pass it to every subsequent `sessions.create`; do not call `agents.create` in the request path. **Recommended:** define agents and environments as version-controlled files synced with `ant apply` - see `shared/anthropic-cli.md` (its live-docs URL is in `shared/live-sources.md`). The CLI owns the control plane (create/update); your code owns the data plane (sessions started with the stored ID). The examples below create agents in code for the cases where you must provision programmatically; in production, that call belongs in setup.

## Installation

```bash
pip install anthropic
```

## Client Initialization

```python
import anthropic

# Default - resolves credentials from the environment:
# ANTHROPIC_API_KEY, or ANTHROPIC_AUTH_TOKEN, or an `ant auth login` profile.
# Prefer this for local dev; don't hardcode a key.
client = anthropic.Anthropic()

# Explicit API key (only when you must inject a specific key)
client = anthropic.Anthropic(api_key="your-api-key")
```

---

## Create an Environment

```python
environment = client.beta.environments.create(
    name="my-dev-env",
    config={
        "type": "cloud",
        "networking": {"type": "limited", "allow_package_managers": True, "allow_mcp_servers": True},
    },
)
print(environment.id)  # env_...
```

---

## Create an Agent (required first step)

> Warning: **A session needs an agent that already exists.** `model`/`system`/`tools` are set on the agent object; a session can override them for that session only, with the `agent_with_overrides` form of `agent` (`shared/managed-agents-core.md` § Override agent configuration for a session). Always create the agent first, with `ant apply` or `agents.create()`. The session then takes `agent=agent.id` or `agent={"type": "agent", "id": agent.id, "version": agent.version}`.

### Minimal

The examples on this page turn both web tools off. Set `enabled` to `True` on `web_fetch` / `web_search` only when the job as described needs the web; for a general-purpose or open-ended job, leave them off and tell the user how to switch them on. See `shared/managed-agents-tools.md` § Agent Toolset.

The examples also set the `auto` permission policy, under which a call can pause for your approval; the event loop under Stream Events answers it. When nobody is watching the run, answer `deny`. Never answer `allow` to every paused call.

```python
# 1. Create the agent (reusable, versioned)
agent = client.beta.agents.create(
    name="Coding Assistant",
    model="claude-opus-5-6",
    tools=[
        {
            "type": "agent_toolset_20260401",
            "default_config": {"enabled": True, "permission_policy": {"type": "auto"}},
            "configs": [
                {"name": "web_fetch", "enabled": False},
                {"name": "web_search", "enabled": False},
            ],
        },
    ],
)

# 2. Start a session
session = client.beta.sessions.create(
    agent={"type": "agent", "id": agent.id, "version": agent.version},
    environment_id=environment.id,
    async_tools={"type": "enabled"},
)
print(session.id, session.status)
print(f"Trace: https://platform.claude.com/workspaces/default/agents/sessions/{session.id}")  # swap 'default' for your workspace ID if the API key is not in the Default workspace
```
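
To keep `agents.create` out of the request path when you provision in code, persist the reference once and read it back afterwards. A minimal sketch, assuming a local JSON file is acceptable storage; `load_or_create_agent` and the file path are hypothetical, not SDK features.

```python
import json
from pathlib import Path


def load_or_create_agent(client, path, **agent_params):
    """Hypothetical helper: return a session-ready agent reference, creating the agent only once."""
    path = Path(path)
    if path.exists():
        # Already provisioned: reuse the stored ID and version, make no API call
        return json.loads(path.read_text())
    agent = client.beta.agents.create(**agent_params)
    ref = {"type": "agent", "id": agent.id, "version": agent.version}
    path.write_text(json.dumps(ref))  # assumption: a local file; a config store works too
    return ref
```

Run it from a single setup step and pass the result as `agent=` to `sessions.create`. Once the file exists, changed `agent_params` are ignored, and two processes starting together could each create an agent.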

### With system prompt and custom tools

```python
import os

agent = client.beta.agents.create(
    name="Code Reviewer",
    model="claude-opus-5-6",
    system="You are a senior code reviewer.",
    tools=[
        {
            "type": "agent_toolset_20260401",
            "default_config": {"permission_policy": {"type": "auto"}},
            "configs": [
                {"name": "web_fetch", "enabled": False},
                {"name": "web_search", "enabled": False},
            ],
        },
        {
            "type": "custom",
            "name": "run_tests",
            "description": "Run the test suite",
            "input_schema": {
                "type": "object",
                "properties": {
                    "test_path": {"type": "string", "description": "Path to test file"}
                },
                "required": ["test_path"],
            },
            "permission_policy": {"type": "auto"},
        },
    ],
)

session = client.beta.sessions.create(
    agent={"type": "agent", "id": agent.id, "version": agent.version},
    environment_id=environment.id,
    async_tools={"type": "enabled"},
    title="Code review session",
    resources=[
        {
            "type": "github_repository",
            "url": "https://github.com/owner/repo",
            "mount_path": "/workspace/repo",
            "authorization_token": os.environ["GITHUB_TOKEN"],
            "checkout": {"type": "branch", "name": "main"},
        }
    ],
)
```

---

## Send a User Message

```python
client.beta.sessions.events.send(
    session_id=session.id,
    events=[
        {
            "type": "user.message",
            "content": [{"type": "text", "text": "Review the auth module"}],
        }
    ],
)
```

> Tip: **Stream-first:** Open the stream *before* sending the message. The stream only delivers events that occur after it opens. See [Steering Patterns](../../shared/managed-agents-events.md#steering-patterns).

---

## Define an Outcome (default kickoff for one deliverable)

When the session's job is one checkable deliverable (an artifact, a report, a PR), kick off with `user.define_outcome` instead of `user.message`: the harness grades each iteration against your rubric, and the agent revises until it passes. Send one or the other, never both. See [Outcomes](../../shared/managed-agents-outcomes.md) for the event reference and rubric-writing guidance.

The job below reads live prices, so its agent needs `web_search` and `web_fetch` set to `"enabled": True`. Under the `limited` networking created above, those tools reach only the hosts in `allowed_hosts`; with none listed, they return no page or search result. List the sites the job reads there, keeping in mind that a listed host is also open to the sandbox.

When the sites can't be listed in advance, the other mode is `unrestricted`, which gives the whole sandbox full egress, not only the web tools. Offer it to the user with that warning and do not choose it for them. If they take it, keep secrets and sensitive files out of the sandbox (see [Environments](../../shared/managed-agents-environments.md)).

```python
STARTER_RUBRIC = """# Report rubric - starter, tune the criteria
- Output is a single `report.md` in /mnt/session/outputs/
- Every claim cites a source URL
- Includes a summary table with one row per competitor
- Prices are current as of the run date and each row says where it was read from
- No placeholder text, TODOs, or empty sections remain
"""

client.beta.sessions.events.send(
    session_id=session.id,
    events=[
        {
            "type": "user.define_outcome",
            "description": "Write a competitor-pricing report as report.md",
            "rubric": {"type": "text", "content": STARTER_RUBRIC},
            "max_iterations": 5,  # optional; default 3, max 20
        }
    ],
)
```
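
The pricing job needs a different setup from the earlier examples: web tools on, and the sites it reads allowed. A minimal sketch, assuming `allowed_hosts` is a list of hostnames inside the `networking` object (check the Environments page for the exact format); the hostnames are hypothetical.

```python
# Hypothetical hosts - replace with the sites the job actually reads
PRICING_HOSTS = ["competitor-a.example.com", "competitor-b.example.com"]

# Pass as config= to environments.create
environment_config = {
    "type": "cloud",
    "networking": {
        "type": "limited",
        "allowed_hosts": PRICING_HOSTS,  # assumption: key placement and format; also opens these hosts to the sandbox
        "allow_package_managers": True,
        "allow_mcp_servers": True,
    },
}

# Pass as tools= to agents.create
agent_tools = [
    {
        "type": "agent_toolset_20260401",
        "default_config": {"enabled": True, "permission_policy": {"type": "auto"}},
        "configs": [
            {"name": "web_fetch", "enabled": True},
            {"name": "web_search", "enabled": True},
        ],
    },
]
```

Both halves are needed: enabling the tools without listing hosts returns nothing, and listing hosts without enabling the tools gives the agent no web tool to call.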

---

## Stream Events (SSE)

A stream can fail, or end without an error, before the turn is over, so reconnect until you read the status that ends the turn (`shared/managed-agents-client-patterns.md` Pattern 1). The code below leaves out reconnection to show the event handling alone.

```python
import json

# Stream-first: open stream, then send while stream is live
with client.beta.sessions.events.stream(
    session_id=session.id,
) as stream:
    client.beta.sessions.events.send(
        session_id=session.id,
        events=[{"type": "user.message", "content": [{"type": "text", "text": "..."}]}],
    )
    for event in stream:
        ...  # process events

# Standalone stream iteration:
with client.beta.sessions.events.stream(
    session_id=session.id,
) as stream:
    for event in stream:
        if event.type == "agent.message":
            for block in event.content:
                if block.type == "text":
                    print(block.text, end="", flush=True)
        elif event.type == "agent.custom_tool_use":
            # Custom tool invocation
            print(f"\nCustom tool call: {event.name}")
            print(f"Input: {json.dumps(event.input)}")
            # evaluated_permission decides whether you run it (full loop below)
        elif (event.type == "agent.tool_use" or event.type == "agent.mcp_tool_use") and event.evaluated_permission == "ask":
            # Paused for your decision (always_ask, or auto with no determination)
            client.beta.sessions.events.send(
                session_id=session.id,
                events=[{
                    "type": "user.tool_confirmation",
                    "tool_use_id": event.id,
                    # you write approve(): ask a person or apply your own rule; deny when unattended
                    "result": "allow" if approve(event) else "deny",
                }],
            )
        elif event.type == "session.status_idle":
            print("\n--- Agent idle ---")
            if event.stop_reason.type != "requires_action":  # requires_action: waiting on you, keep streaming
                break
        elif event.type == "session.status_terminated":
            print("\n--- Session terminated ---")
            break
```
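
The loop leaves `approve()` to you. A minimal sketch that denies by default, assuming an interactive terminal means a person is watching; that check and the `attended` / `ask` parameters are illustrative assumptions, so swap in your own signal if approvals come through a UI or chat.

```python
import json
import sys


def approve(event, attended=None, ask=input) -> bool:
    """Return True only on an explicit yes from a person."""
    if attended is None:
        # Assumption: a TTY on stdin means someone is watching the run
        attended = sys.stdin is not None and sys.stdin.isatty()
    if not attended:
        return False  # unattended: always deny
    try:
        answer = ask(f"Allow {event.name} with input {json.dumps(event.input)}? [y/N] ")
    except EOFError:
        return False  # input closed before an answer: deny
    return answer.strip().lower() in ("y", "yes")
```

Anything other than `y` or `yes`, including an empty line, counts as a deny.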

---

## Run Custom Tools with the Session Tool Runner

The runner executes allowed custom tool calls for you, sends their results, and reconnects. It doesn't send confirmations or show you the agent's messages, so run it beside your own event loop.

In the example, that loop is `follow_session`, which you write from Stream Events above using the async client. It sends the `user.message` and must reconnect until the turn is over (`shared/managed-agents-client-patterns.md` Pattern 1), because the runner is cancelled as soon as `follow_session` returns. **Extend its `ask` branch to `agent.custom_tool_use`**, and leave running the tool to the runner. Don't block the event loop in `approve()` or in an async tool: move blocking work to `asyncio.to_thread`.

Use the latest SDK: an older runner can run a denied call. For its limits, and when to write the loop yourself, see `shared/managed-agents-tools.md` -> Custom Tools.

```python
import asyncio  # TaskGroup needs Python 3.11+

from anthropic import AsyncAnthropic, beta_async_tool

@beta_async_tool
async def run_tests(test_path: str) -> str:  # named as on the agent
    return "All 42 tests passed."

async def main() -> None:
    client = AsyncAnthropic()
    runner = client.beta.sessions.events.tool_runner(session.id, tools=[run_tests], max_idle=None)
    async with asyncio.TaskGroup() as group:
        running = group.create_task(runner.until_done())
        await follow_session(client)
        running.cancel()

asyncio.run(main())
```
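
One possible shape for `follow_session`, as a sketch rather than a reference. It assumes the session is idle when called, and its extra parameters (`session_id`, `text`, `approve`, `retry_on`, `delay`) are hypothetical additions. On each connect it opens the stream, catches up from history, and skips events it has already handled.

```python
import asyncio

TOOL_CALLS = ("agent.tool_use", "agent.mcp_tool_use", "agent.custom_tool_use")


async def follow_session(client, session_id, text, approve, retry_on=(ConnectionError,), delay=1.0):
    """Hypothetical sketch: send one message and follow the session until the turn ends."""
    api = client.beta.sessions.events
    # Skip earlier turns, so an old idle status doesn't end this one
    seen = {event.id async for event in api.list(session_id)}

    async def handle(event) -> bool:
        """Handle one event; return True when the turn is over."""
        if event.id in seen:
            return False
        if event.type == "agent.message":
            for block in event.content:
                if block.type == "text":
                    print(block.text, end="", flush=True)
        elif event.type in TOOL_CALLS and event.evaluated_permission == "ask":
            # approve() may block on a person, so keep it off the event loop
            allowed = await asyncio.to_thread(approve, event)
            await api.send(session_id, events=[{
                "type": "user.tool_confirmation",
                "tool_use_id": event.id,
                "result": "allow" if allowed else "deny",
            }])
        seen.add(event.id)  # added last, so a failed send is asked again after reconnecting
        if event.type == "session.status_idle":
            return event.stop_reason.type != "requires_action"
        return event.type == "session.status_terminated"

    await api.send(session_id, events=[
        {"type": "user.message", "content": [{"type": "text", "text": text}]},
    ])
    while True:
        try:
            # Open the stream before listing history, so no event falls between them
            async with await api.stream(session_id) as stream:
                async for event in api.list(session_id):
                    if await handle(event):
                        return
                async for event in stream:
                    if await handle(event):
                        return
        except retry_on as error:
            status = getattr(error, "status_code", None) or 500
            if 400 <= status < 500 and status not in (408, 409, 429):
                raise  # a retry can't change this answer
        await asyncio.sleep(delay)
```

With the SDK, call it as `await follow_session(client, session.id, "...", approve, retry_on=(APIError,))`, importing `APIError` from `anthropic`. Sending before the stream opens is safe here only because the history pass picks up anything missed.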

---

## Provide Custom Tool Result

```python
client.beta.sessions.events.send(
    session_id=session.id,
    events=[
        {
            "type": "user.custom_tool_result",
            "custom_tool_use_id": "sevt_abc123",  # id of the agent.custom_tool_use event
            "content": [{"type": "text", "text": "All 42 tests passed."}],
        }
    ],
)
```
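
A tool that raises still needs an answer, sent with `is_error` set. A minimal sketch that builds the event for both outcomes; `tool_result_event` is a hypothetical helper, and it assumes the tool takes its input as keyword arguments and returns a string.

```python
def tool_result_event(call_id, tool, tool_input):
    """Hypothetical helper: run a tool and build its user.custom_tool_result event."""
    try:
        text, is_error = tool(**tool_input), False
    except Exception as error:
        # Report the failure to the agent instead of crashing the client
        text, is_error = f"Tool failed: {error}", True
    return {
        "type": "user.custom_tool_result",
        "custom_tool_use_id": call_id,
        "content": [{"type": "text", "text": text or "(no output)"}],
        "is_error": is_error,
    }
```

Pass the returned dict in `events=[...]` to `events.send`, and call the helper only for a call that was allowed.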

---

## Poll Events

```python
events = client.beta.sessions.events.list(
    session_id=session.id,
)
for event in events.data:
    print(f"{event.type}: {event.id}")
```

> Warning: **Prefer the SDK over raw `requests`/`httpx`.** If you hand-roll a poll loop, don't assume `timeout=(5, 60)` or `httpx.Timeout(120)` caps total call duration - both are **per-chunk** read timeouts (reset on every byte), so a trickling response can block forever. For a hard wall-clock deadline, track `time.monotonic()` at the loop level and bail explicitly, or wrap with `asyncio.wait_for()`. See [Receiving Events](../../shared/managed-agents-events.md#receiving-events).
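
A `time.monotonic()` check only fires between calls, while `asyncio.wait_for()` can also cancel a call that is still trickling. A minimal sketch of the second option with the async client; both function names and the default timings are hypothetical.

```python
import asyncio


async def wait_for_turn_end(client, session_id, seen, interval=2.0):
    """Hypothetical poll loop: return the event that ends the turn. `seen` holds event IDs to skip."""
    while True:
        async for event in client.beta.sessions.events.list(session_id):
            if event.id in seen:
                continue
            seen.add(event.id)
            if event.type == "session.status_terminated":
                return event
            if event.type == "session.status_idle" and event.stop_reason.type != "requires_action":
                return event
        await asyncio.sleep(interval)


async def poll_with_deadline(client, session_id, seen, deadline=600.0, interval=2.0):
    # One wall-clock budget for the whole loop; raises asyncio.TimeoutError when it runs out
    return await asyncio.wait_for(
        wait_for_turn_end(client, session_id, seen, interval), timeout=deadline
    )
```

Fill `seen` with the IDs already in the history before you send the message, so an earlier turn's idle status doesn't end the wait. The deadline stops your client waiting; it does not stop the session.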

---

## Full Streaming Loop with Custom Tools

This example handles each custom tool call by its `evaluated_permission`, and needs Python 3.10 or later for `match`. You write `call_tool(name, input)` and `approved_by_user(name, input)`. Open the stream before you send the `user.message`.

```python
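with client.beta.sessions.events.stream(session.id) as stream:
    # The stream is open, so it is safe to start the turn.
    client.beta.sessions.events.send(
        session.id,
        events=[{"type": "user.message", "content": [{"type": "text", "text": "..."}]}],
    )
    for event in stream: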
        match event.type:
            case "agent.custom_tool_use":
                match event.evaluated_permission:
                    case "allow":
                        client.beta.sessions.events.send(
                            session.id,
                            events=[
                                {
                                    "type": "user.custom_tool_result",
                                    "custom_tool_use_id": event.id,
                                    "content": [
                                        {
                                            "type": "text",
                                            "text": call_tool(event.name, event.input),
                                        }
                                    ],
                                },
                            ],
                        )
                    case "ask":
                        approved = approved_by_user(event.name, event.input)
                        client.beta.sessions.events.send(
                            session.id,
                            events=[
                                {
                                    "type": "user.tool_confirmation",
                                    "tool_use_id": event.id,
                                    "result": "allow" if approved else "deny",
                                },
                            ],
                        )
                        if approved:
                            client.beta.sessions.events.send(
                                session.id,
                                events=[
                                    {
                                        "type": "user.custom_tool_result",
                                        "custom_tool_use_id": event.id,
                                        "content": [
                                            {
                                                "type": "text",
                                                "text": call_tool(
                                                    event.name, event.input
                                                ),
                                            }
                                        ],
                                    },
                                ],
                            )
                # On deny, do nothing: the server answers the call itself.
            case "session.status_idle" if event.stop_reason.type != "requires_action":
                break
            case "session.status_terminated":
                break
```

This example doesn't handle dropped streams or restarts, and it stops on a tool error or a failed send. If an interrupt closes a call before the tool starts (for example, while someone is approving it), the tool still runs. The reference loop below handles all of these cases. For built-in and MCP tools, add the `ask` branch from Stream Events above.
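
`call_tool` can be a lookup from the tool names declared on the agent to local functions. A minimal sketch, assuming the `run_tests` tool defined earlier; its body and path check are hypothetical placeholders for your real test runner.

```python
from pathlib import PurePosixPath


def run_tests(test_path: str) -> str:
    """Hypothetical placeholder: validates the path but runs nothing."""
    path = PurePosixPath(test_path)
    # The input comes from the model, so treat it as untrusted
    if path.is_absolute() or ".." in path.parts:
        raise ValueError(f"Refusing path outside the project: {test_path}")
    return f"Would run tests in {path}"


# Keys must match the tool names declared on the agent
TOOLS = {"run_tests": run_tests}


def call_tool(name: str, tool_input: dict) -> str:
    tool = TOOLS.get(name)
    if tool is None:
        raise LookupError(f"Unknown tool: {name}")
    return tool(**tool_input)
```

The exceptions stop the simple loop, while the reference loop reports them to the agent as errors. For the reference loop's async `call_tool`, wrap this one in `asyncio.to_thread`.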

---

## Reference: Custom Tool Loop

Start from this loop for a client that real users depend on when a call can need approval or take over 325 seconds. It derives each call's state from the session's own events, so it can reconnect or restart. It also answers calls concurrently and retries failed sends.

The loop takes the first processed `user.tool_confirmation` for a call as the decision, whoever sent it. Another client or an earlier run of this process can therefore approve, and an allow ends a prompt that is still open. A script that can use an API key, a Claude API access token, or a self-hosted worker's cloud credentials can approve its own call this way, so keep those out of its reach (`shared/managed-agents-async-tools.md` -> Scripts can answer calls too). If you can't, record your user's answer before you send it, and run an `ask` call only if that record allows it.

A tool that was running when the process died runs again, so make your tools safe to repeat.

Here `call_tool` and `approved_by_user` are `async`. The loop needs Python 3.11 or later and `anthropic` 2.19.0 or later, the first version with permission policies on custom tools. Send the `user.message` before you start the loop: on startup it reads the history and exits at once if the last turn there is over.

```python
import asyncio

from anthropic import APIError, AsyncAnthropic

sessions = AsyncAnthropic(max_retries=10).beta.sessions
seen, calls, states, tasks = set(), {}, {}, {}
done = False


async def send(event) -> None:
    while True:
        try:
            await sessions.events.send(session.id, events=[event])
            return
        except APIError as error:
            status = getattr(error, "status_code", None) or 500
            if status in (401, 403):
                raise
            if status < 500 and status not in (408, 409, 429):
                # A retry can't change this answer. For example, the session was archived.
                print(f"Send refused, so dropping it: {error}")
                return
            print(f"Send failed, retrying in 10 seconds: {error}")
            await asyncio.sleep(10)


async def confirm(call) -> None:
    approved = await approved_by_user(call.name, call.input)
    await send(
        {
            "type": "user.tool_confirmation",
            "tool_use_id": call.id,
            "result": "allow" if approved else "deny",
        }
    )


async def run(call) -> None:
    is_error = False
    try:
        text = await call_tool(call.name, call.input)
    except Exception as error:
        text, is_error = f"Tool failed: {error}", True
    await send(
        {
            "type": "user.custom_tool_result",
            "custom_tool_use_id": call.id,
            "content": [{"type": "text", "text": text or "(no output)"}],
            "is_error": is_error,
        }
    )


def track(event) -> None:
    global done
    if event.id in seen:
        return
    if event.processed_at:
        seen.add(event.id)
    elif event.type == "user.tool_confirmation":
        # This confirmation is only queued, and the server can still drop it.
        return
    match event.type:
        case "agent.custom_tool_use" | "agent.tool_use" | "agent.mcp_tool_use":
            calls[event.id] = event
        case "user.tool_confirmation":
            states.setdefault(event.tool_use_id, event.result)
        case "user.custom_tool_result":
            states[event.custom_tool_use_id] = "closed"
        case "agent.tool_result":
            states[event.tool_use_id] = "closed"
        case "agent.mcp_tool_result":
            states[event.mcp_tool_use_id] = "closed"
        case "session.thread_status_idle":
            if event.stop_reason.type != "requires_action":
                drop_thread(event.session_thread_id)
        case "session.thread_status_terminated":
            drop_thread(event.session_thread_id)
        case "session.status_idle":
            done = event.stop_reason.type != "requires_action"
            if done:
                calls.clear()
        case "session.status_running" | "user.message" | "user.define_outcome":
            done = False
        case "session.status_terminated" | "session.deleted":
            calls.clear()


# When the server closes a subagent's call, this stream can show only the thread's status.
def drop_thread(thread_id: str) -> None:
    for call in list(calls.values()):
        if call.session_thread_id == thread_id:
            del calls[call.id]


def next_step(call):
    state = states.get(call.id, call.evaluated_permission)
    if state == "ask":
        return confirm
    if call.type != "agent.custom_tool_use" or state in ("deny", "closed"):
        return None
    if state == "allow":
        return run
    raise RuntimeError(f"Not running {call.id}: its permission is {state}")


def update_tasks(group) -> None:
    steps = {(next_step(call), call.id): call for call in calls.values()}
    for key in tasks.keys() - steps.keys():
        tasks.pop(key).cancel()
    for (step, call_id), call in steps.items():
        if step and (step, call_id) not in tasks:
            tasks[step, call_id] = group.create_task(step(call))


async def main() -> None:
    global done
    async with asyncio.TaskGroup() as group:
        while True:
            try:
                # Open the stream before listing history, so no event falls between them.
                async with await sessions.events.stream(session.id) as stream:
                    if (await sessions.retrieve(session.id)).status == "terminated":
                        break
                    # Rebuild from the whole history, so nothing depends on what an earlier stream delivered.
                    seen.clear()
                    calls.clear()
                    states.clear()
                    done = False
                    async for event in sessions.events.list(session.id):
                        track(event)
                    update_tasks(group)
                    if done:
                        break
                    async for event in stream:
                        track(event)
                        update_tasks(group)
                        if done:
                            # Leaves the stream only. The next pass checks the history, then exits.
                            break
            except APIError as error:
                status = getattr(error, "status_code", None) or 500
                # An error event inside the stream has status 200, and reconnects.
                if 400 <= status < 500 and status not in (408, 409, 429):
                    raise
                print(f"Stream failed, reconnecting: {error}")
            await asyncio.sleep(1)
        for task in tasks.values():
            task.cancel()


asyncio.run(main())
```
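
If you can't keep credentials away from scripts, the loop needs its own record of what your user answered. A minimal sketch using SQLite; `ApprovalRecord` is hypothetical, and it only helps if the database lives somewhere those scripts can't write.

```python
import sqlite3


class ApprovalRecord:
    """Hypothetical record of the answers your own user gave."""

    def __init__(self, path: str) -> None:
        self.db = sqlite3.connect(path)
        self.db.execute(
            "CREATE TABLE IF NOT EXISTS answers (call_id TEXT PRIMARY KEY, allowed INTEGER NOT NULL)"
        )

    def save(self, call_id: str, allowed: bool) -> None:
        with self.db:  # commits on exit, so the answer survives a restart
            # OR IGNORE keeps the first answer recorded for a call
            self.db.execute(
                "INSERT OR IGNORE INTO answers VALUES (?, ?)", (call_id, int(allowed))
            )

    def may_run(self, call) -> bool:
        if call.evaluated_permission != "ask":
            return call.evaluated_permission == "allow"
        row = self.db.execute(
            "SELECT allowed FROM answers WHERE call_id = ?", (call.id,)
        ).fetchone()
        # No row means your user never answered, whatever the session events say
        return row is not None and row[0] == 1
```

Call `save` in `confirm` before `send`, and check `may_run` at the top of `run`. When it returns `False`, one option is to send an `is_error` result instead of running the tool.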

---

## Upload a File

```python
with open("data.csv", "rb") as f:
    file = client.beta.files.upload(
        file=f,
    )

# Use in a session
session = client.beta.sessions.create(
    agent={"type": "agent", "id": agent.id, "version": agent.version},
    environment_id=environment.id,
    async_tools={"type": "enabled"},
    resources=[{"type": "file", "file_id": file.id, "mount_path": "/data.csv"}],
)
```

---

## List and Download Session Files

List files the agent wrote to `/mnt/session/outputs/` during a session, then download them.

```python
import os

out_dir = os.path.join("session_files", session.id)
os.makedirs(out_dir, exist_ok=True)

# List files associated with a session
files = client.beta.files.list(
    scope_id=session.id,
    betas=["managed-agents-2026-04-01"],
)
for f in files.data:
    if not f.downloadable:
        continue  # the list also holds the files you mounted
    file_content = client.beta.files.download(f.id)
    # f.filename is untrusted, so don't use it as a path
    out_path = os.path.join(out_dir, f.id)
    file_content.write_to_file(out_path)
    print(f"Saved {f.filename} to {out_path}")
```

> Tip: There's a brief indexing lag (~1-3s) between `session.status_idle` and output files appearing in `files.list`. Retry once or twice if no downloadable files show up; mounted files can make the list non-empty before the outputs arrive.
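
A minimal sketch of that retry; `list_output_files` and its attempt count and delay are hypothetical choices. It checks for downloadable files rather than an empty list, because the list also holds the files you mounted.

```python
import time


def list_output_files(client, session_id, attempts=3, delay=2.0):
    """Hypothetical helper: wait out the indexing lag, then return downloadable files."""
    for attempt in range(attempts):
        files = client.beta.files.list(
            scope_id=session_id,
            betas=["managed-agents-2026-04-01"],
        )
        outputs = [f for f in files if f.downloadable]  # drops mounted inputs
        if outputs:
            return outputs
        if attempt < attempts - 1:
            time.sleep(delay)  # no sleep after the last attempt
    return []  # the agent may simply have written nothing
```

It returns as soon as any output appears, so if you expect a specific file such as `report.md`, check for that filename instead.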

---

## Session Management

```python
# Get session details
session = client.beta.sessions.retrieve(session_id="sesn_011CZxAbc123Def456")
print(session.status, session.usage)

# List sessions
sessions = client.beta.sessions.list()

# Archive a session
client.beta.sessions.archive(session_id="sesn_011CZxAbc123Def456")

# Delete a session
client.beta.sessions.delete(session_id="sesn_011CZxAbc123Def456")
```

---

## MCP Server Integration

```python
# Agent declares MCP server (no auth here - auth goes in a vault)
agent = client.beta.agents.create(
    name="MCP Agent",
    model="claude-opus-5-6",
    mcp_servers=[
        {"type": "url", "name": "my-tools", "url": "https://my-mcp-server.example.com/sse"},
    ],
    tools=[
        {
            "type": "agent_toolset_20260401",
            "default_config": {"enabled": True, "permission_policy": {"type": "auto"}},
            "configs": [
                {"name": "web_fetch", "enabled": False},
                {"name": "web_search", "enabled": False},
            ],
        },
        {"type": "mcp_toolset", "mcp_server_name": "my-tools"},
    ],
)

# Session attaches vault(s) containing credentials for those MCP server URLs
session = client.beta.sessions.create(
    agent=agent.id,
    environment_id=environment.id,
    async_tools={"type": "enabled"},
    vault_ids=[vault.id],  # vault: created beforehand, see the Vaults reference below
)
```

See `shared/managed-agents-tools.md` § Vaults for creating vaults and adding credentials.
