# Message Batches - Ruby

Read results with `results_streaming`: the Ruby SDK has no `batches.results` method. Results arrive in any order, so key them by `custom_id`.

```ruby
require "anthropic"

client = Anthropic::Client.new # reads ANTHROPIC_API_KEY from the environment

batch = client.messages.batches.create(
  requests: [{
    custom_id: "request-1",
    params: {
      model: :"claude-opus-5-6",
      max_tokens: 16000,
      messages: [{ role: "user", content: "Summarize climate change impacts" }]
    }
  }]
)
puts "Created #{batch.id}" # store it: a batch can take up to 24 hours

# Statuses and types are Symbols: comparing with "ended" never matches.
sleep 60 until client.messages.batches.retrieve(batch.id).processing_status == :ended

client.messages.batches.results_streaming(batch.id).each do |entry|
  result = entry.result
  case result.type
  when :succeeded # includes refused and cut-off replies, so check stop_reason
    text = result.message.content.filter_map { |block| block.text if block.type == :text }.join
    puts "[#{entry.custom_id}] #{result.message.stop_reason}: #{text}"
  when :errored # result.error is the error response, which wraps the error object
    puts "[#{entry.custom_id}] #{result.error.error.type}"
  else # :canceled or :expired
    puts "[#{entry.custom_id}] #{result.type}"
  end
end
```
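
To get results back in submission order, index them by `custom_id` first. A minimal sketch: `results_in_order` is a hypothetical helper, and the `Entry` struct is a stand-in for the entries `results_streaming` yields.

```ruby
# Hypothetical helper: returns one result per request, in submission order.
# `entries` is anything whose #each yields objects with custom_id and result.
def results_in_order(requests, entries)
  by_id = {}
  entries.each { |entry| by_id[entry.custom_id] = entry.result }
  # fetch raises KeyError if a request has no matching entry
  requests.map { |request| by_id.fetch(request[:custom_id]) }
end

# Stand-in data (assumption): entries arrive in the opposite order.
Entry = Struct.new(:custom_id, :result)
requests = [{ custom_id: "request-1" }, { custom_id: "request-2" }]
entries = [Entry.new("request-2", :second), Entry.new("request-1", :first)]

p results_in_order(requests, entries) # => [:first, :second]
```

With a real batch, pass `client.messages.batches.results_streaming(batch.id)` as `entries`. This holds every result in memory, so for a large batch handle each entry as it streams instead.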

A batch request's `params` don't accept a `BaseTool` or a `BaseModel` class. Pass plain hashes instead, and get a class's schema with `.to_json_schema`.
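
A sketch of a tool passed as a hash, assuming the Messages API's `name`, `description`, and `input_schema` tool fields. `tool_hash` and `get_weather` are hypothetical names, and `WeatherInput` is a stand-in for your own `BaseModel` class.

```ruby
# Stand-in (assumption) for a BaseModel class: only .to_json_schema matters here.
class WeatherInput
  def self.to_json_schema
    { type: "object", properties: { city: { type: "string" } }, required: ["city"] }
  end
end

# Hypothetical helper: builds the plain hash that goes in params[:tools].
def tool_hash(name:, description:, input_class:)
  { name: name, description: description, input_schema: input_class.to_json_schema }
end

request = {
  custom_id: "request-2",
  params: {
    model: :"claude-opus-5-6",
    max_tokens: 16000,
    tools: [tool_hash(name: "get_weather", # hypothetical tool
                      description: "Get the weather for a city",
                      input_class: WeatherInput)],
    messages: [{ role: "user", content: "What is the weather in Paris?" }]
  }
}

puts request[:params][:tools].first[:name] # => get_weather
```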

Cancel a batch with `client.messages.batches.cancel(batch.id)`, and list batches with `client.messages.batches.list.auto_paging_each`. For beta features, use `client.beta.messages.batches` and pass `betas:` alongside `requests:`.
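
A minimal sketch of these calls together. Both helper names are hypothetical, and it assumes a running batch reports `processing_status == :in_progress`.

```ruby
# Hypothetical helper: cancels every running batch the client can list
# and returns the canceled ids.
def cancel_running_batches(client)
  batches = client.messages.batches
  ids = []
  batches.list.auto_paging_each do |batch|
    # Assumption: running batches report the Symbol :in_progress
    ids << batch.id if batch.processing_status == :in_progress
  end
  ids.each { |id| batches.cancel(id) }
  ids
end

# Hypothetical helper: betas is a sibling of requests, not a key inside params.
def create_beta_batch(client, requests, betas)
  client.beta.messages.batches.create(betas: betas, requests: requests)
end
```

Collecting the ids before canceling keeps the paging loop read-only. `cancel_running_batches` does not check who created a batch, so add a filter if other jobs share the workspace.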
