# Files API - Ruby

> **Out of beta.** Call `client.files` without a beta header. This requires SDK 1.64.0 or later. `shared/beta-header-migration.md` explains how to move older code off the `files-api-2025-04-14` beta header.

```ruby
require "pathname"

file = client.files.upload(
  file: Anthropic::FilePart.new(Pathname("report.pdf"), content_type: "application/pdf")
)

message = client.messages.create(
  model: :"claude-opus-5-6",
  max_tokens: 16000,
  messages: [{
    role: "user",
    content: [
      { type: "document", source: { type: "file", file_id: file.id } }, # type: "image" for an image
      { type: "text", text: "Summarize this document." }
    ]
  }]
)
```
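
If you upload both documents and images, the block type has to match the file. A minimal sketch of picking it from the MIME type you uploaded with: `file_block` is a hypothetical helper that sends images as `image` and PDF or plain text as `document`, and raises for any type it doesn't handle.

```ruby
# Hypothetical helper: build the content block that references an uploaded file.
# Images map to "image"; PDF and plain text map to "document".
def file_block(file_id, content_type)
  block_type =
    if content_type.start_with?("image/")
      "image"
    elsif ["application/pdf", "text/plain"].include?(content_type)
      "document"
    else
      raise ArgumentError, "file_block does not handle #{content_type}"
    end
  { type: block_type, source: { type: "file", file_id: file_id } }
end

file_block("file_example", "image/png")[:type]       # => "image"
file_block("file_example", "application/pdf")[:type] # => "document"
```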

A plain `String` is uploaded as the file's contents, not opened as a path, so passing `"report.pdf"` uploads those ten characters. Use a `Pathname` for a file on disk. For content already in memory, use `Anthropic::FilePart.new(content, filename: "notes.txt", content_type: "text/plain")`.
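
One way to avoid mixing up the two cases is to give each its own entry point. This sketch assumes the `anthropic` gem is already loaded and `client` is an `Anthropic::Client`; `upload_from_disk` and `upload_from_memory` are hypothetical helper names.

```ruby
require "pathname"

# Assumption: the anthropic gem is loaded and client is an Anthropic::Client.

# Hypothetical helper: always converts the path to a Pathname before uploading.
def upload_from_disk(client, path, content_type:)
  part = Anthropic::FilePart.new(Pathname(path), content_type: content_type)
  client.files.upload(file: part)
end

# Hypothetical helper: the String is the file body, not a path.
def upload_from_memory(client, content, filename:, content_type:)
  part = Anthropic::FilePart.new(content, filename: filename, content_type: content_type)
  client.files.upload(file: part)
end
```

For example, `upload_from_disk(client, "report.pdf", content_type: "application/pdf")` sends the PDF itself, because `Pathname()` accepts either a `String` or an existing `Pathname`.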

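Save a file that Claude generated with `File.binwrite(path, client.files.download(file_id).read)`. Choose `path` yourself instead of using the file's own name: that name is untrusted input, and segments such as `../` could write outside the intended directory. The other methods on `client.files` are `list` (iterate across pages with `auto_paging_each`), `retrieve_metadata`, and `delete`.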
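
A minimal sketch of downloading to a locally chosen path and walking every page of `list`. It assumes `client` is an `Anthropic::Client`, that `list` can be called with no arguments, and that each listed item has an `id`; `save_generated_file`, `list_file_ids`, and the random-name scheme are hypothetical.

```ruby
require "fileutils"
require "securerandom"

# Hypothetical helper: write a generated file under dir using a random local name.
# The file's own name is never used, so it cannot influence where bytes land.
def save_generated_file(client, file_id, dir:, extension:)
  FileUtils.mkdir_p(dir)
  path = File.join(dir, "#{SecureRandom.hex(8)}#{extension}")
  File.binwrite(path, client.files.download(file_id).read) # binary-safe write
  path
end

# Hypothetical helper: collect the ID of every file across all pages.
# Assumption: list takes no required arguments and items respond to #id.
def list_file_ids(client)
  ids = []
  client.files.list.auto_paging_each { |file| ids << file.id }
  ids
end
```

`save_generated_file(client, file_id, dir: "outputs", extension: ".csv")` returns the path it wrote. Pass `extension` from your own code too, for the same reason you choose `path`.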
