# OpenTelemetry Tracing - Ruby

Code for the steps in `shared/opentelemetry.md`. Read that file first: it covers what to check before adding tracing, the install table, the option table, content modes, API tracing and its destinations, and the span reference.

## Register a tracer provider

This example prints each span to the console. Register the tracer provider before the first call that should be traced.

```ruby
require "anthropic"
require "opentelemetry/sdk"

OpenTelemetry::SDK.configure do |config|
  config.add_span_processor(
    OpenTelemetry::SDK::Trace::Export::SimpleSpanProcessor.new(
      OpenTelemetry::SDK::Trace::Export::ConsoleSpanExporter.new
    )
  )
end

client = Anthropic::Client.new
```
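
The console exporter prints every field of every span, which can make parent/child links hard to spot. Here is a minimal sketch of a more compact exporter that prints one line per span. `OneLineSpanExporter` and its output format are hypothetical. It assumes the OpenTelemetry Ruby SDK's exporter interface (`export`, `force_flush`, `shutdown`, with `0` as the success code) and the `hex_*` ID readers on exported span data.

```ruby
# Hypothetical exporter: prints one line per finished span.
class OneLineSpanExporter
  # Assumed to match OpenTelemetry::SDK::Trace::Export::SUCCESS.
  SUCCESS = 0

  def initialize(io = $stdout)
    @io = io
  end

  # Called by the span processor with a list of finished span data.
  def export(spans, timeout: nil)
    spans.each do |span|
      @io.puts "#{span.name} trace=#{span.hex_trace_id} " \
               "span=#{span.hex_span_id} parent=#{span.hex_parent_span_id}"
    end
    SUCCESS
  end

  # Pushes any buffered output to the underlying stream.
  def force_flush(timeout: nil)
    @io.flush
    SUCCESS
  end

  # No resources to release, so shutting down only flushes.
  def shutdown(timeout: nil)
    force_flush(timeout: timeout)
  end
end
```

To try it, pass `OneLineSpanExporter.new` to `SimpleSpanProcessor.new` in place of the `ConsoleSpanExporter`.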

## Configure the SDK

```ruby
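require "anthropic"
require "opentelemetry/sdk"

# Per-client options: the tracer provider and the content mode.
client = Anthropic::Client.new(
  open_telemetry: {tracer_provider: OpenTelemetry.tracer_provider, traces: {content_mode: :content}}
)
# Turn SDK tracing off for this client.
quiet_client = Anthropic::Client.new(open_telemetry: false)

message = client.messages.create(
  model: "claude-opus-5-6",
  max_tokens: 1024,
  messages: [{role: "user", content: "Hello, Claude"}],
  # Per-request option: the conversation ID for this call.
  request_options: {open_telemetry: {conversation_id: "conv_42"}}
)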
```
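
If tracing should differ between environments, one option is to build the `open_telemetry` value in a single place. This is a minimal sketch: the helper `open_telemetry_option` and the variables `APP_TRACING` and `APP_TRACE_CONTENT` are hypothetical, and it assumes that omitting `traces` leaves the SDK's default content mode in effect.

```ruby
# Hypothetical helper: returns the value for the client's open_telemetry option.
# APP_TRACING and APP_TRACE_CONTENT are hypothetical variable names.
def open_telemetry_option(tracer_provider, env = ENV)
  # false turns SDK tracing off for the client.
  return false if env["APP_TRACING"] == "off"

  option = {tracer_provider: tracer_provider}
  # Set the content mode only on explicit opt-in.
  # Assumption: leaving :traces out keeps the SDK default.
  option[:traces] = {content_mode: :content} if env["APP_TRACE_CONTENT"] == "1"
  option
end
```

Use it as `Anthropic::Client.new(open_telemetry: open_telemetry_option(OpenTelemetry.tracer_provider))`.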

## Connect API spans to your own traces

Call the SDK from inside one of your own spans, so your span contains the SDK span, which contains the API span.

```ruby
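# "my_app" is a placeholder: use your own instrumentation name.
tracer = OpenTelemetry.tracer_provider.tracer("my_app")
tracer.in_span("summarize_issues") do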
  # ... send the session event ...
end
```

The Ruby method for sending session events is `client.beta.sessions.events.send_`.
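
As a minimal sketch of calling that method inside your own span, the hypothetical helper `send_event_in_span` forwards its arguments to `send_` unchanged, so it assumes nothing about the event parameters.

```ruby
# Hypothetical helper: sends a session event while your span is active,
# so the SDK span for the call becomes a child of your span.
def send_event_in_span(tracer, client, span_name, *args, **kwargs)
  # in_span finishes the span when the block exits and returns the block's value.
  tracer.in_span(span_name) do
    client.beta.sessions.events.send_(*args, **kwargs)
  end
end
```

The call has to happen inside the block: once `in_span` returns, your span is no longer the active one.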

Without the SDK (raw HTTP or another client), inject the active span's trace context into the request headers:

`OpenTelemetry::Trace::Propagation::TraceContext.text_map_propagator.inject(headers)`
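
Here is a minimal sketch of that step with `Net::HTTP`. The helper `build_traced_request` and its parameters are hypothetical. It assumes `headers` is a plain hash and leaves the URL and authentication headers to the caller.

```ruby
require "json"
require "net/http"
require "uri"

# Hypothetical helper: builds a JSON POST that carries the trace context.
def build_traced_request(uri, body, propagator:, headers: {})
  # merge returns a new hash, so the caller's headers are not mutated.
  carrier = {"content-type" => "application/json"}.merge(headers)

  # The propagator writes its headers (such as traceparent) into the hash.
  propagator.inject(carrier)

  request = Net::HTTP::Post.new(uri, carrier)
  request.body = JSON.generate(body)
  request
end
```

Pass `OpenTelemetry::Trace::Propagation::TraceContext.text_map_propagator` as `propagator:` and build the request inside `tracer.in_span`. With no valid active span, the propagator has no context to inject and adds no `traceparent` header.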

After the SDK setup, if you haven't already, offer to set up Claude API tracing where `shared/opentelemetry.md` -> SDK tracing vs API tracing calls for it.
