# Streaming - Ruby

## Streaming

```ruby
require "anthropic"

client = Anthropic::Client.new  # reads ANTHROPIC_API_KEY from the environment

stream = client.messages.stream(
  model: :"claude-opus-5-6",
  max_tokens: 64000,
  messages: [{ role: "user", content: "Write a haiku" }]
)

stream.text.each { |text| print(text) }

message = stream.accumulated_message  # waits for the end of the stream
puts message.usage.output_tokens      # final usage
```

Stream with `client.messages.stream`: passing `stream: true` to `client.messages.create` raises `ArgumentError`. For beta features, call `client.beta.messages.stream(..., betas: [...])`, which has the same helpers. Iterate `stream.text` before calling `stream.accumulated_message`: the latter consumes the stream, and once the stream is consumed, `stream.text` yields nothing.
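The ordering rule can be reproduced without an API call. This is a minimal sketch: `print_then_collect` and `FakeStream` are hypothetical names, not part of the SDK. `FakeStream` only assumes the single-pass behavior described above, and it returns a plain string where the SDK returns a message object.

```ruby
require "stringio"

# Hypothetical stand-in for an SDK stream: each chunk can be read only once.
class FakeStream
  def initialize(chunks)
    @pending = chunks.dup
    @seen = +""
  end

  # Yields the chunks that have not been consumed yet.
  def text
    Enumerator.new do |yielder|
      until @pending.empty?
        chunk = @pending.shift
        @seen << chunk
        yielder << chunk
      end
    end
  end

  # Drains whatever is left, then returns the full text.
  def accumulated_message
    text.each { |_chunk| }
    @seen
  end
end

# Hypothetical helper: print the text first, then fetch the final result.
def print_then_collect(stream, io = $stdout)
  stream.text.each { |chunk| io.print(chunk) }
  stream.accumulated_message
end

out = StringIO.new
message = print_then_collect(FakeStream.new(["Old ", "pond"]), out)
# out.string and message are both "Old pond"

# Wrong order: the stream is already drained, so no text is left to yield.
drained = FakeStream.new(["Old ", "pond"])
drained.accumulated_message
late_text = drained.text.to_a  # => []
```

Wrapping both calls in one helper keeps callers from swapping the order by accident.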

### Tool input

On a new stream created with `tools:`, `stream.each` yields the raw events plus helper events. Tool input arrives as partial JSON fragments, and the accumulated message holds the parsed input:

```ruby
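# `stream` is a fresh client.messages.stream(...) call made with `tools:`
stream.each do |event|
  # Print each fragment of the tool input JSON as it arrives
  print(event.partial_json) if event.is_a?(Anthropic::Streaming::InputJsonEvent)
end

# After the stream ends, read the parsed input from each tool_use block
stream.accumulated_message.content.each do |block|
  puts block.input if block.type == :tool_use
end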
```
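A fragment is generally not valid JSON on its own, which is why the parsed input is read from the accumulated message. The sketch below illustrates this with the standard `json` library. The fragments, the `city` and `days` fields, and the `parses?` helper are hypothetical, and symbol keys are a choice made for this example; it is not the SDK's own accumulation code.

```ruby
require "json"

# Hypothetical helper: true when the string is a complete JSON document.
def parses?(json)
  JSON.parse(json)
  true
rescue JSON::ParserError
  false
end

# Hypothetical partial_json values for a single tool_use block.
fragments = ['{"ci', 'ty": "Par', 'is", "days"', ': 3}']

# Append each fragment and record whether the buffer parses yet.
buffer = +""
complete = fragments.map do |fragment|
  buffer << fragment
  parses?(buffer)
end
# complete => [false, false, false, true]

# Parse once all fragments are in (symbol keys are an assumption here).
input = JSON.parse(buffer, symbolize_names: true)
puts input[:city]  # prints "Paris"
```

Use the fragments for progress display, and run the tool only on the fully parsed input.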

---

