# Managed Agents - Ruby

> **Bindings not shown here:** This README covers the most common managed-agents flows for Ruby. If you need a class, method, namespace, field, or behavior that isn't shown, fetch the Ruby SDK repo **or the relevant docs page** from `shared/live-sources.md` rather than guess. Do not extrapolate from cURL shapes or another language's SDK.

> **Agents are persistent - create once, reference by ID.** Store the agent ID returned by `client.beta.agents.create` and pass it to every subsequent `client.beta.sessions.create`; do not call `agents.create` in the request path. **Recommended:** define agents and environments as version-controlled files synced with `ant apply` - see `shared/anthropic-cli.md` (its live-docs URL is in `shared/live-sources.md`). The CLI owns the control plane (create/update); your code owns the data plane (sessions with the stored ID). The examples below show in-code creation for when you must provision programmatically; in production the create call belongs in setup, not in the request path.
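
A minimal sketch of that setup/request split, assuming the reference is kept in a local JSON file. The helpers `store_agent_ref` and `load_agent_ref`, the file name, and `FakeAgent` are hypothetical; an environment variable or config store would work the same way.

```ruby
require "json"
require "tmpdir"

# Setup step (hypothetical helper): run once, right after the agent is created.
def store_agent_ref(path, agent)
  File.write(path, JSON.generate({id: agent.id, version: agent.version}))
end

# Request path (hypothetical helper): read-only. Raises Errno::ENOENT if setup
# never ran, rather than silently creating another agent.
def load_agent_ref(path)
  stored = JSON.parse(File.read(path))
  {type: "agent", id: stored.fetch("id"), version: stored.fetch("version")}
end

# Hypothetical stand-in for the object returned by agents.create.
FakeAgent = Struct.new(:id, :version)

ref_path = File.join(Dir.mktmpdir, "agent.json")
store_agent_ref(ref_path, FakeAgent.new("agent_example", 1))
puts load_agent_ref(ref_path).fetch(:id) # agent_example
```

The returned hash has the typed shape that `client.beta.sessions.create` accepts as `agent:`.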

## Installation

```bash
gem install anthropic
```

## Client Initialization

> **Sign-in, through at least gem 2.22.0:** the client never renews an `ant auth login` sign-in. See `ruby/claude-api/README.md`.

```ruby
require "anthropic"

# Default - resolves credentials from the environment:
# ANTHROPIC_API_KEY, or ANTHROPIC_AUTH_TOKEN, or an `ant auth login` profile.
# Prefer this for local dev; don't hardcode a key.
client = Anthropic::Client.new

# Explicit API key (only when you must inject a specific key)
client = Anthropic::Client.new(api_key: "your-api-key")
```

> Warning: **Trailing underscores:** The Ruby SDK names the parameter `system_:` and the method `send_` (trailing underscore) to avoid shadowing `Kernel#system` and `Kernel#send`. Use these forms throughout managed-agents code.
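
A small sketch of what dropping the underscore would likely do, using a hypothetical `FakeEvents` class in place of the SDK resource and assuming the real resource does not define its own `send`:

```ruby
# Hypothetical stand-in for client.beta.sessions.events.
class FakeEvents
  def send_(session_id, events:)
    "sent #{events.size} event(s) to #{session_id}"
  end
end

fake_events = FakeEvents.new
puts fake_events.send_("sesn_abc123", events: [{type: "user.message"}])
# sent 1 event(s) to sesn_abc123

begin
  # Plain `send` is Ruby's dynamic dispatch: the session ID is read as a method name.
  fake_events.send("sesn_abc123", events: [{type: "user.message"}])
rescue NoMethodError => e
  puts "send looked for a method named #{e.name}"
end
```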

---

## Create an Environment

```ruby
environment = client.beta.environments.create(
  name: "my-dev-env",
  config: {
    type: "cloud",
    networking: {type: "limited", allow_package_managers: true, allow_mcp_servers: true}
  }
)
puts "Environment ID: #{environment.id}" # env_...
```

---

## Create an Agent (required first step)

> Warning: **A session needs an agent that already exists.** `model`/`system_`/`tools` are set on the agent object; a session can override them for that session only, with the `agent_with_overrides` form of `agent` (`shared/managed-agents-core.md` § Override agent configuration for a session). Create the agent first (`client.beta.agents.create`, or `ant apply`); the session then takes either `agent: agent.id` or the typed hash form `agent: {type: "agent", id: agent.id, version: agent.version}`.

### Minimal

The examples on this page turn both web tools off. Set `enabled` to true on `web_fetch` / `web_search` only when the job as described needs the web (a general-purpose or open-ended job stays off; tell the user how to switch it on) - see `shared/managed-agents-tools.md` § Agent Toolset. They also set the `auto` permission policy, under which a call can pause for your approval - the event loop under Stream Events answers it. When nobody is watching the run, answer `deny`; never answer `allow` to every paused call.

```ruby
# 1. Create the agent (reusable, versioned)
agent = client.beta.agents.create(
  name: "Coding Assistant",
  model: :"claude-opus-5-6",
  system_: "You are a helpful coding assistant.",
  tools: [
    {
      type: "agent_toolset_20260401",
      default_config: {permission_policy: {type: "auto"}},
      configs: [
        {name: "web_fetch", enabled: false},
        {name: "web_search", enabled: false}
      ]
    }
  ]
)

# 2. Start a session
session = client.beta.sessions.create(
  agent: {type: "agent", id: agent.id, version: agent.version},
  environment_id: environment.id,
  async_tools: {type: "enabled"},
  title: "Quickstart session"
)
puts "Session ID: #{session.id}"
puts "Trace: https://platform.claude.com/workspaces/default/agents/sessions/#{session.id}"  # swap 'default' for your workspace ID if the API key is not in the Default workspace
```
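
To keep the web tools off by default and make switching them on an explicit choice, the toolset hash can be built by a small helper. This is a sketch; `agent_toolset` and its `web:` parameter are hypothetical, and the hash shape is copied from the example above.

```ruby
WEB_TOOLS = %w[web_fetch web_search].freeze

# Hypothetical helper: a web tool is enabled only when named in `web:`.
def agent_toolset(web: [])
  {
    type: "agent_toolset_20260401",
    default_config: {permission_policy: {type: "auto"}},
    configs: WEB_TOOLS.map { |name| {name: name, enabled: web.include?(name)} }
  }
end

offline_tools = [agent_toolset]                    # both web tools off
fetch_tools = [agent_toolset(web: ["web_fetch"])]  # web_fetch on, web_search off
puts offline_tools.size + fetch_tools.size         # 2
```

Either array can be passed as `tools:` to `client.beta.agents.create`.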

### Updating an Agent

An update that changes the agent creates a new version; the agent object is immutable per version.

```ruby
updated_agent = client.beta.agents.update(
  agent.id,
  version: agent.version,
  system_: "You are a helpful coding agent. Always write tests."
)
puts "New version: #{updated_agent.version}"

# List all versions
client.beta.agents.versions.list(agent.id).auto_paging_each do |version|
  puts "Version #{version.version}: #{version.updated_at.iso8601}"
end

# Archive the agent
archived = client.beta.agents.archive(agent.id)
puts "Archived at: #{archived.archived_at.iso8601}"
```

---

## Send a User Message

```ruby
client.beta.sessions.events.send_(
  session.id,
  events: [{
    type: "user.message",
    content: [{type: "text", text: "Review the auth module"}]
  }]
)
```

> Tip: **Stream-first:** Open the stream *before* sending the message. The stream only delivers events that occur after it opens. See [Steering Patterns](../../shared/managed-agents-events.md#steering-patterns).
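
A toy model of that delivery rule, to show why the order matters. `ToySession` is hypothetical and is not how the SDK is implemented; it only assumes that a stream receives events emitted after it opens.

```ruby
# Hypothetical in-memory model: each open stream is an array of delivered events.
class ToySession
  def initialize
    @streams = []
  end

  def open_stream
    [].tap { |buffer| @streams << buffer }
  end

  # Deliver only to streams that are already open.
  def emit(type)
    @streams.each { |buffer| buffer << type }
  end
end

toy = ToySession.new
early = toy.open_stream      # opened before the agent replies
toy.emit(:"agent.message")
late = toy.open_stream       # opened after the reply was emitted
toy.emit(:"session.status_idle")

p early # [:"agent.message", :"session.status_idle"]
p late  # [:"session.status_idle"]
```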

---

## Stream Events (SSE)

```ruby
# Open the stream first, then send the user message
stream = client.beta.sessions.events.stream_events(session.id)

client.beta.sessions.events.send_(
  session.id,
  events: [{
    type: "user.message",
    content: [{type: "text", text: "Summarize the repo README"}]
  }]
)

stream.each do |event|
  case event.type
  in :"agent.message"
    event.content.each { |block| print block.text }
  in :"agent.tool_use" | :"agent.mcp_tool_use"
    puts "\n[Using tool: #{event.name}]"
    if event.evaluated_permission == :ask
      # Paused for your decision (always_ask, or auto with no determination)
      client.beta.sessions.events.send_(
        session.id,
        events: [{
          type: "user.tool_confirmation",
          tool_use_id: event.id,
          # `approve` is yours to write: ask a person or apply your own rule; deny when unattended
          result: approve(event) ? "allow" : "deny"
        }]
      )
    end
  in :"session.status_idle"
    break unless event.stop_reason.type == :requires_action # waiting on you, keep streaming
  in :"session.error"
    puts "\n[Error: #{event.error&.message || "unknown"}]" # work can stay open, so keep streaming
  in :"session.status_terminated"
    break
  else
    # ignore other event types
  end
end
```

> Note: Event `.type` is a Symbol (compare with `:"agent.message"`, not `"agent.message"`).
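
The loop above leaves `approve` to you. One possible version, assuming a terminal prompt is acceptable and that "stdin is a TTY" is a fair proxy for someone watching; the keyword parameters and `FakeToolUse` are hypothetical.

```ruby
require "stringio"

# Hypothetical `approve`: deny when unattended, otherwise ask, defaulting to no.
# Assumption: an interactive stdin means a person is watching the run.
def approve(event, input: $stdin, output: $stdout, attended: input.tty?)
  return false unless attended

  output.print "Allow #{event.name}? [y/N] "
  input.gets.to_s.strip.casecmp?("y")
end

# Hypothetical stand-in for an agent.tool_use event.
FakeToolUse = Struct.new(:id, :name)
paused_call = FakeToolUse.new("sevt_abc123", "example_tool")

p approve(paused_call, attended: false) # false
p approve(paused_call, input: StringIO.new("y\n"), output: StringIO.new, attended: true) # true
```

Anything other than an explicit `y`, including end of input, resolves to `deny`.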

### Reconnecting and Tailing

When reconnecting mid-session, open the stream, list past events to record which IDs you have already seen, then tail live events. Answer paused calls as in the loop above, including any `ask` in the history that has neither a confirmation nor a result.

```ruby
require "set"

stream = client.beta.sessions.events.stream_events(session.id)

# Stream is open and buffering. List history before tailing live.
seen_event_ids = Set.new
client.beta.sessions.events.list(session.id).auto_paging_each { |past| seen_event_ids << past.id }

# Tail live events, skipping anything already seen
stream.each do |event|
  next if seen_event_ids.include?(event.id)
  seen_event_ids << event.id
  case event.type
  in :"agent.message"
    event.content.each { |block| print block.text }
  in :"session.status_idle"
    # requires_action: keep streaming; answer each call at its own event, as under Stream Events
    break unless event.stop_reason.type == :requires_action
  else
    # ignore other event types
  end
end
```
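
A sketch of finding the `ask` calls in the history that still need an answer. `user.tool_confirmation` and `agent.tool_result` point back to the call through `tool_use_id`, and `agent.mcp_tool_result` through `mcp_tool_use_id`; `unanswered_asks` and `PastEvent` are hypothetical.

```ruby
require "set"

TOOL_USE_TYPES = %i[agent.tool_use agent.mcp_tool_use].freeze
# `agent.mcp_tool_result` points back through `mcp_tool_use_id`, the other two through `tool_use_id`.
ANSWER_TYPES = %i[user.tool_confirmation agent.tool_result agent.mcp_tool_result].freeze

# Hypothetical helper: paused calls with neither a confirmation nor a result.
def unanswered_asks(history)
  answered = history.select { |e| ANSWER_TYPES.include?(e.type) }.map { |e|
    e.type == :"agent.mcp_tool_result" ? e.mcp_tool_use_id : e.tool_use_id
  }.to_set
  history.select do |e|
    TOOL_USE_TYPES.include?(e.type) && e.evaluated_permission == :ask && !answered.include?(e.id)
  end
end

# Hypothetical stand-in for listed events.
PastEvent = Struct.new(:id, :type, :evaluated_permission, :tool_use_id, :mcp_tool_use_id, keyword_init: true)

history = [
  PastEvent.new(id: "a", type: :"agent.tool_use", evaluated_permission: :ask),
  PastEvent.new(id: "b", type: :"user.tool_confirmation", tool_use_id: "a"),
  PastEvent.new(id: "c", type: :"agent.mcp_tool_use", evaluated_permission: :ask)
]
p unanswered_asks(history).map(&:id) # ["c"]
```

Collect the listed events into an array as well as their IDs, then send one `user.tool_confirmation` per returned event before tailing.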

---

## Provide Custom Tool Result

Check the event's `evaluated_permission` first: confirm an `ask` before running the tool, and never run or answer a `deny` (`shared/managed-agents-tools.md` § Custom Tools).

```ruby
client.beta.sessions.events.send_(
  session.id,
  events: [{
    type: "user.custom_tool_result",
    custom_tool_use_id: "sevt_abc123", # the agent.custom_tool_use event's id
    content: [{type: "text", text: "All 42 tests passed."}]
  }]
)
```
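
A minimal sketch of that permission gate. It assumes `evaluated_permission` is a Symbol (`:allow`, `:ask`, `:deny`), following the `:ask` comparison under Stream Events; `custom_tool_result`, its `confirmed:` parameter, and `FakeCustomToolUse` are hypothetical.

```ruby
# Hypothetical helper: runs the block and returns the event to send,
# or returns nil without running the tool when it is not permitted.
def custom_tool_result(event, confirmed: false)
  return nil if event.evaluated_permission == :deny              # never run or answer
  return nil if event.evaluated_permission == :ask && !confirmed # confirm first

  {
    type: "user.custom_tool_result",
    custom_tool_use_id: event.id,
    content: [{type: "text", text: yield(event).to_s}]
  }
end

# Hypothetical stand-in for an agent.custom_tool_use event.
FakeCustomToolUse = Struct.new(:id, :evaluated_permission)

denied = custom_tool_result(FakeCustomToolUse.new("sevt_1", :deny)) { "not run" }
allowed = custom_tool_result(FakeCustomToolUse.new("sevt_2", :ask), confirmed: true) { "ok" }
p denied                          # nil
puts allowed[:custom_tool_use_id] # sevt_2
```

Call `send_` only when the helper returns a hash.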

---

## Poll Events

```ruby
client.beta.sessions.events.list(session.id).auto_paging_each do |event|
  puts "#{event.type}: #{event.id}"
end
```
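
Assuming each call lists the session's events from the start, repeated polls return events you have already handled. One way to filter them is to track IDs across polls; `new_events` and `PolledEvent` are hypothetical.

```ruby
require "set"

# Hypothetical helper: keep only events whose id is new, recording it in `seen`.
# Set#add? returns nil when the id is already present.
def new_events(events, seen)
  events.select { |event| seen.add?(event.id) }
end

# Hypothetical stand-in for listed events.
PolledEvent = Struct.new(:id, :type)

seen = Set.new
first_poll = [PolledEvent.new("e1", :"user.message")]
second_poll = first_poll + [PolledEvent.new("e2", :"agent.message")]

p new_events(first_poll, seen).map(&:id)  # ["e1"]
p new_events(second_poll, seen).map(&:id) # ["e2"]
```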

---

## Upload a File

```ruby
require "pathname"

file = client.beta.files.upload(file: Pathname("data.csv"))
puts "File ID: #{file.id}"

# Mount in a session
session = client.beta.sessions.create(
  agent: agent.id,
  environment_id: environment.id,
  async_tools: {type: "enabled"},
  resources: [
    {
      type: "file",
      file_id: file.id,
      mount_path: "/data.csv"
    }
  ]
)
```

### Add and Manage Resources on an Existing Session

```ruby
# Attach an additional file to an open session
resource = client.beta.sessions.resources.add(
  session.id,
  type: "file",
  file_id: file.id
)
puts resource.id # "sesrsc_01ABC..."

# List resources on the session (a memory store entry has no id)
listed = client.beta.sessions.resources.list(session.id)
listed.data.each { |entry| puts "#{entry.id} #{entry.type}" unless entry.type == :memory_store }

# Detach a resource
client.beta.sessions.resources.delete(resource.id, session_id: session.id)
```

---

## List and Download Session Files

```ruby
files = client.beta.files.list(scope_id: "sesn_abc123", betas: ["managed-agents-2026-04-01"])
content = client.beta.files.download(files.data[0].id)
File.binwrite("output.txt", content.read)
```

---

## Environment and Session Management

```ruby
# List environments
environments = client.beta.environments.list

# Retrieve a specific environment
env = client.beta.environments.retrieve(environment.id)

# Archive an environment (read-only, existing sessions continue)
client.beta.environments.archive(environment.id)

# Delete an environment (only if no sessions reference it)
client.beta.environments.delete(environment.id)

# Delete a session
client.beta.sessions.delete(session.id)
```

---

## MCP Server Integration

```ruby
# Agent declares MCP server (no auth here - auth goes in a vault)
agent = client.beta.agents.create(
  name: "GitHub Assistant",
  model: :"claude-opus-5-6",
  mcp_servers: [
    {
      type: "url",
      name: "github",
      url: "https://api.githubcopilot.com/mcp/"
    }
  ],
  tools: [
    {
      type: "agent_toolset_20260401",
      default_config: {permission_policy: {type: "auto"}},
      configs: [
        {name: "web_fetch", enabled: false},
        {name: "web_search", enabled: false}
      ]
    },
    {type: "mcp_toolset", mcp_server_name: "github"}
  ]
)

# Session attaches vault(s) containing credentials for those MCP server URLs
session = client.beta.sessions.create(
  agent: {type: "agent", id: agent.id, version: agent.version},
  environment_id: environment.id,
  async_tools: {type: "enabled"},
  vault_ids: [vault.id] # `vault` is created as shown under Vaults
)
```

See `shared/managed-agents-tools.md` § Vaults for creating vaults and adding credentials.

---

## Vaults

```ruby
# Create a vault
vault = client.beta.vaults.create(
  display_name: "Alice",
  metadata: {external_user_id: "usr_abc123"}
)
puts vault.id # "vlt_01ABC..."

# Add an OAuth credential
credential = client.beta.vaults.credentials.create(
  vault.id,
  display_name: "Alice's Slack",
  auth: {
    type: "mcp_oauth",
    mcp_server_url: "https://mcp.slack.com/mcp",
    access_token: "xoxp-...",
    expires_at: "2026-04-15T00:00:00Z",
    refresh: {
      token_endpoint: "https://slack.com/api/oauth.v2.access",
      client_id: "1234567890.0987654321",
      scope: "channels:read chat:write",
      refresh_token: "xoxe-1-...",
      token_endpoint_auth: {
        type: "client_secret_post",
        client_secret: "abc123..."
      }
    }
  }
)

# Rotate the credential (e.g., after a token refresh)
client.beta.vaults.credentials.update(
  credential.id,
  vault_id: vault.id,
  auth: {
    type: "mcp_oauth",
    access_token: "xoxp-new-...",
    expires_at: "2026-05-15T00:00:00Z",
    refresh: {refresh_token: "xoxe-1-new-..."}
  }
)

# Archive a vault
client.beta.vaults.archive(vault.id)
```

---

## GitHub Repository Integration

Mount a GitHub repository as a session resource. The resource carries its own `authorization_token`; the vault separately holds the GitHub MCP credential:

```ruby
session = client.beta.sessions.create(
  agent: agent.id,
  environment_id: environment.id,
  async_tools: {type: "enabled"},
  vault_ids: [vault.id],
  resources: [
    {
      type: "github_repository",
      url: "https://github.com/org/repo",
      mount_path: "/workspace/repo",
      authorization_token: "ghp_your_github_token"
    }
  ]
)
```

To mount multiple repositories on the same session, pass one entry per repository as `resources:`, each with its own `mount_path`:

```ruby
resources = [
  {
    type: "github_repository",
    url: "https://github.com/org/frontend",
    mount_path: "/workspace/frontend",
    authorization_token: "ghp_your_github_token"
  },
  {
    type: "github_repository",
    url: "https://github.com/org/backend",
    mount_path: "/workspace/backend",
    authorization_token: "ghp_your_github_token"
  }
]
```
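
The same array can be generated so the token stays out of source code. This is a sketch: `repo_resource`, the `GITHUB_TOKEN` variable name, and deriving the mount path from the repository name are assumptions.

```ruby
# Hypothetical helper: mount each repo at /workspace/<repo name>.
def repo_resource(url, token:)
  {
    type: "github_repository",
    url: url,
    mount_path: "/workspace/#{File.basename(url, ".git")}",
    authorization_token: token
  }
end

# Assumed variable name; the fallback is only a placeholder so the sketch runs.
token = ENV.fetch("GITHUB_TOKEN", "ghp_your_github_token")

resources = %w[frontend backend].map do |repo|
  repo_resource("https://github.com/org/#{repo}", token: token)
end
p resources.map { |r| r[:mount_path] } # ["/workspace/frontend", "/workspace/backend"]
```

Two repositories with the same name under different owners would collide, so set `mount_path` explicitly in that case.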

Rotate a repository's authorization token:

```ruby
listed = client.beta.sessions.resources.list(session.id)
repo_resource_id = listed.data.first.id

client.beta.sessions.resources.update(
  repo_resource_id,
  session_id: session.id,
  authorization_token: "ghp_your_new_github_token"
)
```
