# Claude API - Rust

> **Note:** The Rust SDK is in beta, so a minor release (0.1 to 0.2) can change its interface. For anything not shown in these Rust pages, such as timeouts, fetch `https://platform.claude.com/docs/en/cli-sdks-libraries/sdks/rust.md`. Once the crate is installed, its source is under `~/.cargo/registry/src/`: `api.md` lists every method, and `examples/` has complete programs.

The SDK lacks some helpers that the rest of this skill recommends:

| Not in the Rust SDK | Use instead |
|---|---|
| Tool runner | The manual loop in `rust/claude-api/tool-use.md` |
| Refusal fallback middleware | Server-side `fallbacks` (below). On a platform without it, retry on the fallback model yourself |
| MCP helpers | The MCP connector, or declare the server's tools as your own |
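
On a platform without server-side `fallbacks`, the manual retry could look roughly like this. It is a minimal, synchronous sketch of the control flow only: `Reply`, `send` and `send_with_fallback` are hypothetical stand-ins, not SDK items.

```rust
/// Hypothetical stand-in for a response: an answer or a refusal.
#[derive(Debug, PartialEq)]
enum Reply {
    Answer(String),
    Refused,
}

/// Tries each model in order until one doesn't refuse.
/// `send` is a hypothetical callback that makes one request.
fn send_with_fallback<E>(
    models: &[&str],
    mut send: impl FnMut(&str) -> Result<Reply, E>,
) -> Result<Reply, E> {
    for &model in models {
        // `?` returns request errors at once: only a refusal moves on.
        match send(model)? {
            Reply::Refused => continue,
            answer => return Ok(answer),
        }
    }
    // Every model refused, or the list was empty.
    Ok(Reply::Refused)
}
```

In real code, the loop body would await `client.messages().create()` and treat `StopReason::Refusal` as the signal to try the next model.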

## Installation

Requires Rust 1.94.1 or later and a C compiler. The SDK is async only.

```bash
cargo add anthropic
cargo add tokio --features macros,rt-multi-thread
```

For the Admin API, also run `cargo add anthropic --features admin`.

The official SDK starts at `anthropic` 0.1.0. Versions 0.0.x are a community crate with a different interface. If `cargo add` picks 0.0.x, the toolchain or the project's `rust-version` is too old: run `cargo remove anthropic`, update whichever is too old, and add the crate again.
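
As a rough check, a working `Cargo.toml` might look like this sketch. The package name, version and edition are placeholders.

```toml
[package]
name = "my-app"    # placeholder
version = "0.1.0"  # placeholder
edition = "2021"   # placeholder
rust-version = "1.94.1"

[dependencies]
# Cargo reads "0.1" as >=0.1.0, <0.2.0: no 0.0.x crate, and no jump to 0.2.
anthropic = "0.1"
tokio = { version = "1", features = ["macros", "rt-multi-thread"] }
```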

---

## Basic Message Request

```rust
use anthropic::Client;
use anthropic::types::messages::{MessageCreateParams, MessageParam};

#[tokio::main]
async fn main() -> anthropic::Result<()> {
    let client = Client::from_env()?;

    let params = MessageCreateParams::new(
        "claude-opus-5-6",
        [MessageParam::user("What is the capital of France?")],
        16000, // max_tokens
    );
    let message = client.messages().create(&params).await?;
    println!("{}", message.text());
    Ok(())
}
```

The other Rust examples use `client`, `params`, `message` and the imports from this program.

- Where this skill says to use a zero-argument client, use `Client::from_env()`. `Client::new(key)` takes an explicit key. Build one client and clone it.
- Each optional field has a setter of the same name, such as `params.system("Be brief.")`. Types with several required fields have `builder()` and `build()`. Struct literals don't compile.
- To pass an `Option` to the setter of a nullable field, import `anthropic::OptionExt` and call `.or_unset()` (`None` leaves the field out) or `.or_null()` (`None` sends `null`, which often clears a stored value).
- To continue a conversation, keep the returned params: `let params = params.add_message(message).add_message(MessageParam::user("..."))`. Don't add a reply that is empty, refused or cut off in a tool call.
- To count tokens: `client.messages().count_tokens(MessageCountTokensParams::from(&params))`.
- The SDK base64-encodes images and PDFs: `MessageParam::user([ImageBlockParam::from_bytes(bytes, Base64ImageSourceMediaType::Png).into(), ContentBlockParam::text("...")])`. For a PDF, use `DocumentBlockParam::from_pdf_bytes(bytes)`.
- Awaiting a `list()` call gives one page. To have the SDK fetch every page, call `.auto_pager()` instead of `.await`, and loop on `try_next().await?`.
- For tests, the SDK has a mock (`cargo add --dev anthropic --features test-util`). Create `let api = anthropic::transport::mock::MockHttpClient::new()`, queue a reply with `api.push_message(Message::mock("Hi"))`, and pass `api.client()` to your code.
- If your key isn't scoped to one workspace, set `.workspace_id("wrkspc_...")` on each request's params, or build the client with `anthropic::ClientBuilder::from_env().default_header("anthropic-workspace-id", id).build()?` (the Admin API rejects that header).
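
The difference between `.or_unset()` and `.or_null()` is easiest to see in the JSON each one produces. This is a small model of the idea, not the SDK's implementation: `Field`, the two free functions and `to_json` are hypothetical.

```rust
/// Hypothetical model of a nullable request field, which has three states.
#[derive(Debug, PartialEq)]
enum Field<T> {
    Unset,    // the key is left out
    Null,     // the key is sent as `null`
    Value(T), // the key is sent with a value
}

/// Models `.or_unset()`: `None` leaves the field out.
fn or_unset<T>(value: Option<T>) -> Field<T> {
    value.map_or(Field::Unset, Field::Value)
}

/// Models `.or_null()`: `None` sends `null`.
fn or_null<T>(value: Option<T>) -> Field<T> {
    value.map_or(Field::Null, Field::Value)
}

/// Renders a JSON object that holds at most this one numeric field.
fn to_json(name: &str, field: Field<u32>) -> String {
    match field {
        Field::Unset => "{}".to_string(),
        Field::Null => format!("{{\"{name}\":null}}"),
        Field::Value(value) => format!("{{\"{name}\":{value}}}"),
    }
}
```

For `Some`, both give the same result. For `None`, `to_json("n", or_unset(None))` is `{}` and `to_json("n", or_null(None))` is `{"n":null}`.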

---

## Extended Thinking

For the settings each model accepts, see Thinking & Effort in `SKILL.md`.

```rust
use anthropic::types::messages::{
    ContentBlock, EffortLevel, OutputConfig, ThinkingConfigAdaptive, ThinkingDisplayMode,
};

let params = params
    .thinking(ThinkingConfigAdaptive::new().display(ThinkingDisplayMode::Summarized))
    .output_config(OutputConfig::new().effort(EffortLevel::High));
let message = client.messages().create(params).await?;

for block in &message.content {
    match block {
        ContentBlock::Thinking(block) => println!("Thinking: {}", block.thinking),
        ContentBlock::Text(block) => println!("Response: {}", block.text),
        _ => {} // always required: the API can add variants
    }
}
```

---

## Prompt Caching

For where to place breakpoints, see `shared/prompt-caching.md`.

```rust
use anthropic::types::messages::{CacheControl, TextBlockParam};

// `long_system_prompt` is your own prompt text; the breakpoint goes on its block.
let system = TextBlockParam::new(long_system_prompt).cache_control(CacheControl::ephemeral());
let message = client.messages().create(params.system([system])).await?;
println!("Read from cache: {:?}", message.usage.cache_read_input_tokens);
```

`params.cache_control(CacheControl::ephemeral())` caches up to the last cacheable block. For a 1-hour TTL, pass `CacheControlEphemeral::new().ttl(CacheControlEphemeralTtl::OneHour)`.
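
To check that caching works, you could compare cache reads with the total input. This sketch takes plain numbers. It assumes the three counts come from the API's `input_tokens`, `cache_creation_input_tokens` and `cache_read_input_tokens`, and that the two cache counts are optional; `cache_hit_rate` is a hypothetical helper.

```rust
/// Hypothetical helper: the share of input tokens served from the cache.
/// Assumes total input = uncached + written to cache + read from cache.
fn cache_hit_rate(uncached: u64, written: Option<u64>, read: Option<u64>) -> f64 {
    // Treat a missing count as zero.
    let read = read.unwrap_or(0);
    let total = uncached + written.unwrap_or(0) + read;
    if total == 0 {
        return 0.0; // avoid dividing by zero
    }
    read as f64 / total as f64
}
```

A rate that stays at zero across repeated requests suggests the cached prefix isn't being reused.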

---

## Stop Details

```rust
use anthropic::types::messages::StopReason;

match message.stop_reason {
    Some(StopReason::Refusal) => eprintln!("Refused: {:?}", message.stop_details),
    Some(StopReason::MaxTokens) => eprintln!("Cut off: raise max_tokens"),
    _ => println!("{}", message.text()),
}
```
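
The stop reason also helps decide whether a reply can go back into the conversation, since an empty, refused or cut-off tool call reply shouldn't be added. One possible check is sketched here. `Stop` and `can_add_message` are hypothetical, and it assumes "empty" means no content blocks and that a cut-off tool call is a trailing `tool_use` block.

```rust
/// Hypothetical stand-in for the stop reasons this check cares about.
enum Stop {
    Refusal,
    MaxTokens,
    Other,
}

/// Returns true if the reply looks safe to pass to `add_message()`.
/// `block_kinds` holds the type name of each content block, in order.
fn can_add_message(stop: Stop, block_kinds: &[&str]) -> bool {
    match (stop, block_kinds.last()) {
        (_, None) => false,          // empty reply
        (Stop::Refusal, _) => false, // refused
        // Assumption: hitting max_tokens on a tool_use block means it is incomplete.
        (Stop::MaxTokens, Some(&"tool_use")) => false,
        _ => true,
    }
}
```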

---

## Beta Features

`client.beta().messages()` takes the types in `anthropic::types::beta::messages`. Most have a `Beta` prefix, but `MessageCreateParams` doesn't, so import it from there instead of `types::messages`. Setting a beta field doesn't add its header: call `add_beta()`.

### Refusal Fallbacks

```rust
use anthropic::types::beta::messages::{BetaFallbacksParam, BetaMessageParam, MessageCreateParams};

let params = MessageCreateParams::new("claude-opus-5-6", [BetaMessageParam::user("Hello")], 16000)
    .add_beta("server-side-fallback-2026-07-01")
    .fallbacks(BetaFallbacksParam::Default);
let message = client.beta().messages().create(params).await?;
```

Thinking and tool calls before a `fallback` block (`block.kind() == "fallback"`) came from the model that refused. Remove them from `message.content` before you call `tool_uses()` or `add_message()`, and keep the `fallback` block (`shared/model-migration.md` -> Echoing fallback turns back).
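
That cleanup could be written as a small filter. `drop_refused_blocks` is a hypothetical helper, generic over the block type so it stands alone. The list of kinds it removes is an assumption: check it against the migration guide.

```rust
/// Hypothetical helper: removes thinking and tool calls that come before the
/// last `fallback` block. Every other block is kept, including `fallback`.
fn drop_refused_blocks<T>(content: &mut Vec<T>, kind: fn(&T) -> &str) {
    // With no fallback block, there is nothing to remove.
    if let Some(cut) = content.iter().rposition(|block| kind(block) == "fallback") {
        let mut index = 0;
        // `retain` visits each block once, in order, so a counter tracks position.
        content.retain(|block| {
            let before_fallback = index < cut;
            index += 1;
            // Assumption: these kinds cover "thinking and tool calls".
            let removable = matches!(kind(block), "thinking" | "redacted_thinking" | "tool_use");
            !(before_fallback && removable)
        });
    }
}
```

If `block.kind()` returns a `&str` and `message` is declared `mut`, the call would be `drop_refused_blocks(&mut message.content, |block| block.kind())`.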

### Compaction

```rust
use anthropic::types::beta::messages::{
    BetaCompact20260112Edit, BetaContextManagementConfig, BetaMessageParam, MessageCreateParams,
};

let mut params = MessageCreateParams::new("claude-opus-5-6", [BetaMessageParam::user("Hello")], 16000)
    .add_beta("compact-2026-01-12")
    .context_management(BetaContextManagementConfig::new().add_edit(BetaCompact20260112Edit::new()));
let message = client.beta().messages().create(&params).await?;
params = params.add_message(message); // keeps compaction blocks, unlike message.text()
```

---

## Error Handling

The SDK retries failed requests itself. Match on the variant and `kind()`, never on the message text.

```rust
use anthropic::{ApiErrorKind, CallError};

match client.messages().create(params).await {
    Ok(message) => println!("{}", message.text()),
    Err(CallError::Api(error)) if error.kind() == ApiErrorKind::RateLimit => {
        eprintln!("Rate limited: {error}");
    }
    Err(CallError::Timeout(error)) => eprintln!("Timed out: {error}"),
    Err(error) => return Err(error.into()),
}
```

For a specific failure, check an API error's code, such as `error.error_code() == Some(&anthropic::error::ErrorCode::EnforcedSpendLimitReached)`.

---

## Cloud Platforms

Each supported platform has a Cargo feature and its own client in `anthropic::platforms`. The docs page linked at the top lists them, and the crate's `src/platforms/<module>/mod.rs` shows each one's setup. For example, after `cargo add anthropic --features bedrock`, use `anthropic::platforms::bedrock_mantle::ClientBuilder::from_env().region("us-east-1").build()?`. Models available only on `bedrock-runtime`, such as Claude Opus 5.6, need the `bedrock` module instead.

- Start from the platform's `Client::from_env()` or `ClientBuilder::from_env()`, which find the default AWS or Google credentials. `Client::builder()` doesn't look for any.
- For Claude 4.6 and earlier on Amazon Bedrock, there is no older Rust release to pin. Add `.header("anthropic-version", "bedrock-2023-05-31")` to the call (`"2023-06-01"` with `bedrock_mantle`).
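
If your code can target either Bedrock module, it may help to pick that header in one place. `BedrockModule` and `version_header` are hypothetical names; the values are the two given above.

```rust
/// Hypothetical enum naming the Bedrock module in use.
enum BedrockModule {
    Bedrock,
    BedrockMantle,
}

/// Returns the header name and value for Claude 4.6 and earlier.
fn version_header(module: BedrockModule) -> (&'static str, &'static str) {
    let value = match module {
        BedrockModule::Bedrock => "bedrock-2023-05-31",
        BedrockModule::BedrockMantle => "2023-06-01",
    };
    ("anthropic-version", value)
}
```

Pass the two values to `.header(name, value)` on the call.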
