# Message Batches API - Rust

Run `cargo add tokio --features time` for the `tokio::time::sleep` call that waits between status checks. Each request takes a `BatchCreateRequestParams`, not a `MessageCreateParams`.

```rust
use anthropic::types::messages::StopReason;
use anthropic::types::messages::batches::{
    BatchCreateRequest, BatchCreateRequestParams, MessageBatchProcessingStatus, MessageBatchResult,
};

// Build one batch request per (custom_id, prompt) pair.
let prompts = [("request-1", "Summarize Hamlet"), ("request-2", "Summarize Macbeth")];
let requests = prompts.map(|(custom_id, text)| {
    BatchCreateRequest::builder()
        .custom_id(custom_id)
        .params(
            BatchCreateRequestParams::builder()
                .model("claude-opus-5-6")
                .messages([MessageParam::user(text)])
                .max_tokens(16000)
                .build(),
        )
        .build()
});
// Submit the batch. Store its ID: a batch can take up to 24 hours.
let batches = client.messages().batches();
let mut batch = batches.create(requests).await?;
println!("Created {}", batch.id);

// Re-fetch the batch once a minute until its status is `Ended`.
let poll_interval = std::time::Duration::from_secs(60);
loop {
    if batch.processing_status == MessageBatchProcessingStatus::Ended {
        break;
    }
    tokio::time::sleep(poll_interval).await;
    batch = batches.retrieve(&batch.id).await?;
}

// Results arrive in any order, so use custom_id to tell which request each one answers.
let mut entries = batches.results(&batch.id).await?;
while let Some(entry) = entries.try_next().await? {
    let (id, outcome) = (entry.custom_id, entry.result);
    match outcome {
        MessageBatchResult::Succeeded(succeeded) => {
            if let Some(StopReason::EndTurn) = &succeeded.message.stop_reason {
                println!("[{id}] {}", succeeded.message.text());
            } else {
                // Any other stop reason, such as refused or cut off.
                let other = &succeeded.message.stop_reason;
                eprintln!("[{id}] Stopped: {other:?}");
            }
        }
        MessageBatchResult::Errored(errored) => {
            let event = anthropic::ErrorEvent::from(&errored.error);
            eprintln!("[{id}] {:?}", event.kind());
        }
        // Canceled or expired.
        unfinished => eprintln!("[{id}] {}", unfinished.kind()),
    }
}
```

To cancel a batch, call `batches.cancel(&batch.id).await?`.
