# Files API - Rust

Access the Files API through `client.files()`. No beta header is needed.

```rust
use anthropic::Upload;
use anthropic::types::messages::{ContentBlockParam, DocumentBlockParam};

let upload = Upload::from_path("report.pdf").await?.content_type("application/pdf");
let file = client.files().upload(upload).await?;

let question = MessageParam::user([
    DocumentBlockParam::from_file_id(&file.id).into(),
    ContentBlockParam::text("Summarize this report."),
]);
let params = MessageCreateParams::new("claude-opus-5-6", [question], 16000);
println!("{}", client.messages().create(params).await?.text());
```
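
The upload above hard-codes `application/pdf`. When the file type varies, a minimal sketch like this one can pick the `content_type()` value from the extension. `media_type_for` is a hypothetical helper, not part of the SDK, and its list of extensions is an assumption rather than the set of types the API accepts.

```rust
use std::path::Path;

/// Hypothetical helper (not part of the SDK): maps a file extension to a media type.
/// Assumption: these extensions are illustrative; check which types the API accepts.
fn media_type_for(path: &Path) -> Option<&'static str> {
    // Lowercase the extension so `REPORT.PDF` matches too.
    let ext = path.extension()?.to_str()?.to_ascii_lowercase();
    match ext.as_str() {
        "pdf" => Some("application/pdf"),
        "txt" => Some("text/plain"),
        "png" => Some("image/png"),
        "jpg" | "jpeg" => Some("image/jpeg"),
        "gif" => Some("image/gif"),
        "webp" => Some("image/webp"),
        // Unknown extension: let the caller decide instead of guessing.
        _ => None,
    }
}
```

The helper looks only at the file name, so a mislabeled file gets the wrong type.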

- To upload from memory, use `Upload::from_bytes(bytes, "report.pdf")` and chain the same `content_type()` call. To refer to an uploaded image, use `ImageBlockParam::from_file_id`.
- To save a file that Claude created, call `client.files().download(file_id).await?.save_to(path).await?`. This overwrites `path`, so choose it yourself instead of using the file's own name, which could match a file you want to keep.
- The other methods on `client.files()` are `list`, `retrieve_metadata` and `delete`.
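
One way to choose the `save_to` path yourself is to build it from a directory you control and the file ID. This is a minimal sketch: `download_path` is a hypothetical helper, not part of the SDK, and it accepts only names made of ASCII letters, digits, `_` and `-`.

```rust
use std::path::{Path, PathBuf};

/// Hypothetical helper (not part of the SDK): returns `dir/<file_id>.<ext>`,
/// or `None` if either part looks unsafe or the path already exists.
fn download_path(dir: &Path, file_id: &str, ext: &str) -> Option<PathBuf> {
    // Accept only these characters. Rejecting everything else
    // (including `/`, `\` and `.`) keeps the name from escaping `dir`.
    let is_safe = |s: &str| {
        !s.is_empty() && s.chars().all(|c| c.is_ascii_alphanumeric() || c == '_' || c == '-')
    };
    if !is_safe(file_id) || !is_safe(ext) {
        return None;
    }
    let path = dir.join(format!("{file_id}.{ext}"));
    // `save_to` overwrites, so refuse a path that is already taken.
    (!path.exists()).then_some(path)
}
```

Pass the result as `path` to `save_to`. The `exists()` check is not atomic with the later write, so use a directory that no other process writes to.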
