# Streaming - Rust

Call `accumulate()` before `.await` so that the stream also builds the complete message that `final_message()` returns.

```rust
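use std::io::Write; // brings `flush()` into scope

// Assumes `client` and `params` already exist and this runs in an async fn returning `Result`.
let params = params.max_tokens(64000);
let mut stream = client.messages().create_stream(params).accumulate().await?;
while let Some(event) = stream.try_next().await? {
    // Print text deltas and ignore every other event.
    if let Some(text) = event.text_delta() {
        print!("{text}");
        std::io::stdout().flush()?; // show the text now instead of at the next newline
    }
}
// The message that `accumulate()` built from the streamed events.
let message = stream.final_message().await?;
println!("\n{} output tokens", message.usage.output_tokens);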
```

- If you only need the complete message, skip the loop and call `final_message()`.
- Stream when `max_tokens` is above 21,333: with the default timeout, `create()` fails before it sends the request.
- The SDK doesn't retry a stream after it starts. An API error mid-stream surfaces as `anthropic::StreamError::Event`, which exposes `kind()`.
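
If `max_tokens` is only known at runtime, the 21,333 threshold can pick the call for you. A minimal sketch, assuming the default timeout; `NON_STREAMING_MAX_TOKENS` and `needs_streaming` are hypothetical names, not part of the SDK.

```rust
/// Hypothetical constant: the largest `max_tokens` that `create()` accepts
/// (assumes the default timeout).
const NON_STREAMING_MAX_TOKENS: u32 = 21_333;

/// Hypothetical helper: returns `true` when the request should use `create_stream()`.
fn needs_streaming(max_tokens: u32) -> bool {
    max_tokens > NON_STREAMING_MAX_TOKENS
}
```

The `64000` used in the streaming example is above the threshold, so `needs_streaming(64_000)` is `true`.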
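
To recover from a mid-stream error, one option is to restart the whole request and discard the partial text. A minimal synchronous sketch of that control flow, assuming `run` sends one request and appends its text deltas to the buffer; `retry_stream`, `run`, and `is_retryable` are hypothetical names, not part of the SDK.

```rust
/// Hypothetical helper: calls `run` until it succeeds, fails with a
/// non-retryable error, or has been called `max_attempts` times (always at least once).
fn retry_stream<E>(
    max_attempts: u32,
    // Assumption: performs one full streaming request, appending text to the buffer.
    mut run: impl FnMut(&mut String) -> Result<(), E>,
    // Assumption: decides which errors are worth another attempt.
    is_retryable: impl Fn(&E) -> bool,
) -> Result<String, E> {
    let mut attempt = 1;
    loop {
        // A fresh buffer per attempt drops partial text from a failed stream.
        let mut text = String::new();
        match run(&mut text) {
            Ok(()) => return Ok(text),
            Err(e) if attempt < max_attempts && is_retryable(&e) => attempt += 1,
            Err(e) => return Err(e),
        }
    }
}
```

With the SDK, the loop would be async, `is_retryable` could inspect `kind()`, and a delay between attempts is likely worth adding. Text already printed from a failed attempt can't be taken back, so buffer the output if repeated text matters.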
