# Managed Agents - Rust

> **Bindings not shown here:** The methods are under `client.beta()` and add their beta header themselves. Each type lives in the module of its resource, such as `anthropic::types::beta::vaults` for `client.beta().vaults()`. Look names up in the crate's `api.md` and source instead of guessing. For installation and the `client` value, see `rust/claude-api/README.md`. Among the cloud platform clients, only `platforms::aws` and `platforms::google_cloud` have these methods.

> **Agents are persistent - create once, reference by ID.** **Recommended:** define agents and environments as version-controlled files synced with `ant apply` (`shared/anthropic-cli.md`). If you must create them in code, do it once in a setup step and store the IDs.

## Create an Environment and an Agent

This agent has both web tools (web fetch and web search) turned off. Turn them on only when the job needs the web (`shared/managed-agents-tools.md` § Agent Toolset). Under the `auto` permission policy, a tool call can pause until you approve or deny it; the loop under Stream Events answers those calls.

```rust
use anthropic::types::beta::agents::{
    AgentCreateParams, BetaManagedAgentsAgentToolset20260401Params,
    BetaManagedAgentsAgentToolsetDefaultConfigParams, BetaManagedAgentsPermissionPolicy,
    BetaManagedAgentsWebFetchToolConfigParams, BetaManagedAgentsWebSearchToolConfigParams,
};
use anthropic::types::beta::environments::{
    BetaCloudConfigParams, BetaLimitedNetworkParams, EnvironmentCreateParams,
};

let network = BetaLimitedNetworkParams::new(); // list the hosts the agent needs in .allowed_hosts([...])
let params = EnvironmentCreateParams::new("my-dev-env")
    .config(BetaCloudConfigParams::new().networking(network));
let environment_id = client.beta().environments().create(params).await?.id;

let toolset = BetaManagedAgentsAgentToolset20260401Params::new()
    .default_config(
        BetaManagedAgentsAgentToolsetDefaultConfigParams::new()
            .permission_policy(BetaManagedAgentsPermissionPolicy::auto()),
    )
    .add_config(BetaManagedAgentsWebFetchToolConfigParams::new().enabled(false))
    .add_config(BetaManagedAgentsWebSearchToolConfigParams::new().enabled(false));
let params = AgentCreateParams::builder()
    .name("Coding Assistant")
    .model("claude-opus-5-6")
    .build()
    .system("You are a helpful coding assistant.")
    .add_tool(toolset);
let agent_id = client.beta().agents().create(params).await?.id;
```
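
Because setup runs once, later runs need both IDs from somewhere. A minimal sketch of one way to store them, assuming a plain `key=value` file; `StoredIds` and the file format are hypothetical, not part of the SDK.

```rust
use std::{fs, io, path::Path};

/// The two IDs that setup creates. Hypothetical helper and file format, not part of the SDK.
#[derive(Debug, PartialEq)]
struct StoredIds {
    environment_id: String,
    agent_id: String,
}

impl StoredIds {
    /// Writes one `key=value` line per ID, replacing the file if it exists.
    fn save(&self, path: &Path) -> io::Result<()> {
        let text = format!("environment_id={}\nagent_id={}\n", self.environment_id, self.agent_id);
        fs::write(path, text)
    }

    /// Fails if the file or either key is missing.
    fn load(path: &Path) -> io::Result<Self> {
        let text = fs::read_to_string(path)?;
        let value = |key: &str| {
            text.lines()
                .filter_map(|line| line.split_once('='))
                .find(|(k, _)| *k == key)
                .map(|(_, v)| v.to_string())
                .ok_or_else(|| io::Error::new(io::ErrorKind::InvalidData, format!("missing {key}")))
        };
        Ok(Self { environment_id: value("environment_id")?, agent_id: value("agent_id")? })
    }
}
```

`load` returns an error instead of creating new resources, so a missing file can't quietly add another agent on every run.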

---

## Start a Session

```rust
use anthropic::types::beta::sessions::{
    BetaManagedAgentsBudget, BetaManagedAgentsSessionAsyncToolsParams, SessionCreateParams,
};
use anthropic::types::beta::{BetaCurrency, BetaMonetaryAmount};

// In cents, so $25.00. A budget can't be added after the session is created.
let cap = BetaMonetaryAmount::builder().amount("2500").currency(BetaCurrency::Usd).build();
let params = SessionCreateParams::builder()
    .agent(&agent_id)
    .environment_id(&environment_id)
    .build()
    .async_tools(BetaManagedAgentsSessionAsyncToolsParams::enabled())
    .budget(BetaManagedAgentsBudget::limit(cap));
let session = client.beta().sessions().create(params).await?;
// Replace "default" with your workspace ID if the API key is not in the Default workspace.
println!("Trace: https://platform.claude.com/workspaces/default/agents/sessions/{}", session.id);
```
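
The budget amount is a string of cents. If your configuration holds dollars, a sketch like this one converts it without floating point. `dollars_to_cents` is a hypothetical helper, and it assumes plain input such as `25` or `25.50`, with no sign, symbol, or separators.

```rust
/// Hypothetical helper: turns a dollar amount such as "25.5" into cents such as "2550".
/// Returns `None` for anything but digits with at most two decimal places, and on overflow.
fn dollars_to_cents(dollars: &str) -> Option<String> {
    let (whole, fraction) = dollars.split_once('.').unwrap_or((dollars, ""));
    let all_digits = |s: &str| s.bytes().all(|b| b.is_ascii_digit());
    if whole.is_empty() || fraction.len() > 2 || !all_digits(whole) || !all_digits(fraction) {
        return None;
    }
    let whole: u64 = whole.parse().ok()?;
    // Pad on the right, so that "5" means 50 cents and "" means 0.
    let fraction: u64 = format!("{fraction:0<2}").parse().ok()?;
    Some(whole.checked_mul(100)?.checked_add(fraction)?.to_string())
}
```

`dollars_to_cents("25.00")` gives `Some("2500")`, the amount used for `cap`. Rejecting a third decimal place avoids rounding a spending limit silently.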

---

## Stream Events (SSE)

You write two functions, `approve` and `run_custom_tool`. Both take the tool's name and its input as a `serde_json::Value` (`cargo add serde_json`). `approve` returns a `bool` after asking a person or applying your own rule, and `run_custom_tool` returns the tool's output as a `String`. When nobody is watching the run, deny the call; never allow paused calls wholesale.
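
A minimal sketch of `approve`, assuming that a terminal on stdin means a person is watching. `decide` and the prompt text are hypothetical. The input is taken as any `Display` value, which `serde_json::Value` is, so the sketch needs only the standard library (Rust 1.70 or later for `IsTerminal`).

```rust
use std::fmt::Display;
use std::io::{self, BufRead, IsTerminal};

/// Hypothetical helper: allows the call only on an explicit "y" from a person.
fn decide(name: &str, input: &impl Display, attended: bool, answers: &mut impl BufRead) -> bool {
    if !attended {
        return false; // nobody is watching, so deny
    }
    eprint!("Allow {name} with {input}? [y/N] ");
    let mut line = String::new();
    // A read error, end of input, or any other answer counts as a denial.
    answers.read_line(&mut line).is_ok() && line.trim().eq_ignore_ascii_case("y")
}

/// Assumption: stdin being a terminal means that a person can answer.
fn approve(name: &str, input: &impl Display) -> bool {
    let stdin = io::stdin();
    decide(name, input, stdin.is_terminal(), &mut stdin.lock())
}
```

Reading stdin blocks the thread, so the event loop that follows waits while the person decides.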

```rust
use anthropic::types::beta::sessions::events::{
    BetaManagedAgentsAgentEvaluatedPermission as Permission,
    BetaManagedAgentsAgentMessageContentBlock as Block, BetaManagedAgentsEventParams as UserEvent,
    BetaManagedAgentsStreamSessionEvents as Event,
    BetaManagedAgentsUserToolConfirmationResult as Decision, EventSendParams,
};

let events = client.beta().sessions().events();
let send = |event: UserEvent| {
    events.send(EventSendParams::builder().session_id(&session.id).events([event]).build())
};
let confirm = |id: &str, allowed: bool| {
    let decision = if allowed { Decision::Allow } else { Decision::Deny };
    send(UserEvent::user_tool_confirmation(id, decision))
};
let run = |id: &str, name: &str, input: &serde_json::Value| {
    let output: String = run_custom_tool(name, input);
    send(UserEvent::user_custom_tool_result(id, output))
};
// Custom tool calls that you allowed. Each runs once the server echoes your confirmation.
let mut approved = std::collections::HashMap::new();
// Custom tool calls that have a result. The server's result can arrive before the call itself.
let mut closed = std::collections::HashSet::new();

// Open the stream first: it delivers only later events.
let mut stream = events.stream(&session.id).await?;
send(UserEvent::user_message("Write a script that prints the first 20 primes")).await?;

while let Some(event) = stream.try_next().await? {
    match event {
        Event::AgentMessage(message) => {
            for block in message.content {
                if let Block::Text(block) = block {
                    println!("{}", block.text);
                }
            }
        }
        Event::AgentToolUse(call) if call.evaluated_permission == Some(Permission::Ask) => {
            confirm(&call.id, approve(&call.name, &call.input)).await?;
        }
        Event::AgentMcpToolUse(call) if call.evaluated_permission == Some(Permission::Ask) => {
            let name = format!("{}/{}", call.mcp_server_name, call.name);
            confirm(&call.id, approve(&name, &call.input)).await?;
        }
        Event::AgentCustomToolUse(call) if closed.contains(&call.id) => {}
        Event::AgentCustomToolUse(call) => match &call.evaluated_permission {
            Some(Permission::Allow) => {
                run(&call.id, &call.name, &call.input).await?;
            }
            Some(Permission::Ask) => {
                let allowed = approve(&call.name, &call.input);
                confirm(&call.id, allowed).await?;
                if allowed {
                    approved.insert(call.id.clone(), call);
                }
            }
            Some(Permission::Deny) => {} // the server answers it
            other => {
                let problem = format!("Not running {}: its permission is {other:?}", call.id);
                return Err(anthropic::Error::other(problem)); // the session stays open
            }
        },
        Event::UserToolConfirmation(echo) => {
            if let (Some(call), Decision::Allow) = (approved.remove(&echo.tool_use_id), echo.result) {
                run(&call.id, &call.name, &call.input).await?;
            }
        }
        Event::UserCustomToolResult(result) => {
            approved.remove(&result.custom_tool_use_id); // already has a result, so don't run it
            closed.insert(result.custom_tool_use_id);
        }
        // Keep reading: if the session gives up, an idle or terminated event follows.
        Event::SessionError(event) => eprintln!("Session error: {:?}", event.error),
        Event::SessionStatusIdle(idle) => {
            if let Some(details) = &idle.stop_details {
                eprintln!("Stopped early: {}", details.kind()); // such as a refusal
            }
            if idle.stop_reason.kind() != "requires_action" {
                println!("Stopped: {}", idle.stop_reason.kind());
                break;
            }
        }
        Event::SessionStatusTerminated(_) => break,
        _ => {}
    }
}
```
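
The `approved` and `closed` collections carry the ordering rules for custom tool calls. This sketch restates that bookkeeping as a small type that you can test without a session. `CustomCalls` and its methods are hypothetical names, and `C` stands for whatever call type you keep.

```rust
use std::collections::{HashMap, HashSet};

/// Hypothetical wrapper around the loop's `approved` and `closed` collections.
struct CustomCalls<C> {
    approved: HashMap<String, C>,
    closed: HashSet<String>,
}

impl<C> CustomCalls<C> {
    fn new() -> Self {
        Self { approved: HashMap::new(), closed: HashSet::new() }
    }

    /// True if the call already has a result, so an incoming call event should be ignored.
    fn is_closed(&self, id: &str) -> bool {
        self.closed.contains(id)
    }

    /// Keeps a call that you allowed until the server echoes the confirmation.
    fn hold(&mut self, id: &str, call: C) {
        self.approved.insert(id.to_string(), call);
    }

    /// Handles the echo. Returns the call to run at most once, and only if it was allowed.
    fn confirmed(&mut self, id: &str, allowed: bool) -> Option<C> {
        self.approved.remove(id).filter(|_| allowed)
    }

    /// Records a result and drops any held call with that ID.
    fn close(&mut self, id: &str) {
        self.approved.remove(id);
        self.closed.insert(id.to_string());
    }
}
```

Removing the call on the echo means that a repeated echo runs nothing, and a result that arrives first cancels the pending run.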

This loop answers one call at a time and reads no events while it does. Move slow tools and approvals into `tokio::spawn` (`spawn_blocking` for blocking code) so that the loop keeps reading, and follow the client rules in `shared/managed-agents-async-tools.md`.
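
A sketch of the shape of that hand-off, with `std::thread` swapped in for Tokio so that it runs on the standard library alone. `spawn_tool` and `deliver` are hypothetical; `deliver` stands for the code that sends the tool result to the session.

```rust
use std::thread::{self, JoinHandle};

/// Hypothetical helper: runs `tool` on another thread, then passes its output to `deliver`.
/// It returns at once, so the caller can go back to reading events.
fn spawn_tool<T, D>(id: String, tool: T, deliver: D) -> JoinHandle<()>
where
    T: FnOnce() -> String + Send + 'static,
    D: FnOnce(String, String) + Send + 'static,
{
    thread::spawn(move || {
        let output = tool();
        deliver(id, output); // the worker sends the result itself
    })
}
```

The worker delivers the result because the loop may be waiting for an event that only the result triggers. `tokio::spawn` and `spawn_blocking` have the same `Send + 'static` bounds, so a task needs owned values such as a cloned session ID; the `send` and `run` closures borrow from the loop's scope.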

The stream can end, or `try_next()` can fail, before the turn is over. When that happens, open the stream again, read the history with `events.list(&session.id).auto_pager()`, and skip the event IDs you have already handled (`shared/managed-agents-client-patterns.md` -> Lossless stream reconnect).
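
The history and the new stream can overlap, so the skipping step is a set of seen IDs. A minimal sketch that takes the ID from `event.id()`, which returns an `Option`; `Handled` and its methods are hypothetical.

```rust
use std::collections::HashSet;

/// Hypothetical record of the event IDs seen so far. Keep one value across reconnects.
#[derive(Default)]
struct Handled {
    ids: HashSet<String>,
}

impl Handled {
    /// Records `id` and returns true only the first time it is seen.
    fn first_time(&mut self, id: &str) -> bool {
        self.ids.insert(id.to_string())
    }

    /// Returns the IDs not seen before, in order, and records them.
    fn new_ids<'a>(&mut self, ids: impl IntoIterator<Item = &'a str>) -> Vec<&'a str> {
        ids.into_iter().filter(|id| self.first_time(id)).collect()
    }
}
```

Check every event that has an ID, from the history and from the stream, against the same `Handled` value, and create it outside the code that reconnects.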

---

## Webhooks

`client.beta().webhooks().verify(&body, &headers)?` checks a delivery's signature and timestamp and returns the parsed event. Pass the raw request body, not a parsed and re-serialized copy. `Client::from_env()` reads the signing secret from `ANTHROPIC_WEBHOOK_SIGNING_KEY`. For event types and repeated deliveries, see `shared/managed-agents-webhooks.md`.
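
A framework-neutral sketch of a handler that acts only on verified deliveries. `handle_delivery` is hypothetical, the `verify` argument stands in for the SDK call, and the status codes 200 and 400 are assumptions.

```rust
use std::fmt::Display;

/// Hypothetical handler: returns the HTTP status to send back (200 and 400 are assumptions).
/// `raw_body` goes to `verify` untouched, and `on_event` runs only if verification succeeds.
fn handle_delivery<B: ?Sized, E, X: Display>(
    raw_body: &B,
    verify: impl FnOnce(&B) -> Result<E, X>,
    on_event: impl FnOnce(E),
) -> u16 {
    match verify(raw_body) {
        Ok(event) => {
            on_event(event);
            200
        }
        Err(problem) => {
            eprintln!("Rejected webhook delivery: {problem}");
            400
        }
    }
}
```

In a real handler, `verify` would be a closure that captures the request headers and calls `client.beta().webhooks().verify(...)`.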
