# Admin API (Organization Management)

Read this file when the user wants to manage their Anthropic organization programmatically: members and roles, invites, workspaces and workspace members, API keys, rate limit reports, usage and cost reports, service accounts, workload identity federation (WIF), or customer-managed encryption keys (CMEK). It also covers user profiles for end customers, which are a separate API (see User Profiles).

The Admin API lives under `https://api.anthropic.com/v1/organizations/*`. It manages the organization itself - it does not send messages. It is available in every SDK (releases from **August 26, 2026** on) under `client.beta.organization`, and in the `ant` CLI under `ant beta:organization`.

Current SDK releases also have endpoints for Claude Enterprise organizations: the Claude Enterprise Analytics API (`.analytics`), RBAC groups and roles (`.rbac_groups`, `.rbac_roles`) and spend limits (`.spend_limits`). Claude Enterprise organizations call them with a scoped key, not an `sk-ant-admin` key: the primary owner creates it in claude.ai with the matching scopes (custom-role reads use `read:members`). An early-access preview lets some Console organizations use their admin credential to set, read, list and delete spend limits on their organization and workspaces.

The Usage and Cost Analytics API (`.analytics.usage`, `.analytics.cost`) serves Console and Claude Enterprise organizations alike: see Usage and Cost Analytics below. It shares the `.analytics` accessor with the Claude Enterprise Analytics API but is a separate API. The Admin API's older usage and cost reports (`GET /v1/organizations/usage_report/messages`, `GET /v1/organizations/cost_report`) are legacy but still supported, and are **not** in the SDKs - call those with raw HTTP.

## Authentication

Two kinds of credential, both read automatically by the default SDK client and the CLI:

| Credential | Env var | HTTP header | Covers |
| --- | --- | --- | --- |
| Admin API key (`sk-ant-admin...`), or an organization-scoped API key linked to a user or service account | `ANTHROPIC_API_KEY` | `x-api-key` or `authorization: Bearer` | Most endpoints |
| `org:admin` OAuth token | `ANTHROPIC_AUTH_TOKEN` | `authorization: Bearer` | Nearly all Admin API endpoints of a Console organization, including the OAuth-only ones (for organization webhooks, see below). Not the Compliance API's Activity Feed, which takes an Admin API key |

- **API key header:** the API accepts an API key in either header; the SDK and CLI releases that send API version `2026-10-21` send it as `authorization: Bearer`.
- **OAuth-only endpoints:** service accounts, federation issuers, and federation rules reject API keys - they require an `org:admin` OAuth token. So do requests that create, change or delete a telemetry destination (`shared/opentelemetry.md`).
- **Precedence gotcha:** when both env vars are set, the SDK and the CLI use the API key. When using a bearer token, leave `ANTHROPIC_API_KEY` unset in that shell.
- Admin API keys are created in the Claude Console by organization admins.
- Workspace-scoped API keys do not work on these endpoints (except `GET /v1/organizations/me`), and an Admin API key, or a token with only the `org:admin` scope, doesn't work on the Messages API.
- On these endpoints, an `org:admin` token isn't confined to the workspace it's bound to, with one exception: a token bound to a workspace other than the Default Workspace can't use the organization webhooks endpoints (`/v1/organizations/webhooks`). For those, use an Admin API key, or a token bound to the Default Workspace or to no workspace. To get a token bound to no workspace, log in under a new profile with `--scope "org:admin"` and no other scope, plus `--base-url https://api.anthropic.com` as below.
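
The OAuth-only rule and the precedence gotcha combine badly: a leftover API key silently wins and the request is rejected. A minimal preflight sketch; `credential_problem` is a hypothetical helper, not part of the SDK, and it doesn't cover telemetry destination writes:

```python
import os
from typing import Mapping, Optional

# Path segments under /v1/organizations/ that reject API keys
OAUTH_ONLY = {"service_accounts", "federation_issuers", "federation_rules"}


def credential_problem(resource: str, env: Mapping[str, str] = os.environ) -> Optional[str]:
    """Hypothetical helper: explain why the env credential won't work, or return None."""
    if resource not in OAUTH_ONLY or "ANTHROPIC_API_KEY" not in env:
        return None
    if "ANTHROPIC_AUTH_TOKEN" in env:
        # Both are set, so the SDK and CLI would send the API key
        return "unset ANTHROPIC_API_KEY: it takes precedence over ANTHROPIC_AUTH_TOKEN"
    return f"{resource} needs an org:admin OAuth token, not an API key"
```

Call it before constructing the client, for example `credential_problem("service_accounts")`, and stop if it returns a message.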

**Interactive OAuth token** - log in with the `ant` CLI under a dedicated profile (keeps routine commands from running with elevated access), then export the token. Tokens are short-lived; on 401, re-run the export. Profile and scope mechanics (`--admin` versus `--scope`, switching profiles): `shared/anthropic-cli.md`.

```bash
ant profile list   # note the active profile, marked *
ant auth login --profile admin --scope "org:admin" --base-url https://api.anthropic.com
ant profile set base_url https://api.anthropic.com --profile admin   # an existing profile keeps the base URL of its first login
unset ANTHROPIC_BASE_URL   # otherwise a proxy or gateway named there gets the admin token
export ANTHROPIC_AUTH_TOKEN=$(ant auth print-credentials --profile admin --access-token)
# When done:
#   1. unset ANTHROPIC_AUTH_TOKEN
#   2. ant profile activate <the profile marked before the login, or another if none or admin was marked>
#      With no other profile: env -u ANTHROPIC_BASE_URL ant auth logout --all (removes every profile and credential)
#   3. Set ANTHROPIC_BASE_URL again if it was set, or close this shell: until then its calls skip that proxy or gateway
```

**Automated workloads (CI)** - don't log in interactively. Create a federation rule with `oauth_scope: org:admin` targeting a service account whose `organization_role` is `admin` (a human must create this one rule in the Claude Console). Then set the federation env vars and construct the client with no arguments - the SDK/CLI exchanges the token automatically and refreshes it before expiry:

```bash
export ANTHROPIC_FEDERATION_RULE_ID=fdrl_...       # the org:admin rule
export ANTHROPIC_ORGANIZATION_ID=<org-uuid>
export ANTHROPIC_SERVICE_ACCOUNT_ID=svac_...       # optional: the rule's target service account
export ANTHROPIC_IDENTITY_TOKEN_FILE=/path/to/jwt  # or ANTHROPIC_IDENTITY_TOKEN
```

By default, a JWT with a `jti` claim (GitHub Actions tokens have one) is accepted once, so write a fresh one to the file before each new process and each refresh. For several `ant` commands, use a federation profile instead: it saves the access token between them.
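
A minimal sketch of refreshing that file on GitHub Actions, assuming the job has `permissions: id-token: write` (which exposes the two `ACTIONS_ID_TOKEN_REQUEST_*` variables) and that the audience matches the federation rule's. Both function names are hypothetical:

```python
import json
import os
import tempfile
import urllib.parse
import urllib.request


def fetch_github_jwt(audience: str) -> str:
    """Hypothetical helper: request a new OIDC token from the GitHub Actions runner."""
    url = os.environ["ACTIONS_ID_TOKEN_REQUEST_URL"] + "&audience=" + urllib.parse.quote(audience, safe="")
    bearer = os.environ["ACTIONS_ID_TOKEN_REQUEST_TOKEN"]
    request = urllib.request.Request(url, headers={"Authorization": f"Bearer {bearer}"})
    with urllib.request.urlopen(request) as response:
        return json.load(response)["value"]


def write_token_file(path: str, jwt: str) -> None:
    """Hypothetical helper: replace the token file in one step."""
    directory = os.path.dirname(os.path.abspath(path))
    fd, temp_path = tempfile.mkstemp(dir=directory)  # readable and writable only by the current user
    with os.fdopen(fd, "w") as temp_file:
        temp_file.write(jwt)
    os.replace(temp_path, path)  # a reader sees the old token or the new one, never a partial write
```

Before each new process and each refresh: `write_token_file(os.environ["ANTHROPIC_IDENTITY_TOKEN_FILE"], fetch_github_jwt("https://api.anthropic.com"))`.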

**curl** also needs an `anthropic-version` header on every request (for example `2026-10-21`).
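
The same headers apply to any raw HTTP client, which is how the legacy reports have to be called. A minimal sketch that sends either kind of credential as `authorization: Bearer`; `admin_request` and `get_json` are hypothetical helpers:

```python
import json
import urllib.parse
import urllib.request
from typing import Optional

BASE_URL = "https://api.anthropic.com/v1/organizations/"


def admin_request(path: str, credential: str, params: Optional[dict] = None) -> urllib.request.Request:
    """Hypothetical helper: build a GET request with the auth and version headers."""
    url = BASE_URL + path.lstrip("/")
    if params:
        url += "?" + urllib.parse.urlencode(params, doseq=True)  # doseq repeats list-valued params
    return urllib.request.Request(url, headers={
        "authorization": f"Bearer {credential}",  # accepted for an API key or an org:admin token
        "anthropic-version": "2026-10-21",
    })


def get_json(request: urllib.request.Request) -> dict:
    """Hypothetical helper: send the request and decode the JSON body."""
    with urllib.request.urlopen(request) as response:
        return json.load(response)
```

For example, `get_json(admin_request("me", credential))` fetches the organization info.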

## Fields removed in API version `2026-10-21`

On API version `2026-10-21`, the responses below no longer include the old field, and no error says so. Read the new field instead. The SDK and CLI releases listed in `shared/api-version-migration.md` -> Set the version send this version by default.

| Endpoints | Old field | New field |
| --- | --- | --- |
| RBAC groups: create, list, retrieve, update | `roles` | `role_ids` |
| RBAC group members: list, add, remove | `group_id` | `rbac_group_id` |
| RBAC roles: list, retrieve | `name` | `display_name` |
| Organization and workspace rate limits: list, and setting a workspace's limits | `group_type` | `group.type` |
| API keys: list, retrieve, update | `workspace_id` | `scope` (different values, below) |
| Claude Enterprise Analytics per-user usage and cost reports | `actor.email` | `actor.email_address` |
| Claude Enterprise Analytics activity summaries | `summaries` | `data` |

On `2023-06-01`, an API key's `workspace_id` is `null` both for a key in the Default Workspace and for an all-workspaces key. On `2026-10-21`, `scope.workspace_id` is the real ID of the key's workspace, the Default Workspace included, and an all-workspaces key has `scope: {"type": "organization"}` with no `workspace_id`. The `group_type` query parameter and the API key list's `workspace_id` filter are unchanged. To migrate existing code, follow change 4 in `shared/api-version-migration.md`.
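
A minimal sketch of reading `scope` on `2026-10-21`, assuming the keys are raw JSON dicts. `key_workspace` is a hypothetical helper, and the sample keys are placeholders trimmed to the fields described above:

```python
from typing import Optional


def key_workspace(api_key: dict) -> Optional[str]:
    """Hypothetical helper: the key's workspace ID, or None for an all-workspaces key."""
    scope = api_key["scope"]
    if scope.get("type") == "organization":
        return None  # all workspaces: there is no workspace_id field
    return scope["workspace_id"]  # a real ID, the Default Workspace included


# Placeholder responses; other fields omitted
default_ws_key = {"scope": {"workspace_id": "wrkspc_default_example"}}
all_ws_key = {"scope": {"type": "organization"}}
```

Here `None` means only "all workspaces". Old code that treated a `null` `workspace_id` as "Default Workspace" needs to compare against that workspace's real ID instead.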

## Endpoint Coverage

SDK accessor shown in Python spelling; see the per-language table below for naming conventions.

| Resource | REST path | SDK accessor (`client.beta.organization` +) | CLI (`ant beta:organization` +) |
| --- | --- | --- | --- |
| Organization info | `GET /v1/organizations/me` | `.retrieve()` | `retrieve` |
| Members | `/v1/organizations/users` | `.users` - `list`, `update`, `remove` | `:users list\|update\|remove` |
| Invites | `/v1/organizations/invites` | `.invites` - `create`, `list`, `delete` | `:invites create\|list\|delete` |
| Workspaces | `/v1/organizations/workspaces` | `.workspaces` - `create`, `retrieve`, `list`, `update`, `archive` | `:workspaces create\|list\|update\|archive` |
| Workspace members | `/v1/organizations/workspaces/{id}/members` | `.workspaces.members` - `add`, `list`, `update`, `remove` | `:workspaces:members add\|list\|update\|remove` |
| API keys | `/v1/organizations/api_keys` | `.api_keys` - `list`, `update` | `:api-keys list\|update` |
| Org rate limits | `GET /v1/organizations/rate_limits` | `.rate_limits.list(model=..., group_type=...)` | `:rate-limits list` |
| Workspace rate limits | `GET /v1/organizations/workspaces/{id}/rate_limits` | `.workspaces.rate_limits.list(workspace_id)` | `:workspaces:rate-limits list` |
| Service accounts (*) | `/v1/organizations/service_accounts` | `.service_accounts` - `create`, `list`, `archive` | `:service-accounts create\|list\|archive` |
| Federation issuers (*) | `/v1/organizations/federation_issuers` | `.federation.issuers` - `create`, `list`, `archive` | `:federation:issuers create\|list\|archive` |
| Federation rules (*) | `/v1/organizations/federation_rules` | `.federation.rules` - `create`, `list`, `archive` | `:federation:rules create\|list\|archive` |
| CMEK external keys | `/v1/organizations/external_keys` | `.external_keys` - `create`, `validate` | - |
| Usage and cost analytics (beta) | `/v1/organizations/analytics/usage`, `/v1/organizations/analytics/cost` | `.analytics.usage` - `list`; `.analytics.cost` - `list` | `:analytics:usage list`, `:analytics:cost list` |

(*) OAuth-only: requires an `org:admin` bearer token, not an API key.

Attaching a CMEK external key to a workspace is a workspace update: `client.beta.organization.workspaces.update("<workspace-id>", external_key_id="ekey_...")`.

## Per-Language Naming & Pagination

| Language | Accessor style (list members example) | List behavior |
| --- | --- | --- |
| Python | `client.beta.organization.users.list(limit=10)` | Iterator auto-fetches more pages; `limit` = page size, not total |
| TypeScript | `client.beta.organization.users.list({ limit: 10 })` - camelCase sub-resources: `apiKeys`, `rateLimits`, `serviceAccounts`, `externalKeys` | `for await` auto-pages |
| C# | `client.Beta.Organization.Users.List(new() { Limit = 10 })` | `await foreach (var u in page.Paginate())` auto-pages |
| Go | `client.Beta.Organization.Users.ListAutoPaging(ctx, params)`; org info is `Organization.Get(ctx)` | `.Next()` / `.Current()` auto-pages |
| Java | `client.beta().organization().users().list(params)` with builder params (`UserListParams.builder().limit(10).build()`) | `.autoPager()` auto-pages |
| PHP | `$client->beta->organization->users->list(limit: 10)` | `->pagingEachItem()` auto-pages (0.55.0+); `->getItems()` is one page |
| Ruby | `client.beta.organization.users.list(limit: 10)` | `.auto_paging_each` auto-pages; `.data` is one page |
| Rust | `client.beta().organization().users().list(UserListParams::new().limit(10))`, after `cargo add anthropic --features admin` | `.auto_pager()` auto-pages; `.await` returns one page |
| CLI | `ant beta:organization:users list --limit 10` | On the member, invite, workspace, workspace-member, and API-key lists, `--limit` caps the results (unlike most `ant` list commands, where `--limit` sets the page size and `--max-items` caps - see `shared/anthropic-cli.md`) |
| curl | `GET /v1/organizations/users?limit=10` | One page per request; cursor pagination per the Admin API reference |

The rate-limit lists (`rate_limits`, `workspaces.rate_limits`) are paginated too - page them like the other list endpoints rather than assuming one response holds every entry.
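
Because `limit` is the page size in the SDKs, capping the total is up to the caller. A minimal sketch, with a hypothetical `fake_list` generator standing in for an auto-paging iterator so the number of page fetches is visible:

```python
from itertools import islice
from typing import Iterator, List


def fake_list(limit: int, total: int, fetched: List[int]) -> Iterator[int]:
    """Hypothetical stand-in for an auto-paging list: fetches `limit` items at a time."""
    for start in range(0, total, limit):
        fetched.append(start)  # record one page fetch
        yield from range(start, min(start + limit, total))


all_fetches: List[int] = []
everything = list(fake_list(10, 35, all_fetches))  # 35 items over 4 pages, despite limit=10

capped_fetches: List[int] = []
first_ten = list(islice(fake_list(10, 35, capped_fetches), 10))  # 10 items, 1 page
```

With the SDK, the same cap would be `list(islice(client.beta.organization.users.list(limit=10), 10))`.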

Go param types follow the pattern `anthropic.BetaOrganizationUserListParams` (with `anthropic.Int(10)` for `Limit`); Java params use builders from `com.anthropic.models.beta.organization.*`, such as `UserListParams.builder()`. The Go and Java pagination loops:

```go
users := client.Beta.Organization.Users.ListAutoPaging(ctx, anthropic.BetaOrganizationUserListParams{Limit: anthropic.Int(10)})
for users.Next() {
	user := users.Current()
	_ = user // use the member here; Go rejects unused variables
}
if err := users.Err(); err != nil { /* handle */ }
```

```java
for (var user : client.beta().organization().users().list(params).autoPager()) { /* ... */ }
```

## Examples

Common operations (Python spelling; map to other languages with the table above - every operation follows the same shape in each language):

```python
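import anthropic

client = anthropic.Anthropic()  # reads the credential from the environment (see Authentication)

# Organization info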
org = client.beta.organization.retrieve()

# List members (iterator auto-fetches more pages; limit = page size)
for user in client.beta.organization.users.list(limit=10):
    print(f"{user.id}: {user.email} ({user.role})")

# Change a member's role / remove a member
client.beta.organization.users.update("user_...", role="developer")
client.beta.organization.users.remove("user_...")

# Invite someone
client.beta.organization.invites.create(email="user@example.com", role="developer")

# Create a workspace and add a member to it
ws = client.beta.organization.workspaces.create(name="Production")
client.beta.organization.workspaces.members.add(
    ws.id, user_id="user_...", workspace_role="workspace_developer"
)

# Deactivate / rename an API key
client.beta.organization.api_keys.update("apikey_...", status="inactive", name="New Key Name")

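# Rate limit reports (paginated, so iterate; optional filters: model=..., group_type=...)
for rate_limit in client.beta.organization.rate_limits.list(model="claude-opus-5-6"):
    print(rate_limit)
for rate_limit in client.beta.organization.workspaces.rate_limits.list("wrkspc_..."):
    print(rate_limit)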

# Service accounts + WIF (org:admin OAuth token required)
sa = client.beta.organization.service_accounts.create(name="inference-worker", organization_role="developer")
issuer = client.beta.organization.federation.issuers.create(
    name="github-actions",
    issuer_url="https://token.actions.githubusercontent.com",
    jwks={"type": "discovery"},
)
client.beta.organization.federation.rules.create(
    name="gha-deploy",
    issuer_id=issuer.id,
    # Match claims, not subject_prefix: GitHub writes the subject (sub) in several formats. Values are strings, so
    # quote the IDs (gh api repos/OWNER/REPO --jq '.id, .owner.id'). Keep event_name: outsiders can start some other
    # events on main. Any job started by a push to main matches, so protect main.
    match={"audience": "https://api.anthropic.com",  # the workflow must request this audience
           "claims": {"repository_id": "<repo-id>", "repository_owner_id": "<owner-id>",
                      "ref": "refs/heads/main", "event_name": "push"}},
    target={"type": "service_account", "service_account_id": sa.id},
    workspace_id="wrkspc_...",
    oauth_scope="workspace:developer",
    token_lifetime_seconds=600,
)
# Token exchange needs the service account to be in the rule's workspace.
# Skip this step if that is the Default Workspace: the service account is already in it.
client.beta.organization.service_accounts.workspaces.add(
    sa.id, workspace_id="wrkspc_...", workspace_role="workspace_developer"
)

# CMEK: register, validate, then attach an external key to a workspace
# (on Claude Platform on AWS the client differs and there is no validate step: see Platform Restrictions)
key = client.beta.organization.external_keys.create(
    display_name="prod-key", geo="us",
    provider_config={"type": "aws", "kms_arn": "arn:aws:kms:..."},
)
client.beta.organization.external_keys.validate(key.id)
client.beta.organization.workspaces.update("wrkspc_...", external_key_id=key.id)
```

## Usage and Cost Analytics (beta)

`GET /v1/organizations/analytics/usage` (token and request counts) and `GET /v1/organizations/analytics/cost` (USD) report the organization's history by dimensions such as `model`, `workspace_id`, `api_key_id`, `service_tier`, `product` and `actor`. curl needs `anthropic-beta: analytics-usage-cost-2026-08-24` on every request, and `--globoff` for the `[]` in parameter names. The SDKs and `ant` send the header and fetch further pages for you (in PHP through `pagingEachItem()`, in Ruby through `auto_paging_each`). For the full parameters and the migration tables from the older reports, see the usage and cost analytics page under Live Docs below. Before the first query:

- **Range:** `starting_at` is required, on or after 2026-01-01 and within the last 456 days; a request spans at most 31 days (24 hours with `1m` buckets), so split longer ranges. Both ends round down to a UTC bucket boundary, or to the hour when no bucket width is set. To compare two reads, put both ends on a boundary that neither read rounds away, such as UTC midnight when one read uses `1d` buckets.
- **Rows, not buckets:** `time_bucket_width` (`1m`, `1h`, `1d`) has no default, and setting it requires `ending_at`. Without a bucket width, each combination of `group_by[]` values is one row covering the whole range. Rows are ranked by `order_by`, largest first. With a bucket width, `order_by=time` gives a time series, newest bucket first (`order=asc` for oldest first), and empty buckets have no row.
- **Paging:** `limit` counts rows (default 20, max 1,000); the extra rows that splitting `/cost` by `cost_type` or `token_type` adds don't count toward it. With curl, repeat the request with the same parameters and `page=<next_page>` while `has_more` is true. An HTTP 410, from curl or an SDK iterator, means the cursor expired when the data refreshed: start again from the first page.
- **Grouping:** up to five `group_by[]` dimensions; a dimension you don't group by is `null`. `/cost` can also split by `cost_type` and `token_type` (not counted in the five); the legacy cost report's `description` grouping is gone. Every filter works on both endpoints.
- **An empty result isn't always zero spend:** `data` is empty, with `data_refreshed_at: null`, when no data has landed yet for any part of the range. An unknown ID or a misspelled `models[]` value matches nothing instead of returning an error, and so does a filter on `api_key_id`, `workspace_id` or `service_tier` on Claude Enterprise.
- **Freshness:** data typically lands within 4 hours and can take up to 24 hours. Each response's `data_refreshed_at` marks where complete data ends; for stable results, set `ending_at` at or before one you have already seen. Closed months can still be revised; for billed amounts, use the invoice.
- **Cost fields:** `amount` is the cost after discounts and before credits, and `list_amount` the list price, both decimal strings in cents. Requests under a Priority Tier commitment appear on `/usage` (`service_tier: "priority"`) but add zero token cost on `/cost`; the commitment fee isn't in this data.
- **Credentials:** Console organizations use an Admin API key or `org:admin` OAuth token; Claude Enterprise organizations use a `read:analytics` key. On Claude Platform on AWS, the IAM actions `ListAccountUsage` and `ListAccountCost` authorize the calls, and each request covers only the workspaces in its endpoint's region. On Claude Models on Google Cloud (Anthropic managed), use the organization-level base URL with the `usageAnalytics.list` (`/usage`) and `costAnalytics.list` (`/cost`) permissions.
- **Legacy Admin API reports:** `GET /v1/organizations/usage_report/messages` and `GET /v1/organizations/cost_report` have no date floor: use them for dates before 2026-01-01 or more than 456 days back. Console organizations have both, Claude Models on Google Cloud (Anthropic managed) has only the usage report, and Claude Platform on AWS has neither. Their `limit` counts buckets (`1d`: default 7, max 31; `1h`: default 24, max 168; `1m`: default 60, max 1,440), so follow `next_page` while `has_more` is true. Keep repeated polling to about once a minute; paging through one result can go faster. For today's tokens, use `usage_report/messages` with `bucket_width=1h` or `1m`: it lags by about 30 minutes, and a bucket appears only after it ends (with `1d` it stops at the last UTC midnight). `cost_report` is daily, stops at the last UTC midnight and, unlike `usage_report/messages`, leaves out Priority Tier costs. So today's dollars come only from `/analytics/cost`, up to its `data_refreshed_at`.
- **Legacy Claude Enterprise reports:** `usage_report`, `cost_report`, `user_usage_report` and `user_cost_report` under `/v1/organizations/analytics/` are legacy too. They share the new endpoints' earliest date, 456-day lookback and 4-to-24-hour data delay, so they don't help with same-day or pre-2026 reads.
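
The range and paging rules above can be sketched together for a raw-HTTP `/analytics/cost` read. All function names are hypothetical, and `fetch` is your own function that sends one GET and returns the JSON body.

```python
from datetime import datetime, timedelta
from typing import Callable, Iterator, List, Tuple
from urllib.error import HTTPError

Fetch = Callable[[dict], dict]  # hypothetical: query params in, decoded JSON body out
MAX_SPAN = timedelta(days=31)   # 24 hours instead with 1m buckets


def windows(start: datetime, end: datetime) -> Iterator[Tuple[datetime, datetime]]:
    """Split [start, end) into back-to-back ranges of at most 31 days."""
    while start < end:
        stop = min(start + MAX_SPAN, end)
        yield start, stop
        start = stop


def read_all(fetch: Fetch, params: dict, max_restarts: int = 3) -> List[dict]:
    """Follow next_page; on HTTP 410, drop the partial rows and start from the first page."""
    for _ in range(max_restarts + 1):
        rows, page = [], None
        try:
            while True:
                body = fetch(params if page is None else {**params, "page": page})
                rows.extend(body["data"])
                if not body["has_more"]:
                    return rows
                page = body["next_page"]
        except HTTPError as err:
            if err.code != 410:
                raise
    raise RuntimeError("cursor kept expiring")


def cost_rows(fetch: Fetch, start: datetime, end: datetime) -> List[dict]:
    """Collect the rows over the range. Pass UTC midnights so rounding moves neither end."""
    fmt = "%Y-%m-%dT%H:%M:%SZ"  # inputs already in UTC
    rows = []
    for lo, hi in windows(start, end):
        params = {"starting_at": lo.strftime(fmt), "ending_at": hi.strftime(fmt), "limit": 1000}
        rows.extend(read_all(fetch, params))
    return rows
```

An empty result can still mean that no data has landed, so check `data_refreshed_at` before reporting it.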

## Organization Roles

| Role | Permissions |
| --- | --- |
| `user` | Playground |
| `claude_code_user` | Playground + Claude Code |
| `developer` | Playground + manage API keys |
| `billing` | Playground + manage billing |
| `admin` | All of the above + manage users |

These roles apply to Claude Console organizations. Claude Enterprise organizations have a different set of roles, and the API can assign only `user` and `managed` there. Workspace roles are `workspace_user`, `workspace_developer`, `workspace_admin`, and `workspace_billing`.

## Platform Restrictions

- **Claude Platform on AWS:** only the workspace, CMEK external-key, telemetry destination and usage and cost analytics endpoints work. Requests go through Amazon's gateway, signed with the user's AWS credentials (`shared/claude-platform-on-aws.md`; for destinations, `shared/opentelemetry.md`); Admin API keys and OAuth tokens don't work there. There is no external-key validate endpoint: a key is validated when it's attached to a workspace. Keys can also be registered and attached in the Claude Console. Members, workspace members, invites, API keys, rate-limit reports and the legacy usage and cost reports are unavailable.
- **Claude Models on Google Cloud (Anthropic managed):** most of these endpoints are not offered, and Admin API keys don't work there. The usage and cost analytics endpoints and the legacy usage report (`GET /v1/organizations/usage_report/messages`) go through the organization-level base URL (this platform's docs page in `shared/live-sources.md`) with Google Cloud credentials and `roles/claude.admin`, the only predefined role that grants their permissions. There is no legacy cost report. Register, verify and attach CMEK keys in the Claude Console, and manage workspaces there too.
- **Claude Enterprise (claude.ai orgs):** members and invites, usage and cost analytics, plus Enterprise-only endpoints (groups and group members, read and write; custom-role reads; spend limits; the Claude Enterprise Analytics API), all called with the scoped claude.ai key described at the top of this file. Current SDK releases have them under `client.beta.organization`.

## User Profiles (End-Customer Attribution)

To tag the calls in an existing project, read `shared/user-profiles.md` and follow it instead of this section.

On the Claude API, the `/v1/user_profiles` endpoints don't take an Admin API key. They take a Developer API key or a token with the `workspace:developer` scope, from a person or service account with the developer role or higher.

If the code serves end customers (a platform, a gateway, or resold API access), register each one once and attribute its requests, so a safety enforcement action can apply to that customer instead of the whole organization. A company that is your customer gets one profile, not one for each person there. Set `access_type: "passthrough"` for a customer that buys API access from you; leave it out (the default is `application`) for a customer that uses your product. `POST /v1/user_profiles` returns a `uprof_` ID: store it on your customer record, because the call isn't idempotent.

Send the ID as the `anthropic-user-profile-id` header on every request for that customer. On Amazon Bedrock, send it as a top-level `user_profile_id` body field instead, and only on the models and endpoints that take it: elsewhere it can return a 400. The SDKs and the CLI have a `user_profile_id` argument for this, in each SDK's casing. Requests with no profile aren't attributed to any customer.
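
For a gateway that builds requests without an SDK, a minimal sketch of where the ID goes. `attribute`, the `platform` strings and the `bedrock_takes_id` flag are hypothetical; the caller has to know whether the Bedrock model and endpoint accept the field:

```python
from typing import Optional, Tuple


def attribute(headers: dict, body: dict, profile_id: Optional[str],
              platform: str, bedrock_takes_id: bool = False) -> Tuple[dict, dict]:
    """Hypothetical helper: return copies of headers and body carrying the profile ID."""
    headers, body = dict(headers), dict(body)
    if profile_id is None:
        return headers, body  # unattributed request
    if platform == "bedrock":  # hypothetical platform label
        if bedrock_takes_id:  # sending it elsewhere on Bedrock can return a 400
            body["user_profile_id"] = profile_id
    else:
        headers["anthropic-user-profile-id"] = profile_id
    return headers, body
```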

Amazon Bedrock, Vertex AI and Microsoft Foundry don't have these endpoints. Create the profiles in a Claude API organization (for Bedrock and Vertex AI, an organization on Claude Platform on AWS also works). Before you send an ID, link your AWS account, your Google Cloud project or the organization that holds your Foundry resource to the organization that holds the profiles (on Foundry, this works only for deployments hosted on Anthropic). On Bedrock and Vertex AI, a successful response doesn't confirm that the ID matches a profile. Steps, and which Bedrock models and endpoints take the ID: `https://platform.claude.com/docs/en/manage-claude/user-profiles/platforms.md`.

```python
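import anthropic

client = anthropic.Anthropic()  # Developer API key or workspace:developer token, not an Admin API key

profile = client.user_profiles.create(  # TypeScript: client.userProfiles.create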
    name="Example Corp",
    access_type="passthrough",
    external_user_details={"reference_id": "cust-123"},
)
message = client.messages.create(
    model="claude-opus-5-6",
    max_tokens=16000,
    messages=[{"role": "user", "content": "Hello"}],
    user_profile_id=profile.id,
)
```
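
Because creation isn't idempotent, look for a stored ID before calling it. A minimal sketch, assuming a hypothetical SQLite `customers` table with a nullable `profile_id` column; `profile_id_for` and `create_profile` are hypothetical names too:

```python
import sqlite3
from typing import Callable


def profile_id_for(db: sqlite3.Connection, customer_id: str,
                   create_profile: Callable[[str], str]) -> str:
    """Hypothetical helper: return the stored uprof_ ID, creating the profile only if none is stored."""
    row = db.execute("SELECT profile_id FROM customers WHERE id = ?", (customer_id,)).fetchone()
    if row is None:
        raise KeyError(customer_id)
    if row[0] is not None:
        return row[0]  # already registered: a second create would make a duplicate profile
    profile_id = create_profile(customer_id)
    with db:  # commit right away so later calls find the ID
        db.execute("UPDATE customers SET profile_id = ? WHERE id = ?", (profile_id, customer_id))
    return profile_id


# Hypothetical schema: one row per customer company
db = sqlite3.connect(":memory:")
db.execute("CREATE TABLE customers (id TEXT PRIMARY KEY, profile_id TEXT)")
db.execute("INSERT INTO customers (id) VALUES ('cust-123')")
```

`create_profile` would wrap `client.user_profiles.create(...)` and return `profile.id`. Two workers can still race between the read and the write, so hold a per-customer lock or create the profile once at onboarding.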

Full guide: `https://platform.claude.com/docs/en/manage-claude/user-profiles/attribute-requests.md`

---

## Live Docs

| Topic | URL |
| --- | --- |
| Admin API guide | `https://platform.claude.com/docs/en/manage-claude/admin-api.md` |
| Admin API reference | `https://platform.claude.com/docs/en/api/admin.md` |
| Workspaces | `https://platform.claude.com/docs/en/manage-claude/workspaces.md` |
| Rate limits API | `https://platform.claude.com/docs/en/manage-claude/rate-limits-api.md` |
| WIF admin | `https://platform.claude.com/docs/en/manage-claude/wif-admin-api.md` |
| Usage and cost analytics | `https://platform.claude.com/docs/en/manage-claude/usage-cost-analytics-api.md` |
| Legacy usage & cost reports (curl-only) | `https://platform.claude.com/docs/en/manage-claude/usage-cost-api.md` |
