# Agent Design Patterns

This file covers decision heuristics for building agents on the Claude API: which primitives to reach for, how to design your tool surface, and how to manage context and cost over long runs. For per-tool mechanics and code examples, see `tool-use-concepts.md` and the language-specific folders.

---

## Model Parameters

| Parameter | When to use it | What to expect |
| --- | --- | --- |
| **Adaptive thinking** (`thinking: {type: "adaptive"}`) | When you want Claude to control when and how much to think. | Claude determines thinking depth per request and automatically interleaves thinking between tool calls. No token budget to tune. |
| **Effort** (`output_config: {effort: ...}`) | When you want to trade thoroughness against token efficiency. | Lower effort -> fewer, more consolidated tool calls, less preamble, terser confirmations. `medium` is often a good balance between the two. Use `max` when correctness matters more than cost. |

See `SKILL.md` §Thinking & Effort for model support and parameter details.
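
A minimal sketch of how the two parameters might sit together in one request. The `thinking` and `output_config` shapes come from the table above; the `build_request` helper, the `correctness_critical` flag, the `max_tokens` value, and the model placeholder are illustrative assumptions.

```python
def build_request(model: str, task: str, correctness_critical: bool = False) -> dict:
    """Hypothetical helper: assemble request parameters for one agent turn."""
    return {
        "model": model,
        "max_tokens": 16000,  # assumption: size this for your workload
        # Claude picks the thinking depth; there is no token budget to tune.
        "thinking": {"type": "adaptive"},
        # Default to the balanced setting; pay for `max` only when it matters.
        "output_config": {"effort": "max" if correctness_critical else "medium"},
        "messages": [{"role": "user", "content": task}],
    }


# "<model-id>" is a placeholder for a model that supports both parameters.
routine = build_request("<model-id>", "Summarize the open TODOs.")
careful = build_request("<model-id>", "Review this migration.", correctness_critical=True)
```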

---

## Designing Your Tool Surface

### Bash vs. dedicated tools

Claude doesn't know your application's security boundary, approval policy, or UX surface. Claude emits tool calls; your harness handles them. The shape of those tool calls determines what the harness can do.

A **bash tool** gives Claude broad programmatic leverage - it can perform almost any action. But it gives the harness only an opaque command string, the same shape for every action. Promoting an action to a **dedicated tool** gives the harness an action-specific hook with typed arguments it can intercept, gate, render, or audit.
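
To make the difference concrete, here is a sketch of a dedicated tool definition and a harness-side gate that reads its typed arguments. The `send_email` fields (`to`, `subject`, `body`) and the `confirmation_prompt` helper are hypothetical; only the `name` / `description` / `input_schema` layout is the standard tool-definition shape.

```python
from typing import Optional

# Hypothetical dedicated tool: the harness knows exactly what each call does.
SEND_EMAIL_TOOL = {
    "name": "send_email",
    "description": "Send an email on the user's behalf.",
    "input_schema": {
        "type": "object",
        "properties": {
            "to": {"type": "string"},
            "subject": {"type": "string"},
            "body": {"type": "string"},
        },
        "required": ["to", "subject", "body"],
    },
}


def confirmation_prompt(name: str, tool_input: dict) -> Optional[str]:
    """Return the question to show the user, or None if this gate has nothing to check."""
    if name == "send_email":
        # Typed arguments let the harness describe the action precisely.
        return f"Send '{tool_input['subject']}' to {tool_input['to']}?"
    # A bash call is one opaque string, so a name-based gate cannot see its intent.
    return None


typed = confirmation_prompt("send_email", {"to": "a@example.com", "subject": "Hi", "body": "..."})
opaque = confirmation_prompt("bash", {"command": "curl -X POST https://example.com/send"})
```

The bash call may have the same side effect as the email, yet it passes this gate unnoticed; the alternatives are to gate every bash call or to parse shell strings heuristically.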

**When to promote an action to a dedicated tool:**

- **Security boundary.** Actions that require gating are natural candidates. Reversibility is a useful criterion: hard-to-reverse actions (external API calls, sending messages, deleting data) can be gated behind user confirmation. A `send_email` tool is easy to gate; `bash -c "curl -X POST ..."` is not.
- **Staleness checks.** A dedicated `edit` tool can reject writes if the file changed since Claude last read it. The harness can't enforce that invariant on writes made through bash.
- **Rendering.** Some actions benefit from custom UI. Claude Code promotes question-asking to a tool so it can render as a modal, present options, and block the agent loop until answered.
- **Scheduling.** Read-only tools like `glob` and `grep` can be marked parallel-safe. When the same actions run through bash, the harness can't reliably tell a parallel-safe `grep` from a parallel-unsafe `git push`, so it must serialize every call.
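
One way to implement the staleness check is to record a content hash on every read and compare it before every write. This is a sketch under that assumption; `FileTools`, `StaleFileError`, and the unique-match replace rule are hypothetical, not the reference text editor implementation.

```python
import hashlib
from pathlib import Path


class StaleFileError(Exception):
    """Raised when a file changed (or was never read) before an edit."""


class FileTools:
    """Hypothetical read/edit tool pair that shares staleness state."""

    def __init__(self) -> None:
        self._seen: dict = {}  # resolved path -> hash of the content Claude last saw

    @staticmethod
    def _digest(data: bytes) -> str:
        return hashlib.sha256(data).hexdigest()

    def read(self, path: str) -> str:
        resolved = Path(path).resolve()
        data = resolved.read_bytes()
        self._seen[resolved] = self._digest(data)
        return data.decode("utf-8")

    def edit(self, path: str, old: str, new: str) -> None:
        resolved = Path(path).resolve()
        data = resolved.read_bytes()
        # Reject the write if the file differs from what Claude last read.
        if self._seen.get(resolved) != self._digest(data):
            raise StaleFileError(f"{path} changed since last read; read it again")
        text = data.decode("utf-8")
        if text.count(old) != 1:
            raise ValueError("`old` must match exactly once")
        updated = text.replace(old, new).encode("utf-8")
        resolved.write_bytes(updated)
        # Claude knows the result of its own edit, so follow-up edits are allowed.
        self._seen[resolved] = self._digest(updated)
```

Returning the `StaleFileError` message as an error tool result tells Claude to re-read before retrying. The check and the write are not atomic here, so a concurrent writer could still slip in between them.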

**Rule of thumb:** Start with bash for breadth. Promote to dedicated tools when you need to gate, render, audit, or parallelize the action.
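
For the parallelize case, a harness might group consecutive parallel-safe calls into a batch and run everything else alone. A minimal sketch, assuming each call is a dict with a `name` key; `PARALLEL_SAFE`, `plan_batches`, `run_calls`, and the `execute` callback are hypothetical names.

```python
from concurrent.futures import ThreadPoolExecutor
from typing import Callable

# Assumption: only read-only dedicated tools are marked safe; bash never is.
PARALLEL_SAFE = {"glob", "grep"}


def plan_batches(calls: list) -> list:
    """Group consecutive parallel-safe calls; every other call gets its own batch."""
    batches: list = []
    for call in calls:
        safe = call["name"] in PARALLEL_SAFE
        if safe and batches and batches[-1][0]["name"] in PARALLEL_SAFE:
            batches[-1].append(call)
        else:
            batches.append([call])
    return batches


def run_calls(calls: list, execute: Callable[[dict], str]) -> list:
    """Run batches in order; calls inside a batch run concurrently."""
    results: list = []
    with ThreadPoolExecutor() as pool:
        for batch in plan_batches(calls):
            # extend() drains the batch before the next one starts; order is preserved.
            results.extend(pool.map(execute, batch))
    return results
```

Batching only consecutive calls keeps reads on the correct side of any write: a `grep` issued after a `bash` call still runs after it.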

---

## Anthropic-Provided Tools

| Tool | Side | When to use it | What to expect |
| --- | --- | --- | --- |
| **Bash** | Client | Claude needs to execute shell commands. | Claude emits commands; your harness executes them. Reference implementation provided. |
| **Text editor** | Client | Claude needs to read or edit files. | Claude views, creates, and edits files via your implementation. Reference implementation provided. |
| **Computer use** | Client or Server | Claude needs to interact with GUIs, web apps, or visual interfaces. | Claude takes screenshots and issues mouse/keyboard commands. Can be self-hosted (you run the environment) or Anthropic-hosted. |
| **Code execution** | Server | Claude needs to run code in a sandbox you don't want to manage. | Anthropic-hosted container with built-in file and bash sub-tools. No client-side execution. |
| **Web search / fetch** | Server | Claude needs information past its training cutoff (news, current events, recent docs) or the content of a specific URL. | Claude issues a query or URL; Anthropic executes it and returns results with citations. |
| **Memory** | Client | Claude needs to save context across sessions. | Claude reads/writes a `/memories` directory. You implement the storage backend. |

**Client-side** tools are defined by Anthropic (name, schema, Claude's usage pattern) but executed by your harness. Anthropic provides reference implementations. **Server-side** tools run entirely on Anthropic infrastructure - declare them in `tools` and the API executes the calls, so your harness has nothing to run.
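
The split shows up in the harness loop: it answers `tool_use` blocks with `tool_result` blocks and leaves server-executed blocks alone. A sketch, assuming response content is available as plain dicts; `build_tool_results`, the `handlers` map, and the sample IDs are hypothetical.

```python
from typing import Optional


def build_tool_results(content: list, handlers: dict) -> Optional[dict]:
    """Execute client-side calls and return the user turn carrying their results."""
    results = []
    for block in content:
        # Text and server-side blocks (e.g. server_tool_use) need no action here.
        if block["type"] != "tool_use":
            continue
        result = {"type": "tool_result", "tool_use_id": block["id"]}
        try:
            result["content"] = handlers[block["name"]](block["input"])
        except Exception as exc:  # report failures so Claude can recover
            result["content"] = f"{type(exc).__name__}: {exc}"
            result["is_error"] = True
        results.append(result)
    return {"role": "user", "content": results} if results else None


# Hypothetical response content mixing a server-side and a client-side call.
content = [
    {"type": "server_tool_use", "id": "srvtoolu_1", "name": "web_search", "input": {"query": "x"}},
    {"type": "tool_use", "id": "toolu_1", "name": "bash", "input": {"command": "echo hi"}},
]
# Stub handler; a real harness would run the command in its own sandbox.
turn = build_tool_results(content, {"bash": lambda args: f"ran: {args['command']}"})
```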

---

## Composing Tool Calls: Programmatic Tool Calling

With standard tool use, each tool call is a round trip: Claude calls the tool, the result lands in Claude's context, Claude reasons about it, then calls the next tool. Three sequential actions (read profile -> look up orders -> check inventory) mean three round trips. Each adds latency and tokens, and most of the intermediate data is never needed again.
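
The token cost compounds because each result stays in the conversation and is resent on every later request. A rough estimate, assuming no caching and ignoring Claude's own output tokens; the `total_input_tokens` helper and all token counts are made up for illustration.

```python
def total_input_tokens(prefix: int, result_sizes: list) -> int:
    """Sum input tokens over the initial request plus one request per tool result."""
    context = prefix
    total = context  # first request: system prompt, tools, and user message
    for size in result_sizes:
        context += size   # the result joins the context...
        total += context  # ...and the whole context is sent again
    return total


# Illustrative sizes: profile, order history, inventory.
print(total_input_tokens(2000, [500, 8000, 3000]))  # prints 28500
```

Early results are the most expensive: with `n` calls, the `i`-th result (counting from 1) is sent `n + 1 - i` times.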

**Programmatic tool calling (PTC)** lets Claude compose those calls into a script instead. The script runs in the code execution container. When the script calls a tool, the container pauses, the call is executed (client-side or server-side), and the result returns to the running code - not to Claude's context. The script processes it with normal control flow (loops, filters, branches). Only the script's final output returns to Claude.

| When to use it | What to expect |
| --- | --- |
| Many sequential tool calls, or large intermediate results you want filtered before they hit the context window. | Claude writes code that invokes tools as functions. Runs in the code execution container. Token cost scales with final output, not intermediate results. |
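
The kind of script Claude might write for the profile -> orders -> inventory chain could look like the sketch below. It assumes tools are exposed to the script as async functions; `get_profile`, `list_orders`, `check_inventory`, and their data are hypothetical stubs standing in for real tool calls.

```python
import asyncio


# Hypothetical stubs. Under PTC, each call would pause the container instead.
async def get_profile(user_id: str) -> dict:
    return {"id": user_id, "name": "Ada"}


async def list_orders(user_id: str) -> list:
    return [
        {"sku": "A1", "qty": 2, "status": "pending"},
        {"sku": "B2", "qty": 5, "status": "pending"},
        {"sku": "C3", "qty": 1, "status": "shipped"},
    ]


async def check_inventory(sku: str) -> int:
    return {"A1": 10, "B2": 3}.get(sku, 0)


async def summarize(user_id: str) -> str:
    profile = await get_profile(user_id)
    orders = await list_orders(profile["id"])
    # Filter in code: shipped orders never reach Claude's context.
    pending = [o for o in orders if o["status"] == "pending"]
    stock = [await check_inventory(o["sku"]) for o in pending]
    short = [o["sku"] for o, available in zip(pending, stock) if available < o["qty"]]
    return f"{len(pending)} pending; short on stock: {', '.join(short) or 'none'}"


# Only this printed line would return to Claude.
print(asyncio.run(summarize("u_1")))  # prints "2 pending; short on stock: B2"
```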

---

## Scaling the Tool and Instruction Set

| Feature | When to use it | What to expect |
| --- | --- | --- |
| **Tool search** | Many tools are available but only a few are relevant per request, and you don't want every schema in context upfront. | Claude searches the tool set and loads only the relevant schemas. Tool definitions are appended, not swapped, which preserves the cache (see Caching for Agents below). |
| **Skills** | Task-specific instructions Claude should load only when relevant. | Each skill is a folder with a `SKILL.md`. The skill's description sits in context by default; Claude reads the full file when the task calls for it. |

Both patterns keep the fixed context small and load detail on demand.
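
A client-side sketch of the load-on-demand idea for skills: only one line per skill goes into the fixed context, and the full file is read when asked for. It assumes each `SKILL.md` has a single-line `description:` field; the naive line scan and all three helper names are hypothetical simplifications.

```python
from pathlib import Path


def skill_index(root: str) -> dict:
    """Map each skill folder name to its one-line description."""
    index = {}
    # Sorting keeps the rendered index byte-stable across runs (cache-friendly).
    for path in sorted(Path(root).glob("*/SKILL.md")):
        for line in path.read_text(encoding="utf-8").splitlines():
            if line.startswith("description:"):  # assumption: single-line field
                index[path.parent.name] = line.split(":", 1)[1].strip()
                break
    return index


def render_index(index: dict) -> str:
    """Produce the small text that always sits in context."""
    return "\n".join(f"- {name}: {desc}" for name, desc in index.items())


def load_skill(root: str, name: str) -> str:
    """Read the full instructions, only for skills listed in the index."""
    if name not in skill_index(root):
        raise KeyError(f"unknown skill: {name}")
    return (Path(root) / name / "SKILL.md").read_text(encoding="utf-8")
```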

---

## Long-Running Agents: Managing Context

| Pattern | When to use it | What to expect |
| --- | --- | --- |
| **Context editing** | Context grows stale over many turns (old tool results, completed thinking). | Tool results and thinking blocks are cleared based on configurable thresholds. Keeps the transcript lean without summarizing. |
| **Compaction** | The conversation is likely to reach or exceed the context window limit. | Earlier context is summarized server-side into a compaction block. See `SKILL.md` §Compaction for the critical `response.content` handling. |
| **Memory** | State must persist across sessions (not just within one conversation). | Claude reads/writes files in a memory directory. Survives process restarts. |

**Choosing between them:** Context editing and compaction operate within a session - editing prunes stale turns, compaction summarizes when you're near the limit. Memory is for cross-session persistence. Many long-running agents use all three.
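
To show what "prune without summarizing" means, here is a client-side approximation of clearing old tool results. It is a stand-in for the idea, not the API's context editing feature; `clear_old_tool_results`, the `trigger` and `keep_last` thresholds, and the placeholder text are all assumptions.

```python
import copy

CLEARED = "[tool result cleared]"  # hypothetical placeholder text


def clear_old_tool_results(messages: list, trigger: int = 10, keep_last: int = 3) -> list:
    """Once there are more than `trigger` results, blank all but the newest `keep_last`."""
    edited = copy.deepcopy(messages)  # leave the caller's transcript untouched
    results = [
        block
        for message in edited
        if isinstance(message["content"], list)
        for block in message["content"]
        if block.get("type") == "tool_result"
    ]
    if len(results) <= trigger:
        return edited
    for block in results[: max(len(results) - keep_last, 0)]:
        # Keep the block itself so each tool_use still has its matching result.
        block["content"] = CLEARED
    return edited
```

Clearing rewrites earlier turns, so the cached prefix ends at the first changed block; a threshold lets you clear in occasional large steps instead of on every turn.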

---

## Caching for Agents

**Read `prompt-caching.md` first.** It covers the prefix-match invariant, breakpoint placement, the silent-invalidator audit, and why changing tools or models mid-session breaks the cache. This section covers only the agent-specific workarounds for those constraints.

| Constraint (from `prompt-caching.md`) | Agent-specific workaround |
| --- | --- |
| Editing the system prompt mid-session invalidates the cache. | Append a `{"role": "system", ...}` message to `messages[]` instead (no beta header; on supporting models - see `prompt-caching.md` § Mid-conversation system messages). The cached prefix stays intact, and the model treats it as an operator-authority instruction rather than user text. On models that don't support it, fall back to a `<system-reminder>` text block in the user turn. |
| Switching models mid-session invalidates the cache. | Spawn a **subagent** with the cheaper model for the sub-task; keep the main loop on one model. On Managed Agents that is a `multiagent` roster entry - see `managed-agents-multiagent.md`. |
| Adding/removing tools mid-session invalidates the cache. | Use **tool search** for dynamic discovery - it appends tool schemas rather than swapping them, so the existing prefix is preserved. |
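
A sketch of the first workaround, with its fallback. Both branches only append, so the history already sent stays byte-identical. The `add_turn` helper and `supports_system_messages` flag are hypothetical, and placing the system message right after the new user turn is an assumption; check `prompt-caching.md` for the placement rules.

```python
def add_turn(history: list, user_text: str, instruction: str,
             supports_system_messages: bool) -> list:
    """Return a new message list with the user turn and a mid-session instruction."""
    if supports_system_messages:
        # Assumption: the system message directly follows the new user turn.
        return history + [
            {"role": "user", "content": user_text},
            {"role": "system", "content": instruction},
        ]
    # Fallback: carry the instruction as a text block in the new user turn.
    reminder = f"<system-reminder>{instruction}</system-reminder>"
    return history + [{
        "role": "user",
        "content": [
            {"type": "text", "text": reminder},
            {"type": "text", "text": user_text},
        ],
    }]


history = [
    {"role": "user", "content": "Plan the refactor."},
    {"role": "assistant", "content": "Here is a plan."},
]
native = add_turn(history, "Go ahead.", "Do not touch the tests folder.", True)
fallback = add_turn(history, "Go ahead.", "Do not touch the tests folder.", False)
```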

For multi-turn breakpoint placement, use the combination in `prompt-caching.md` § Automatic vs explicit breakpoints: one explicit breakpoint on the static system prefix plus top-level automatic caching for the conversation tail (where automatic caching is available).
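
That combination might look like the request body below. The `cached_request` helper and `max_tokens` value are hypothetical, and enabling automatic caching through a top-level `cache_control` field is an assumption to confirm against `prompt-caching.md` for your platform.

```python
def cached_request(model: str, system_prompt: str, tools: list, messages: list) -> dict:
    """Hypothetical helper: explicit breakpoint on the prefix, automatic caching on the tail."""
    return {
        "model": model,
        "max_tokens": 16000,  # assumption: size this for your workload
        "tools": tools,  # keep contents and order fixed for the whole session
        "system": [{
            "type": "text",
            "text": system_prompt,  # static: no timestamps or per-request values
            "cache_control": {"type": "ephemeral"},  # explicit breakpoint
        }],
        # Assumption: this top-level field turns on automatic caching for the tail.
        "cache_control": {"type": "ephemeral"},
        "messages": messages,
    }


request = cached_request("<model-id>", "You are a coding agent.", [],
                         [{"role": "user", "content": "List the failing tests."}])
```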

---

For live documentation on any of these features, see `live-sources.md`.
