# Anthropic CLI (`ant`)

The `ant` CLI exposes every Claude API resource as a shell subcommand. Compared to `curl`: request bodies are built from typed flags or YAML on stdin instead of hand-written JSON, `@path` inlines file contents into stdin bodies and structured flag values, `--transform` extracts fields with a GJSON path (no `jq`), list endpoints auto-paginate (cap total results with `--max-items N`; `--limit` only sets the server page size), and the `beta:` prefix auto-sets the right `anthropic-beta` header.

## When to use the CLI vs the SDK

**CLI for the control plane, SDK for the data plane.** Agents and environments are relatively static resources you define, configure, and debug with `ant` - keep them as files in your repo, sync them with `ant apply` (by hand or from CI), inspect from a terminal. Sessions are dynamic and driven by your application through the SDK - create per task, stream events, react to tool calls, integrate into your product. Both hit the same API; the split is about where the call lives, not what's possible.

| | Control plane -> `ant` | Data plane -> SDK |
|---|---|---|
| Resources | agents, environments, skills, vaults, files | sessions, events |
| Cadence | Once per deploy / ad-hoc | Every task / every turn |
| Lives in | `agents/`, `environments/`, `claude-lock.json` in your repo + CI + terminal | Application code |
| Typical calls | `ant apply`, `list`, `retrieve`, `archive`, `--debug` | `sessions.create()`, `events.stream()`, `events.send()` |

## Install and auth

```sh
# Linux, WSL and macOS - latest release, no sudo. Run it again to upgrade; end with `sh -s X.Y.Z` to pin a version
curl -fsSL https://platform.claude.com/install/ant.sh | sh

# macOS with Homebrew
brew install anthropics/tap/ant

# Or from source (Go 1.26.11+)
go install github.com/anthropics/anthropic-cli/v2/cmd/ant@latest
```

**Auth** - the CLI resolves credentials in this order (first match wins):

1. `ANTHROPIC_API_KEY` or `--api-key-stdin`
2. `ANTHROPIC_AUTH_TOKEN` or `--auth-token-stdin`
3. The profile named by `--profile` or `ANTHROPIC_PROFILE`
4. Workload Identity Federation env vars
5. The Claude Models on Google Cloud (Anthropic managed) settings (below)
6. The Claude Platform on AWS settings (below)
7. `ANTHROPIC_FOUNDRY_API_KEY`, `ANTHROPIC_FOUNDRY_AUTH_TOKEN` or `--foundry-resource` for Microsoft Foundry (`ant` 2.6.0 or later; `ANTHROPIC_FOUNDRY_RESOURCE` alone doesn't select it)
8. `ANTHROPIC_BEDROCK_REGION` or `--bedrock-region` for Amazon Bedrock (`ant` 2.15.0 or later)
9. The active or default profile on disk

Override the host with `ANTHROPIC_BASE_URL` or `--base-url`. From `ant` 2.17.0, `--profile <name>` makes a request ignore `ANTHROPIC_API_KEY`, `ANTHROPIC_AUTH_TOKEN` and `ANTHROPIC_BASE_URL`, and fail if that profile doesn't exist or isn't logged in (unless `--api-key-stdin` or `--auth-token-stdin` passes a credential). With `ANTHROPIC_PROFILE`, those three variables still win. `ant beta:worker` ignores `--profile`. Current SDKs follow the same order without `ant`'s platform steps; Python before 2.0, TypeScript before 1.0 and PHP before 1.0 try the active profile before federation (TypeScript also tries a `default` profile at that point).

- **API key**: set `ANTHROPIC_API_KEY` in the environment.
- **OAuth profile** (no static key to manage): `ant auth login` opens a browser, exchanges the authorization for a short-lived token, and stores a profile under `$ANTHROPIC_CONFIG_DIR` (default `~/.config/anthropic/` on Linux/macOS, `%APPDATA%\Anthropic` on Windows - `configs/<profile>.json` for settings, `credentials/<profile>.json` for tokens). On a remote host without a browser, `ant auth login --no-browser` prints the authorize URL and accepts the code back in the terminal.
  - Subsequent `ant` (and SDK) calls pick the profile up automatically - a bare `Anthropic()` client works after login, but scripts that read `ANTHROPIC_API_KEY` directly do not. Claude Code and the Claude Agent SDK honor the same profile resolution, unless `CLAUDE_CONFIG_DIR` is set and that directory has a profile of its own (named `claude-code-` plus eight characters).
  - `ant auth status` shows which credential source and profile won (it reports status only - don't script against its exit code as a health check).
  - `env -u ANTHROPIC_BASE_URL ant auth logout` deletes the active profile's tokens (`--all` deletes every profile). From `ant` 2.9.0 it also revokes them, at the profile's saved `base_url` or else at `ANTHROPIC_BASE_URL`, so without `env -u` a proxy or gateway named there gets the tokens. PowerShell has no `env`: run `$env:ANTHROPIC_BASE_URL = $null; ant auth logout` in a new window, since the assignment clears the variable for that whole window.
  - With Claude Code's Bash sandbox on, a sandboxed call can't save a renewed token, and the user may then have to sign in again: once the `expires` time in `ant auth status` has passed, have the user type `! ant models list` first (`!` runs it outside the sandbox).
- **Non-interactive workloads** (CI, servers, containers): interactive login is for development on your own machine - use Workload Identity Federation instead (see the authentication docs via `shared/live-sources.md`).
- **Claude Platform on AWS** (needs `ant` 1.42.0 or later; `ant apply` needs the newer version given in its section below): set `AWS_REGION` and `ANTHROPIC_AWS_WORKSPACE_ID`, or pass `--aws-region` and `--aws-workspace-id`. Every command, `ant apply` included, then goes to the AWS gateway, SigV4-signed with whatever the AWS default credential chain finds (`AWS_PROFILE`, SSO, environment keys, a role). To use an API key generated in the AWS Console instead, set `ANTHROPIC_AWS_API_KEY` or pipe it to `--aws-api-key-stdin`. The workspace ID, `--aws-region` or an AWS API key selects AWS; `AWS_REGION` alone doesn't. `ant auth login` doesn't apply there. Several settings outrank these, so unset `ANTHROPIC_API_KEY`, `ANTHROPIC_AUTH_TOKEN` and `ANTHROPIC_PROFILE`, leave out `--profile`, and leave the federation variables, `ANTHROPIC_GOOGLE_CLOUD_PROJECT`, `ANTHROPIC_GOOGLE_CLOUD_WORKSPACE_ID` and `ANTHROPIC_GOOGLE_CLOUD_LOCATION` unset. Then confirm with `ant auth status` that AWS is the active credential. `--base-url` and `ANTHROPIC_BASE_URL` aren't used (`--aws-base-url` or `ANTHROPIC_AWS_BASE_URL` overrides the gateway URL), and `ant beta:worker` doesn't read these settings. Platform details: `shared/claude-platform-on-aws.md`.
- **Claude Models on Google Cloud (Anthropic managed)**: set `ANTHROPIC_GOOGLE_CLOUD_PROJECT` and `ANTHROPIC_GOOGLE_CLOUD_WORKSPACE_ID`, or pass `--google-cloud-project` and `--google-cloud-workspace-id`. `ant auth login` doesn't apply there, and other credentials can outrank these settings: follow `shared/google-cloud-anthropic-managed.md` -> `ant` CLI.
- **An SDK doesn't find the login, or finds an older one:** on Linux and macOS with `XDG_CONFIG_HOME` set, `ant` uses `$XDG_CONFIG_HOME/anthropic`, but the Python, Java, Ruby and PHP SDKs read `~/.config/anthropic/`. On Windows, the PHP SDK before 1.11.0 also reads a different folder from `ant`. A miss shows up as a 401 or a credential error. Have the user set `ANTHROPIC_CONFIG_DIR` to the `Config dir` in `ant auth status`.
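
For Claude Platform on AWS, the variables that outrank the AWS settings can be dropped per command instead of in your shell. A minimal sketch: `ant_aws` is a hypothetical wrapper, and it assumes no federation variables are set, since it doesn't clear those.

```sh
# Hypothetical wrapper. Usage: ant_aws <region> <workspace-id> <ant arguments...>
# The ( ) body is a subshell, so its variables don't leak into the caller.
ant_aws() (
  region=$1
  workspace=$2
  shift 2
  # Remove the variables that outrank AWS, for this one command.
  # Assumption: no federation variables are set (they outrank AWS too).
  env -u ANTHROPIC_API_KEY -u ANTHROPIC_AUTH_TOKEN -u ANTHROPIC_PROFILE \
      -u ANTHROPIC_GOOGLE_CLOUD_PROJECT -u ANTHROPIC_GOOGLE_CLOUD_WORKSPACE_ID \
      -u ANTHROPIC_GOOGLE_CLOUD_LOCATION \
      AWS_REGION="$region" ANTHROPIC_AWS_WORKSPACE_ID="$workspace" \
      ant "$@"
)
```

Run `ant_aws <region> <workspace-id> auth status` first to confirm that AWS is the active credential.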

> **The #1 auth trap:** a stale exported `ANTHROPIC_API_KEY` or `ANTHROPIC_AUTH_TOKEN` overrides every profile (from `ant` 2.17.0, all but one passed with `--profile`). `ant` says so in a note on stderr, and `ant auth status` shows which source won. To use the profile, **unset** the variable (per-command: `env -u ANTHROPIC_API_KEY -u ANTHROPIC_AUTH_TOKEN ant ...`) - an empty `ANTHROPIC_API_KEY=""` still wins its precedence slot and authenticates with an empty key.
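
A plain `[ -n "$ANTHROPIC_API_KEY" ]` check misses the empty-key case. A minimal sketch that tests for "set" rather than "non-empty" and then runs `ant` without either variable; `shadowing_vars` and `ant_profile` are hypothetical helper names.

```sh
# Hypothetical helper: print each variable that can override a profile.
shadowing_vars() {
  # ${VAR+set} expands to "set" whenever VAR exists, even with an empty value.
  if [ -n "${ANTHROPIC_API_KEY+set}" ]; then echo ANTHROPIC_API_KEY; fi
  if [ -n "${ANTHROPIC_AUTH_TOKEN+set}" ]; then echo ANTHROPIC_AUTH_TOKEN; fi
}

# Hypothetical wrapper: run ant with both variables removed for this command only.
ant_profile() {
  env -u ANTHROPIC_API_KEY -u ANTHROPIC_AUTH_TOKEN ant "$@"
}
```

If `shadowing_vars` prints anything, compare `ant auth status` with `ant_profile auth status` to see which credential each one picks.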

**Named profiles** - an interactive-login token is bound to one organization and at most one workspace, and the API only shows resources belonging to that workspace. If an agent, session, or file you created "disappears", the usual cause is a token scoped to a different workspace than the one that created it (`ant auth status` shows the active workspace). Multi-workspace work means one profile per workspace:

```sh
ant auth login --profile <name>                  # creates the profile if it doesn't exist; org/workspace picker in browser
ant auth login --profile <name> --workspace-id wrkspc_01...   # bind directly, skip the picker
ant profile activate <name>                      # switch the default profile
ant --profile <name> models list                 # one-off; or: ANTHROPIC_PROFILE=<name> ant models list
ant profile list                                 # inspect
ant profile set workspace_id wrkspc_01... --profile <name>    # edit config keys (workspace_id, base_url, organization_id, ...)
```

`ant profile set` edits an existing profile's config - it never creates one, and it does **not** rebind already-issued credentials; run `ant auth login` again under that profile to mint a token for the new target.

In current SDKs, pointing `ANTHROPIC_PROFILE` at a profile that doesn't exist is an error, not a fall-through (TypeScript before 1.0 and PHP before 1.0 skip it). From 2.17.0 it is an error in `ant` too, unless `ANTHROPIC_API_KEY` or `ANTHROPIC_AUTH_TOKEN` is set. Earlier versions of `ant` skip the profile with no note and don't try the active one, so with no key, token, federation or platform settings the request goes out with no credential.

When a federation rule needs a workspace ID and you use `ant`, set `workspace_id` in a federation profile and set `ANTHROPIC_PROFILE` to its name: without a profile, `ant` doesn't pass `ANTHROPIC_WORKSPACE_ID` into the exchange.

Refresh tokens eventually hard-expire (they don't slide with use) - when a previously working profile starts failing auth, re-run `ant auth login` before debugging anything else (on the Ruby gem, first see `ruby/claude-api/README.md`).
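
Moving an existing profile to another workspace takes both steps, the config edit and a new login. A minimal sketch, with `rebind_workspace` as a hypothetical helper and an existing profile assumed:

```sh
# Hypothetical helper. Usage: rebind_workspace <profile> <workspace-id>
rebind_workspace() {
  # Edit the config. Assumption: the profile already exists.
  ant profile set workspace_id "$2" --profile "$1" || return 1
  # The old token is still bound to the old workspace, so mint a new one.
  ant auth login --profile "$1" || return 1
  # Show the result for a person to read; its exit code is not a health check.
  ant auth status || true
}
```

The login also makes `<profile>` the active profile.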

**Scopes** - a profile's OAuth scope set is requested at login (`--scope`) and persists on the profile (`scope` is also a `profile set` config key; like other config edits, changing it requires a fresh `ant auth login` to take effect). Privileged scopes - e.g. `org:admin` for organization-administration endpoints - are **not** in the default scope set. `ant auth login --profile admin --admin --base-url https://api.anthropic.com` (`ant` 1.39.0 or later; the last flag keeps the login off a proxy or gateway named in `ANTHROPIC_BASE_URL`) adds `org:admin` to the scopes a login already requests, so other commands keep working (unless the profile already stores `org:admin` alone); `--scope "org:admin"` replaces them and asks for that scope alone, which can't call Claude. The server grants a privileged scope only if your role actually has it. `ant auth status` shows what the active token carries.

Because the scope set rides on every token the profile mints, keep privileged work on a dedicated profile (`admin` vs `default`) and do day-to-day inference on the unprivileged one, switching with `--profile`/`ANTHROPIC_PROFILE`.

- If `ANTHROPIC_BASE_URL` names a proxy or gateway, keep the privileged token from reaching it: start each command on that profile with `env -u ANTHROPIC_BASE_URL`. An existing profile keeps the base URL of its first login, so after logging in also run `ant profile set base_url https://api.anthropic.com --profile admin`.
- A login that names a profile also makes it the active profile. Before a privileged login, run `ant profile list`, which marks the active profile with `*`. Afterwards, run `ant profile activate <profile>` with the marked profile, or with another profile from that list if none was marked or the privileged one was.
- Only if there is no other profile, run `env -u ANTHROPIC_BASE_URL ant auth logout --all`, which removes every profile and credential, so the privileged one doesn't stay active.
- If Claude Code's sandbox refuses one of these commands, ask the user to type it after `!`.
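
The privileged login above can be sketched as one function. `admin_login` and `ant_admin` are hypothetical names, and the sketch assumes another profile exists and that you read its name from `ant profile list` yourself.

```sh
# Hypothetical helper. Usage: admin_login <profile-to-reactivate>
admin_login() (
  previous=${1:-}
  # Refuse to run without an unprivileged profile to switch back to.
  if [ -z "$previous" ] || [ "$previous" = admin ]; then
    echo "usage: admin_login <unprivileged profile from 'ant profile list'>" >&2
    exit 2
  fi
  unset ANTHROPIC_BASE_URL   # affects this subshell only
  rc=0
  ant auth login --profile admin --admin --base-url https://api.anthropic.com &&
    ant profile set base_url https://api.anthropic.com --profile admin || rc=1
  # Switch back even after a failure, so admin doesn't stay active.
  ant profile activate "$previous" || rc=1
  exit "$rc"
)

# Hypothetical wrapper for each privileged command. Before ant 2.17.0 these
# three variables win over --profile, so remove them.
ant_admin() {
  env -u ANTHROPIC_BASE_URL -u ANTHROPIC_API_KEY -u ANTHROPIC_AUTH_TOKEN \
    ant --profile admin "$@"
}
```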

To hand the active credential to a subprocess or raw-HTTP script:

```sh
# Bare access token - for curl's Authorization header
curl https://api.anthropic.com/v1/messages \
  -H "Authorization: Bearer $(ant auth print-credentials --access-token)" \
  -H "anthropic-version: 2026-10-21" \
  -H "content-type: application/json" \
  -d '{"model": "claude-opus-5-6", "max_tokens": 1024, "messages": [{"role": "user", "content": "Hello"}]}'

# .env format - sets ANTHROPIC_AUTH_TOKEN (and ANTHROPIC_BASE_URL if the profile has one).
# Output is bare KEY=value (no `export`), so use `set -a` to auto-export for child processes:
set -a; eval "$(ant auth print-credentials --env)"; set +a
python my_script.py   # SDK picks up ANTHROPIC_AUTH_TOKEN
```

OAuth tokens go on `Authorization: Bearer` (not `x-api-key:`) - converting a raw curl/httpx script from an API key is a header change, not a key swap. The docs' curl example calls `/v1/messages` with this token and no OAuth beta header. The Python and TypeScript SDKs add `anthropic-beta: oauth-2025-04-20` when they use an OAuth or federation token, so if a raw HTTP call answers 401, try adding it. The token is short-lived and not auto-refreshed when passed via env var, so re-run `print-credentials` before it expires for long-running scripts (`print-credentials` itself refreshes the token if needed). If both `ANTHROPIC_API_KEY` and `ANTHROPIC_AUTH_TOKEN` are set, the API key wins over the token, so unset `ANTHROPIC_API_KEY` before `eval`ing the `--env` output.
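
An `eval` in your interactive shell leaves `ANTHROPIC_AUTH_TOKEN` exported, where it later overrides profiles. A minimal sketch that fetches a fresh token per run and keeps it inside a subshell; `with_ant_token` is a hypothetical name.

```sh
# Hypothetical wrapper. Usage: with_ant_token <command> [arguments...]
with_ant_token() (
  unset ANTHROPIC_API_KEY                                # it would win over the token
  creds=$(ant auth print-credentials --env) || exit 1    # stop if there is no credential
  set -a                                                 # export the bare KEY=value lines
  eval "$creds"
  set +a
  exec "$@"                                              # replace the subshell with the command
)
```

`with_ant_token python my_script.py` gets a current token on each run and leaves the calling shell's environment unchanged.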

**Foot-gun:** `ant auth print-credentials` with **no flags** prints the entire credentials JSON, not the bare token - putting that in an `Authorization` header yields an empty response or an HTTP/2 protocol error. Always use `--access-token` for headers (it always reads the named or active profile; a set `ANTHROPIC_API_KEY` doesn't override credential printing).
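
The header rules above can be combined in one raw-HTTP call: bare token, `Bearer` header, and one retry with the OAuth beta header after a 401. A minimal sketch; `post_message` is a hypothetical helper that assumes the request body is in a JSON file.

```sh
# Hypothetical helper. Usage: post_message <request.json>
post_message() (
  body=$1
  token=$(ant auth print-credentials --access-token) || exit 1   # bare token, not the JSON
  out=$(mktemp) || exit 1

  # Write the response to $out and print only the HTTP status code.
  send() {
    curl -sS -o "$out" -w '%{http_code}' https://api.anthropic.com/v1/messages \
      -H "Authorization: Bearer $token" \
      -H "anthropic-version: 2026-10-21" \
      -H "content-type: application/json" \
      --data-binary "@$body" "$@"
  }

  code=$(send)
  if [ "$code" = 401 ]; then
    # Retry once with the header the Python and TypeScript SDKs add.
    code=$(send -H "anthropic-beta: oauth-2025-04-20")
  fi
  cat "$out"
  rm -f "$out"
  [ "$code" = 200 ]   # the function succeeds only on HTTP 200
)
```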

## Command structure

```
ant <resource>[:<subresource>] <action> [flags]
```

Beta resources (agents, sessions, environments, deployments, vaults, memory stores) live under `beta:` - the CLI auto-sends the right `anthropic-beta` header, so don't pass it yourself unless overriding with `--beta <header>`. For self-hosted environments, `ant beta:worker poll/run` and `ant beta:environments:work stats/stop` drive and monitor the work queue - see `shared/managed-agents-self-hosted-sandboxes.md`.

```sh
ant models list
ant messages create --model claude-opus-5-6 --max-tokens 1024 --message '{role: user, content: "Hello"}'
ant beta:agents retrieve --agent-id agent_01...
ant beta:sessions:events list --session-id session_01...
```

`ant --help` lists resources; append `--help` to any subcommand for its flags.

## Global flags

| Flag | Purpose |
| --- | --- |
| `--format` | `auto` (default: indented JSON), `json`, `jsonl`, `yaml`, `pretty`, `raw`, `explore` (interactive TUI). In scripts, read lists and streams as `jsonl`: their `yaml` form changes to a single YAML list in `ant` 2.17.0. At a terminal with no `--format`, list and retrieve commands (and `stream` before 2.17.0) open `explore`, which on lists and streams ignores `--transform`, `-r` and `--max-items`. On a list, pass `--format json`. To see a live `stream`'s events as they arrive, pass `--format yaml` without `-r`. |
| `--transform` | GJSON path applied to the response. On list endpoints it applies to each item, or with `--format raw` to the whole page. |
| `-r`, `--raw-output` | If the transformed result is a string, print it without quotes (jq semantics). Pair with `--transform` for scalar capture. |
| `--max-items` | Cap total results returned from auto-paginating list endpoints (distinct from `--limit`, which is the server page size). |
| `--format-error` / `--transform-error` | Same as `--format`/`--transform`, applied to error responses. `-r` also unquotes a string picked with `--transform-error` (`ant` 2.7.0 or later). |
| `--base-url` | Override the API host. |
| `--debug` | Print HTTP requests and responses to stderr. `ant` redacts only a fixed list of request headers (`Authorization`, `X-Api-Key`, `Cookie` and a few others). Request and response bodies (prompts, uploaded files, vault secrets), response headers and other request headers (such as a token in `ANTHROPIC_CUSTOM_HEADERS`) print in full, so check the output before sharing it. |
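
Because `--debug` prints bodies in full, it can help to send that output to a private file instead of a terminal or CI log. A minimal sketch; `ant_debug` is a hypothetical wrapper, and it assumes `--debug` is accepted before the resource name, as `--profile` is.

```sh
# Hypothetical wrapper. Usage: ant_debug <ant arguments...>
ant_debug() (
  log=$(mktemp) || exit 1   # mktemp creates a file only the owner can read
  rc=0
  # Assumption: --debug works in this position. All of stderr goes to the file.
  ant --debug "$@" 2>"$log" || rc=$?
  echo "debug log: $log" >&2
  exit "$rc"
)
```

Error output on stderr lands in the same file. Read the file before sharing it, and delete it afterwards.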

## Output - `--transform` + `--format`

`--transform` takes a [GJSON path](https://github.com/tidwall/gjson/blob/master/SYNTAX.md). On list endpoints it runs **per item**, not on the envelope, except with `--format raw`.

```sh
ant beta:agents list --transform '{id,name,model}' --format jsonl
```
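
The same field needs a different path depending on what the transform sees. A minimal sketch of both forms; the function names are hypothetical, and the page envelope holding its items under `data` is an assumption (check with `--format raw` and no `--transform`).

```sh
# Per item: the path is relative to each agent.
ids_per_item() {
  ant beta:agents list --transform id -r --format json
}

# Whole page: the path starts at the envelope. In GJSON, `#.id` collects `id`
# from every array element. Assumption: the items are under `data`.
ids_from_page() {
  ant beta:agents list --transform 'data.#.id' --format raw
}
```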

**Extract a scalar for shell use:** pair `--transform` with `-r` (`--raw-output` - prints strings unquoted, jq-style):

```sh
AGENT_ID=$(ant beta:agents create --name "My Agent" --model '{id: claude-sonnet-5-6}' \
  --transform id -r)
```

## Input - flags, stdin, `@file`

**Flags** - scalar fields map directly. Structured fields accept relaxed-YAML syntax (unquoted keys) or strict JSON. Repeatable flags build arrays (each `--tool`, `--event`, `--message` appends one element):

```sh
# a research agent needs the web; otherwise set both to false
ant beta:agents create \
  --name "Research Agent" \
  --model '{id: claude-opus-5-6}' \
  --tool '{type: agent_toolset_20260401, default_config: {permission_policy: {type: auto}}, configs: [{name: web_fetch, enabled: true}, {name: web_search, enabled: true}]}' \
  --tool '{type: custom, name: search_docs, description: Search the docs, input_schema: {type: object, properties: {query: {type: string}}}}'
```

**Stdin** - pass a full JSON or YAML body as a heredoc, a here-string (`<<<"$body"`, in bash and zsh) or `< file`, so it is ready when `ant` starts. Don't use output from a running command (`cmd | ant ...`, `ant ... < <(cmd)`): `ant` checks stdin once, waits at most 10 ms and doesn't read it at all if nothing has arrived by then. It then usually fails with a `Required flag` error if a required field is missing; otherwise it sends the request without the body and gives no warning, so a success doesn't show that the body arrived.

To send a command's output, capture it first, with `&&` so that `ant` doesn't run if the command fails: `body=$(python3 gen.py) && ant ... <<<"$body"`. A here-string can put the body in a temp file, so when a required field holds a secret (`auth` on `beta:vaults:credentials create`), use `printf '%s' "$body" | ant ...` instead: if `ant` misses that body, it stops and sends nothing.

If a body can hold text you don't control, escape a leading `@` in its strings (`\\@` in JSON), or `ant` sends the named local file (see `@file` references below).
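
Both capture-first patterns can be sketched as wrappers. `ant_with_body` and `ant_with_secret` are hypothetical names, and each assumes the generator is a function or executable that takes no arguments.

```sh
# Hypothetical wrapper. Usage: ant_with_body <generator> <ant arguments...>
ant_with_body() (
  gen=$1
  shift
  file=$(mktemp) || exit 1
  rc=0
  # Run ant only if the generator succeeded and wrote something.
  # A finished file is ready when ant checks stdin.
  "$gen" > "$file" && [ -s "$file" ] && ant "$@" < "$file" || rc=1
  rm -f "$file"
  exit "$rc"
)

# Hypothetical wrapper for a body whose *required* field holds a secret.
# The body never goes to a file; if ant misses it, ant stops and sends nothing.
ant_with_secret() (
  gen=$1
  shift
  body=$("$gen") || exit 1
  printf '%s' "$body" | ant "$@"
)
```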

The body is merged with flags. A flag wins over the same top-level scalar or array field (for an array, the flag **replaces** the stdin array entirely - it does not append). Set an object, such as `model` on `beta:agents create`, in the body or in flags, not both: which side wins can depend on the `ant` version. Quote the heredoc delimiter (`<<'YAML'`) to disable shell expansion inside the body:

```sh
ant beta:agents create <<'YAML'
name: Research Agent
model: claude-opus-5-6
system: |
  You are a research assistant. Cite sources for every claim.
tools:
  - type: agent_toolset_20260401
    default_config: {permission_policy: {type: auto}}
    configs:   # a research agent needs the web; otherwise set both to false
      - {name: web_fetch, enabled: true}
      - {name: web_search, enabled: true}
YAML
```
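
Since a flag wins over the same top-level scalar, one body file can serve several agents. A minimal sketch; `create_named_agents` is a hypothetical helper that assumes the file holds a full create body like the one above.

```sh
# Hypothetical helper. Usage: create_named_agents <body.yaml> <name>...
create_named_agents() (
  file=$1
  shift
  for name in "$@"; do
    # --name overrides the scalar `name` in the file; the rest comes from the file.
    ant beta:agents create --name "$name" --transform id -r < "$file" || exit 1
  done
)
```

Adding a `--tool` flag to that call would drop the file's `tools` array rather than extend it.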

**`@file` references** - in a stdin body or a structured flag value, a string that starts with `@` is replaced by the contents of the file it names (quote it: `system: "@./prompt.txt"`). Binary files are base64-encoded automatically; force the encoding with `@file://` (text) or `@data://` (base64). To keep a literal leading `@` in a stdin body or structured flag value, write it as `\@`, unquoted or in single quotes. A stdin body can't load a file into some nullable strings inside an object, such as `agent.system` on `beta:sessions create`: the path is sent as text. Pass that object as a flag instead: `--agent '{type: agent_with_overrides, id: ..., system: "@./prompt.txt"}'`. On plain scalar flags `@path` is not reliable: some, such as `--system` on `beta:agents` and `--content` on `beta:memory-stores:memories`, send it as written. To load a file into one of those fields, set the field in a stdin body instead:

```sh
ant beta:agents create --name "Researcher" --model '{id: claude-sonnet-5-6}' <<'YAML'
system: "@./prompts/researcher.txt"
YAML

ant messages create --model claude-opus-5-6 --max-tokens 1024 \
  --message '{role: user, content: [
    {type: document, source: {type: base64, media_type: application/pdf, data: "@./scan.pdf"}},
    {type: text, text: "Extract the text from this scanned document."}
  ]}' \
  --transform 'content.#(type=="text").text' -r   # the first block can be thinking
```

Flags that natively take a file path (e.g. `--file` on `files upload`) accept a bare path without `@`.
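
For a JSON body that carries text you don't control, the escape can be applied to every string value before the body reaches `ant`. A minimal sketch, assuming `jq` 1.6 or later (for `walk`); `escape_at` is a hypothetical helper.

```sh
# Hypothetical filter: reads JSON on stdin, writes JSON on stdout.
# Prefixes a backslash to each string value that starts with "@",
# which serializes as "\\@..." in the JSON output. Assumption: jq 1.6 or later.
escape_at() {
  jq -c 'walk(if type == "string" and startswith("@") then "\\" + . else . end)'
}
```

Use it as `body=$(escape_at < untrusted.json) && ant messages create <<<"$body"`. It escapes intended `@file` references too, so add those after escaping.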

## Version-controlled Managed Agents resources (`ant apply`)

This is the recommended flow for defining agents, environments, skills, memory stores, vaults and deployments: one file (or skill directory) per resource in your repo, synced with `ant apply` (needs `ant` 2.18.0 or later, because earlier versions can refuse to apply some agents and deployments - check `ant --version`). It prints a plan, creates or updates what differs, and records each resource's ID in `claude-lock.json`. See `shared/managed-agents-core.md` for the field reference, and the `ant apply` page in `shared/live-sources.md` for `--force`, `--prune`, `--lock-file`, renamed or deleted files and CI setup (written for a person at a terminal; the rules below still apply).

```
agents/summarizer.md          # YAML frontmatter = agent config, Markdown body = system prompt
environments/cloud.yaml       # the environment create body
skills/pr-summary/SKILL.md    # a skill is a directory with SKILL.md at its root
memory_stores/notes.yaml
vaults/team.yaml              # display_name (+ metadata) only - the container, never a credential
deployments/nightly.md        # frontmatter = deployment create body, Markdown body = the message that starts each run
claude-lock.json              # written by ant apply - commit it
```

```markdown
---
# agents/summarizer.md
name: Summarizer
model: claude-sonnet-5-6
tools:
  - type: agent_toolset_20260401
    default_config: {permission_policy: {type: auto}}
    configs:
      - {name: web_fetch, enabled: false}
      - {name: web_search, enabled: false}
---

You are a helpful assistant that writes concise summaries.
```

```yaml
# environments/cloud.yaml
name: summarizer-env
config: {type: cloud, networking: {type: limited, allow_package_managers: true}}
```

```sh
ant apply --dry-run -v agents/summarizer.md environments/cloud.yaml   # print the plan with every field, change nothing
ant apply agents/summarizer.md environments/cloud.yaml   # print the plan, then ask (y)es / (n)o / (d)etails - needs a terminal
ant apply   # later: reconcile every file claude-lock.json already tracks
```
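
A script can check the minimum version before it applies anything. A minimal sketch; `ant_at_least` is a hypothetical helper, and it assumes the first `X.Y.Z` in the `ant --version` output is the CLI version.

```sh
# Hypothetical helper. Usage: ant_at_least <X.Y.Z>
ant_at_least() (
  want=$1
  # Assumption: the first X.Y.Z in the output is the version.
  have=$(ant --version | grep -oE '[0-9]+\.[0-9]+\.[0-9]+' | head -n 1)
  [ -n "$have" ] || exit 1
  # Sort field by field as numbers, so 2.9.0 sorts before 2.18.0.
  lowest=$(printf '%s\n%s\n' "$have" "$want" | sort -t. -k1,1n -k2,2n -k3,3n | head -n 1)
  [ "$lowest" = "$want" ]   # the installed version is the wanted one or newer
)
```

For example: `ant_at_least 2.18.0 && ant apply --dry-run -v agents/summarizer.md`.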

- **Name the files you wrote; pass `.` or a directory only when the user asks for the whole tree.** A directory is walked to any depth and everything that looks like a resource is applied: any file that has a top-level `type:`, sits directly in `agents/`, `environments/`, `memory_stores/`, `vaults/` or `deployments/`, or has a filename that is or starts with `agent`, `environment`, `memory_store` or `deployment` (`agent.md`, `environment_staging.yaml`; the kind has to lead, so `staging-environment.yaml` is not recognized), plus any directory holding a `SKILL.md`. A filename never makes a vault: outside `vaults/`, a vault file needs `type: vault`. Claude Code plugins, conda (`environment.yml`) and Kubernetes (`deployments/`) use the same names, and a cloned repo can hold files its user never read.
- **Without a terminal (a coding agent's shell), `ant apply` prints the plan and exits; it applies only with `--yes`.** If you are a coding agent running this for a user, that flag is their approval, not yours: show them the dry-run plan and add `--yes` (or answer the prompt) only once they say go ahead. The plan also covers whatever `claude-lock.json` already tracks: if it would create or change anything you did not write, or a file you did not write sits at a path you need, stop and ask; never add `--force` or `--prune` on your own.
- **Reference other resources by path, not ID** (relative to the file that names it): `skills: [../skills/pr-summary]` on an agent; `agent: ../agents/summarizer.md` and `environment_id: ../environments/cloud.yaml` on a deployment. `ant apply` also applies whatever the files you pass reference, in dependency order, and fills in the IDs. For a resource these files don't manage, write its ID (`agent_01...`, `env_01...`); anything else is sent as written.
- **Commit `claude-lock.json`** (the first run writes it where you run the command - use the repo root). The next run uses it to update the same resources instead of creating duplicates. A resource created any other way (Console, `ant beta:agents create`, an SDK) cannot be adopted: a file describing it creates a second one.
- **To change a resource, edit its file and run `ant apply` again** (an agent gets a new version; whatever references it is updated in the same run). If it refuses a deployment that nobody edited, update `ant` to 2.18.0 or later: some older versions read the `async_tools` field in the deployment's response as an edit. From 2.18.0, it refuses a deployment that was paused or unpaused since its last apply, even if the server paused it after a failed run. That apply needs `--force`: each time, have the user check that nobody made other changes to their resources, and add the flag only once they say go ahead.
- **To change or reset a key inside a field, such as a toolset's `default_config` or the `permission_policy` inside it, write out the full value you want, even the default, rather than deleting the key or writing `{}`.** If you delete it, `ant apply` can report no change and keep the old value, and any other update to that resource can reset the key to its default without showing it in the plan. Deleting a `metadata` key does remove it.
- **CI in the user's own repository:** run from the directory that holds `claude-lock.json` (normally the repo root) and name the resource directories the project has, not `.` (a walk of `.` also applies look-alike files elsewhere in the repo): `ant apply --dry-run agents environments` on pull requests, `ant apply --yes agents environments` only on push to the default branch (there the merge is the approval), then commit `claude-lock.json`.
- **One directory per agent works too:** `agents/<agent-name>/agent.md` with `environment.yaml`, `vault.yaml` (`type: vault`) and `deployment-<name>.yaml` beside it. A file named for its kind alone takes the directory's name. Full layout: `shared/managed-agents-onboarding-from-url.md` §4.
- **Vaults are managed as containers only.** The file creates and renames the vault; credentials are added separately (`ant beta:vaults:credentials create`, or an SDK) and are never read or diffed. `vault_ids` on a deployment takes `vlt_...` IDs, not paths: apply the vault first, then copy its ID from `claude-lock.json`. Removing a vault with `--prune` archives it, which purges its secrets.
- **Not managed:** credentials, uploaded files, sessions.
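
The CI rule in the list above can be sketched as one function. `ci_apply`, its arguments, the event names `pull_request` and `push`, and the commit message are assumptions; map them to what your CI system provides. It also assumes the job can commit and push.

```sh
# Hypothetical helper, run from the directory that holds claude-lock.json.
# Usage: ci_apply <event> <branch> <default-branch> <resource-dir>...
ci_apply() (
  event=$1
  branch=$2
  default=$3
  shift 3
  if [ "$event" = pull_request ]; then
    ant apply --dry-run "$@"            # show the plan, change nothing
  elif [ "$event" = push ] && [ "$branch" = "$default" ]; then
    rc=0
    ant apply --yes "$@" || rc=$?       # the merge is the approval
    # Commit a changed lock file even after a failed run, in case it holds new IDs.
    git add claude-lock.json
    if ! git diff --cached --quiet -- claude-lock.json; then
      git commit -m "Update claude-lock.json" && git push || rc=1
    fi
    exit "$rc"
  else
    echo "not applying: $event on $branch" >&2
  fi
)
```

For example: `ci_apply push "$branch" main agents environments`.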

**One-off provisioning** can still use `ant beta:agents create <<'YAML'` (see Input above) and `ant beta:agents update --agent-id ... --version N`; you keep track of the IDs yourself.
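
A one-off update can look up `N` first. A minimal sketch; `update_agent` is a hypothetical helper, and it assumes the `retrieve` response has a top-level `version` field and that `--version` expects that current value.

```sh
# Hypothetical helper. Usage: update_agent <agent-id> [update flags...]
update_agent() (
  id=$1
  shift
  # Assumption: the response has a top-level `version`.
  # </dev/null keeps this call away from a stdin body meant for the update.
  version=$(ant beta:agents retrieve --agent-id "$id" --transform version -r </dev/null) || exit 1
  ant beta:agents update --agent-id "$id" --version "$version" "$@"
)
```

A heredoc passed to `update_agent` reaches the `update` call as its body.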

Start a session with the IDs from `claude-lock.json` (each `resources` key is the file's path as the plan prints it):

```sh
AGENT_ID=$(jq -r '.resources["./agents/summarizer.md"].id' claude-lock.json)
ENV_ID=$(jq -r '.resources["./environments/cloud.yaml"].id' claude-lock.json)
SID=$(ant beta:sessions create --agent "$AGENT_ID" --environment-id "$ENV_ID" --title "Task" --transform id -r)
ant beta:sessions:events send --session-id "$SID" \
  --event '{type: user.message, content: [{type: text, text: "Summarize X"}]}'
ant beta:sessions:events list --session-id "$SID" --transform 'content.0.text' -r --format json
```
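
`jq -r` prints `null` and succeeds when the key doesn't match, so a mistyped path becomes the ID `null`. A minimal sketch that fails instead; `lock_id` is a hypothetical helper that assumes the lock file layout used above.

```sh
# Hypothetical helper. Usage: lock_id <path as the plan prints it>
lock_id() {
  # `// empty` outputs nothing for a missing entry, and -e turns that into a failure.
  jq -er --arg path "$1" '.resources[$path].id // empty' claude-lock.json || {
    echo "no ID for $1 in claude-lock.json" >&2
    return 1
  }
}
```

The same lookup should give the `vlt_...` ID for a deployment's `vault_ids`: `lock_id ./vaults/team.yaml`.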

To watch a session live, open the stream before you send: see "Interactive session loop" below.

### Attach a terminal to a session (`ant beta:sessions connect`)

`ant beta:sessions connect <session-id>` attaches your terminal to an existing session: it loads the transcript, follows it live, and lets you step in - send a message, interrupt, or allow/deny a tool call that is waiting for approval. Ctrl+C detaches; the session keeps running, and reconnecting reloads the full history. The view is read-only if the session is `terminated` or archived.

```sh
ant beta:sessions connect sesn_011CZkZAtmR3yMPDzynEDxu7          # terminal view
ant beta:sessions connect sesn_011CZkZAtmR3yMPDzynEDxu7 --web    # Console session viewer, served locally
```

| Key | Action |
|---|---|
| Enter | Send input as a `user.message` (Alt+Enter / Ctrl+J for a newline) |
| Esc | Interrupt the running agent (`user.interrupt`) |
| Ctrl+O | Toggle detail: tool inputs/results, token usage, status events (`--verbose` / `-v` starts expanded) |
| PgUp / PgDn | Scroll; scrolling up pauses following, End resumes |
| Ctrl+C (or Ctrl+D on empty input) | Detach |

When a call is waiting for approval (`always_ask`, or `auto` with no determination), the input line becomes **Allow tool call?** with **Yes** / **No** / **No, and tell the agent why** - the CLI sends `user.tool_confirmation`, with your typed reason as `deny_message`. In multiagent sessions the terminal view follows the primary thread only (which includes coordinator<->subagent messages).

`--web` serves the Console's session viewer from a local server on `127.0.0.1`, prints the URL, and opens the browser (`--no-browser` to skip). The URL works once, within two minutes (reloading that tab is fine; to open it elsewhere, run the command again). The page talks only to the local `ant` process, which makes the API calls, so credentials never leave the CLI; the server runs until Ctrl+C. Unlike the terminal view, the browser viewer follows every thread of a multiagent session.

`connect` needs an interactive terminal (except with `--web`) - for scripts, use `ant beta:sessions:events stream` / `send`, below.

### Interactive session loop (stream-before-send)

`ant beta:sessions:events stream` only delivers events emitted *after* the stream opens - so open it **before** sending the kickoff to avoid missing early events. Use process substitution to hold the stream on a file descriptor, give it a moment to connect, send, then read (needs `ant` 2.14.1 or later, `jq`, and bash 4.1 or later or zsh for the `{stream}` redirection):

```sh
exec {stream}< <(ant beta:sessions:events stream --session-id "$SID" \
  --transform '{type,text:content.#(type=="text").text,err:error.message}' --format jsonl)
sleep 1  # ant prints nothing when the stream connects, so an event sent too soon can still be missed

ant beta:sessions:events send --session-id "$SID" > /dev/null <<'YAML'
events:
  - type: user.message
    content:
      - type: text
        text: Summarize the repo README
YAML

while IFS= read -r -u "$stream" event; do
  case $(jq -r .type <<<"$event") in
    session.status_idle|session.status_terminated) break ;;
    session.error) printf '\n[Error: %s]\n' "$(jq -r '.err // "unknown"' <<<"$event")" ;;  # keep reading: the session may retry
    agent.message) jq -r '.text // empty' <<<"$event" ;;
  esac
done
exec {stream}<&-
```

This works for interactive exploration and demos; it stops at `session.status_terminated` or the first `session.status_idle`, even one that is waiting on you (`stop_reason.type: requires_action`, such as a call paused for approval - answer it with `ant beta:sessions connect`). For application code that needs to react to `agent.tool_use` / `agent.custom_tool_use` events, reconnect after drops, or dedup against `events.list`, use the SDK - see `shared/managed-agents-client-patterns.md`.
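
To tell a finished turn from one that is waiting on you, the reader can report why the session stopped. A minimal sketch; `wait_for_stop` and the `reason` key are hypothetical, and it assumes the stream was opened with `--transform '{type,reason:stop_reason.type}' --format jsonl`.

```sh
# Hypothetical helper: reads JSONL events on stdin and prints why the session stopped.
# Assumption: the transform puts stop_reason.type under the key `reason`.
wait_for_stop() {
  while IFS= read -r event; do
    case $(printf '%s\n' "$event" | jq -r .type) in
      session.status_terminated) echo terminated; return 0 ;;
      session.status_idle) printf '%s\n' "$event" | jq -r '.reason // "unknown"'; return 0 ;;
    esac
  done
  return 1   # the stream closed before an idle or terminated event
}
```

With the stream held on `$stream`, run `reason=$(wait_for_stop <&"$stream")`, and if it is `requires_action`, run `ant beta:sessions connect "$SID"`.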

## Scripting patterns

`--transform id -r` on a list endpoint emits one bare ID per line - compose with `xargs`, or use `--max-items N` to bound the result set without piping through `head`:

```sh
FIRST=$(ant beta:agents list --transform id -r --max-items 1)
ant beta:agents:versions list --agent-id "$FIRST" --transform '{version,created_at}' --format jsonl
```
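
In a `while read` loop, the inner `ant` call shares the loop's stdin and could read the remaining IDs as a request body. A minimal sketch that closes that path; `all_agent_versions` is a hypothetical helper.

```sh
# Hypothetical helper: list the versions of every agent.
all_agent_versions() {
  ant beta:agents list --transform id -r --format json |
    while IFS= read -r id; do
      # </dev/null keeps the remaining IDs away from this call's stdin.
      ant beta:agents:versions list --agent-id "$id" \
        --transform '{version,created_at}' --format jsonl </dev/null
    done
}
```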

Error shaping mirrors the success path. The method, URL and status go to stderr. From `ant` 2.17.0 the error message goes to stderr too; earlier versions print it to stdout:

```sh
ant beta:agents retrieve --agent-id bogus --transform-error error.message -r
```
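
A script that captures stdout can mistake an older version's error message for a result. A minimal sketch that behaves the same on both; `agent_name` is a hypothetical helper, and it assumes `ant` exits non-zero on an API error.

```sh
# Hypothetical helper. Usage: agent_name <agent-id>
agent_name() (
  # Assumption: ant exits non-zero when the API returns an error.
  if out=$(ant beta:agents retrieve --agent-id "$1" \
      --transform name --transform-error error.message -r); then
    printf '%s\n' "$out"
  else
    # Before 2.17.0 the message was captured from stdout, so move it to stderr.
    [ -z "$out" ] || printf '%s\n' "$out" >&2
    exit 1
  fi
)
```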

Shell completion: `ant '@completion' {zsh|bash|fish|pwsh}` (keep the quotes: without them, PowerShell treats `@completion` as a variable and drops it).

For the full, always-current reference (including per-endpoint flags), fetch the **Anthropic CLI** URL in `shared/live-sources.md`.
