# Async Tools

With async tools on the Messages API, your application answers a slow tool call right away, and Claude keeps working. You send the tool's result when it's ready. Use them for custom tools that take minutes, such as a test run, a build, or a job on another system. While the tool runs, Claude can call your other tools, tell the user what's happening, and answer the user's next message ("Show Claude's text to the user" below). Without async tools, Claude gets none of a turn's tool results until the slowest call returns. For a tool that returns in seconds, an ordinary result is simpler because sending the result later usually costs another request and a response.

To make a call async, answer it with a `tool_result` block whose `status` is `"running"` and send another `tool_result` block for the same call later. Nothing in the tool's definition changes. You also have to declare the wait tool in `tools` ("Declare the wait tool" below). Claude calls it when it has nothing else to do or say until a result arrives. Your application answers that call, so the waiting happens on your side.

Async tools need no beta header of their own. Availability: `shared/platform-availability.md`. The feature is unrelated to async functions in your code, such as Python's `@beta_async_tool` and `AsyncAnthropic`.

## How async tools work

In this example, a coding agent has a `run_tests` tool that takes 4 minutes. The conversation needs three requests:

| Request | What your application adds to `messages` | How Claude responds |
| --- | --- | --- |
| 1 | The user's task | Calls `run_tests` |
| 2 | Right away, a result for `run_tests` with `status: "running"` | Says that the tests are running and then calls `wait` |
| 3 | When the tests finish 4 minutes later, a result for `wait` and a second result for `run_tests` that has the outcome | Reports which test failed |

Between requests 2 and 3, no request is open. Your application leaves the `wait` call unanswered until the tests finish.

The response to request 2 can take two other forms:

- **Claude has other work.** It calls other tools instead of `wait`, and you answer those calls as usual. Once the tests finish, their result goes in the next message that you send.
- **Claude ends its turn.** It has something to tell the user, so it says it and calls no tool. That's normal, and it doesn't end the work. When the tests finish, you send their result in a new `user` message: see "Continue after Claude ends its turn" below.

The API keeps no connection open during a wait, measures no timeout, and doesn't report which calls are running. It reads a call's state only from the conversation. Your application runs the work, keeps track of the running calls, does the waiting, and sends each result when it's ready.

This is the body of request 3. Request 2 has the same `tools` and the first three messages:

```json
{
  "model": "claude-opus-5-6",
  "max_tokens": 16000,
  "tools": [
    {
      "name": "run_tests",
      "description": "Run the test suite of one package. A run takes minutes.",
      "input_schema": { "type": "object", "properties": { "package": { "type": "string" } }, "required": ["package"] }
    },
    { "type": "wait_20261101", "name": "wait" }
  ],
  "messages": [
    { "role": "user", "content": "Run the tests of the api package and tell me what failed." },
    { "role": "assistant", "content": [
      { "type": "tool_use", "id": "toolu_01", "name": "run_tests", "input": { "package": "api" } }
    ] },
    { "role": "user", "content": [
      { "type": "tool_result", "tool_use_id": "toolu_01", "content": "Started job 12. The tests are still running.", "status": "running" }
    ] },
    { "role": "assistant", "content": [
      { "type": "text", "text": "The tests are running." },
      { "type": "tool_use", "id": "toolu_02", "name": "wait", "input": {} }
    ] },
    { "role": "user", "content": [
      { "type": "tool_result", "tool_use_id": "toolu_02", "content": "A result arrived." },
      { "type": "tool_result", "tool_use_id": "toolu_01", "content": "227 passed, 1 failed: test_login" }
    ] }
  ]
}
```

Results differ in two ways: when you send them and whether they end the call. This file uses these terms:

- The **first result** of a call is the one in the `user` message right after the call. A **late result** is any later result for the same call.
- A **running result** is a `tool_result` block with `status: "running"`, and it leaves the call open. A **final result** is any other `tool_result` block, and it ends the call.
- An **async call** is a call whose first result is a running result. It's **running** until its final result is in `messages`.
- A **progress update** is a late result that is a running result.
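
Because a call's state lives only in the conversation, you can rebuild it from `messages`, for example after a restart. This is a minimal sketch of the terms above. It assumes that `messages` is a valid conversation made of plain dictionaries, and `running_calls` is a hypothetical helper, not part of the SDK.

```python
from typing import Any


def running_calls(messages: list[dict[str, Any]]) -> set[str]:
    # Hypothetical helper: return the ids of the async calls that have no final result in `messages` yet.
    # Assumption: every message and block is a plain dict.
    answered: set[str] = set()  # the calls whose first result has been seen
    running: set[str] = set()
    for message in messages:
        content = message["content"]
        if message["role"] != "user" or isinstance(content, str):
            continue  # only the blocks of a user message can be tool results
        for block in content:
            if block.get("type") != "tool_result":
                continue
            call_id = block["tool_use_id"]
            if block.get("status") != "running":
                running.discard(call_id)  # a final result ends the call
            elif call_id not in answered:
                running.add(call_id)  # a running first result makes the call async
            answered.add(call_id)
    return running
```

For the example above, the messages of request 2 leave `toolu_01` running, and the messages of request 3 leave no call running.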

## Before you write code

- Write the tool loop yourself and call the Messages API directly. The SDK's tool runner doesn't support async tools: it answers a wait call with its error for an unknown tool, such as `Error: Tool 'wait' not found`. A tool function also can't return a running result.
- Don't end the loop when Claude ends its turn while a call is running, whether the loop tests for `end_turn` or runs `while stop_reason == "tool_use"`. Wait for the result and send it ("Continue after Claude ends its turn" below).
- Raise the client's retries, as the loop below does with `max_retries=10` (the SDK table under the loop has the setting for the other SDKs). With the SDK's default of 2, a short API overload can end the loop within seconds, and the loop's `finally` block then stops the work that's still running.
- The model must support async tools. Claude Opus 4.8 and newer models do: `claude-fable-5-2`, `claude-mythos-5-2`, `claude-fable-5-1`, `claude-mythos-5-1`, `claude-fable-5`, `claude-mythos-5`, `claude-opus-5-6`, `claude-opus-5-5`, `claude-opus-5`, `claude-opus-4-8`, `claude-sonnet-5-6`, `claude-sonnet-5-5`, `claude-sonnet-5`, `claude-haiku-5-5`. On an older model, a request with the wait tool, a running result, or a late result returns a 400 error. On the Claude API, to check a model in code before you send a request, read its `capabilities.async_tools.supported` value from the Models API. Do that for a model that's newer than this list.
- Use the latest version of the SDK, which has the types for `status` and the wait tool. If the installed SDK lacks the types, ask the user before upgrading it (an upgrade across a major version or to a new API version goes through this skill's `upgrade` or `api-version` subcommand).
- A call can be async only if its tool is a custom tool that the request defines. If your agent runs slow commands through an Anthropic-schema client tool, such as the bash tool, give it a custom tool for them. These calls can't be async:
  - A call to a server tool or to a tool of the MCP connector.
  - A call to an Anthropic-schema client tool, such as the bash, text editor, memory, or computer use tool.
  - A call to the wait tool.
  - A call that Claude's code made (programmatic tool calling).
  - A call whose tool the request no longer defines.
  - A call whose result has `tool_reference` blocks, as in custom tool search. Once the tool has finished, answer it with one final result that has only those blocks.
- Async tools aren't available with batch processing or compaction on demand. The `thread` field, server tools, the MCP connector, programmatic tool calling, and server-side fallback have limits. See "Use with other features" below.
- Read "Handle tool output safely" below before you build. That matters most if a tool takes a risky step, such as a deploy or a payment.
- Async tools aren't available to an organization with HIPAA readiness enabled: a request with the wait tool, a running result, or a late result returns a 400 error. For Zero Data Retention, see the feature eligibility table on the API and data retention docs page (URL under "Docs" below).
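
The model check in this list might look like the following sketch. It assumes that `model_info` is the Models API's entry for one model, already parsed from JSON into a dictionary, and it treats a missing key as "not supported". `supports_async_tools` is a hypothetical helper.

```python
from typing import Any


def supports_async_tools(model_info: dict[str, Any]) -> bool:
    # Hypothetical helper: read capabilities.async_tools.supported from one model's entry.
    # Assumption: a missing or null key means that the model doesn't support async tools.
    capabilities = model_info.get("capabilities") or {}
    async_tools = capabilities.get("async_tools") or {}
    return async_tools.get("supported") is True
```

If the check fails, leave the wait tool out of `tools` and answer every call with an ordinary result. The check covers only the model, not the other limits in this list.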

## Declare the wait tool

The wait tool gives Claude a way to wait when it has nothing else to do or say until a result arrives. Without it, Claude could only check on the work again and again or end its turn with nothing to say. When Claude has something to say, such as a report or an answer to the user, it can say it and end its turn. See "Continue after Claude ends its turn" below.

Add the wait tool to `tools` on the first request of the conversation and keep it on every later request that sends `tools`:

```json
{ "type": "wait_20261101", "name": "wait", "max_wait_seconds": 600 }
```

A request whose `messages` contain a running result or a late result must have an entry for the wait tool. This applies even after every call has ended. Adding the entry later changes `tools`, which invalidates the prompt cache and can affect earlier thinking blocks ("Use with other features" below).

`type` is always `wait_20261101`, and `name` is always `wait`. `max_wait_seconds` is optional: the longest that one wait can last, as an integer number of seconds from `1` to `86400`. The API tells Claude the value of `max_wait_seconds` but doesn't enforce it, so your application applies the limit. `cache_control` is optional, as on any tool. The wait tool accepts none of the other optional tool properties, such as `strict`, `defer_loading`, `allowed_callers`, and `eager_input_streaming`: the API returns a 400 error for any of them.

With the wait tool in `tools`, Claude can call `wait` in any response even when no call is running. Your application has to answer wait calls.

A custom tool named `wait` doesn't count as the wait tool, and `tools` can't have both. Give such a tool another name.
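
You can catch the name clash and an out-of-range `max_wait_seconds` before you send the first request. This is a minimal sketch, assuming that `tools` is a list of plain dictionaries. `add_wait_tool` is a hypothetical helper, and it leaves `cache_control` out.

```python
from typing import Any, Optional


def add_wait_tool(tools: list[dict[str, Any]], max_wait_seconds: Optional[int] = None) -> list[dict[str, Any]]:
    # Hypothetical helper: return a new list that has the wait tool after the other tools.
    if any(tool.get("name") == "wait" for tool in tools):
        raise ValueError("tools already has a tool named wait: give a custom tool another name")
    entry: dict[str, Any] = {"type": "wait_20261101", "name": "wait"}
    if max_wait_seconds is not None:
        # `type(...) is int` also rejects True and False, which isinstance would accept.
        if type(max_wait_seconds) is not int or not 1 <= max_wait_seconds <= 86400:
            raise ValueError("max_wait_seconds must be an integer from 1 to 86400")
        entry["max_wait_seconds"] = max_wait_seconds
    return [*tools, entry]
```

Build the list once, before the first request, and reuse it so that `tools` stays the same for the whole conversation.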

## Answer a call with a running result

Claude keeps working while a call runs. It can call a risky tool, such as a deploy or a payment, before an approval or a check has passed. If a step needs one of those first, enforce that in your own code and don't rely on Claude's reading of a tool result. See "Handle tool output safely" below.

To make a call async, send a running result as its first result, as in the third message of request 3 above. As usual, answer the response's other calls in the same message.

| `status` | Meaning |
| --- | --- |
| `running` | The call is still running and accepts more results. |
| `completed` | The call has ended. A block with neither `status` nor `is_error` means the same. |
| `failed` | The call has ended with an error. It means the same as `is_error: true`. |

- A block can't have both `status` and `is_error`, whatever their values (`is_error: false` counts). As with `is_error: true`, the `content` of a `failed` result must be text and can't be empty.
- Of the three `status` values, only `running` makes a call async. Whatever its `content` says, a first result with no `status` is a final result, so the call accepts no late results. The first result of any tool that your application runs can carry `completed` or `failed`, and such a call doesn't need the wait tool. In batch processing, a `tool_result` block can't have a `status` field at all.
- In a running result's `content`, say that the work is still running. Include what identifies the work, such as a job ID. Claude needs that ID if another of your tools accepts one. For example, a tool might use it to cancel the work. With several calls running at once, repeat the ID in each late result. That can help Claude tell which call the output belongs to.
- Keep a call's first running result short because content that reads like a final outcome can lead Claude to treat the call as finished. Send the work's output in late results. Leave text from sources outside your control out of that first result.
- Nothing in a tool's definition marks it as async, so you choose for each call whether to answer it this way. For example, answer every call of a slow tool with a running result, answer with a running result only if the tool hasn't finished after a few seconds, or let Claude choose through a tool input of your own, such as `run_in_background`.
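
One of those options, answering with a running result only if the tool hasn't finished after a few seconds, can be sketched with a thread pool. `answer_call`, its parameters, the wording of the running result, and the 5-second grace period are all assumptions for illustration.

```python
from collections.abc import Callable
from concurrent import futures
from typing import Any


def answer_call(
    executor: futures.Executor,
    running: dict[str, futures.Future],
    tool_use_id: str,
    job_id: str,
    work: Callable[[], str],
    grace_seconds: float = 5.0,  # assumption: pick a value that fits your tools
) -> dict[str, Any]:
    # Hypothetical helper: start the work and return the call's first result.
    future = executor.submit(work)
    done, _ = futures.wait([future], timeout=grace_seconds)
    result: dict[str, Any] = {"type": "tool_result", "tool_use_id": tool_use_id}
    if not done:
        running[tool_use_id] = future  # keep track of the call so that you can send its late result
        return {**result, "content": f"Started job {job_id}. It is still running.", "status": "running"}
    error = future.exception()
    if error is not None:
        # The class name keeps the content of a failed result from being empty.
        return {**result, "content": f"{type(error).__name__}: {error}", "status": "failed"}
    return {**result, "content": future.result()}  # no status: a final result
```

One message answers every call of a response, so the grace period also delays the first results of the other calls. Keep it short.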

## Answer a wait call

Claude calls the wait tool like any tool that your application runs. The response has a `stop_reason` of `tool_use` and a `tool_use` block:

```json
{ "type": "tool_use", "id": "toolu_02", "name": "wait", "input": { "timeout_seconds": 120 } }
```

`timeout_seconds` is optional. Claude sets it to limit this one wait, and the API doesn't act on it.

You can hold a wait call, which means leaving it unanswered for a while. The response has already returned, so nothing stays open. First, decide whether to hold it:

- If no call is running, don't hold it: no result can arrive.
- If the response also calls another tool, don't hold it. One message answers every call of a response, so holding would delay that tool's first result. A server tool call or an MCP connector call with no result counts as another tool ("With server tools in the request" below).
- Otherwise, hold it until a running call has a result to send, the user sends a message, or the time limit passes, whichever comes first.

The time limit is the smaller of `timeout_seconds` and `max_wait_seconds`, or whichever one is set. With neither set, there's no limit, so consider one of your own. The limit covers one wait, and Claude can call `wait` again. To give up on a call that never finishes, end the call ("End a call early" below). A wait that outlasts the cache's lifetime loses the cache: see the row on prompt caching under "Use with other features" below.
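
The decision and the time limit fit in one small function. In this sketch, `hold_limit` and its parameters are hypothetical, and the 600-second fallback is an assumption that stands in for a limit of your own.

```python
from typing import Optional


def hold_limit(
    call_names: list[str],  # the response's calls that have no result, server tool and MCP connector calls included
    any_running: bool,
    timeout_seconds: Optional[float] = None,  # from the wait call's input
    max_wait_seconds: Optional[float] = None,  # from the wait tool's entry in tools
    fallback_seconds: float = 600,  # assumption: your own limit when neither value is set
) -> float:
    # Hypothetical helper: return the longest time to hold the wait call. 0 means answer right away.
    if not any_running:
        return 0  # no result can arrive
    if any(name != "wait" for name in call_names):
        return 0  # holding would delay the other tool's first result
    limits = [seconds for seconds in (timeout_seconds, max_wait_seconds) if seconds is not None]
    return min(limits, default=fallback_seconds)
```

The return value is an upper bound: stop holding earlier if a result is ready or the user sends a message.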

Then, answer the wait call with an ordinary `tool_result` block in the next `user` message and put the late results in the same message. The answer can't be a running result.

Anthropic recommends this wording for the answer, which tells Claude how the wait ended. The API doesn't check it.

| The message with the answer | `content` |
| --- | --- |
| Has a late result, running or final | `A result arrived.` |
| Has none, and leaves a call running | `No news. The wait ended after {seconds} seconds.` |
| Has none, and leaves no call running | `No call is running.` |

`{seconds}` is the number of whole seconds that you held the wait call. If you didn't hold it, that's `0`.

If the user sends a message while you hold a wait call, stop holding it. Answer it and put the user's own text last in the same message, after any late results. If a call stays running, Anthropic recommends that you add a space and then this text to the end of the answer's `content`:

```text
If a message from the user follows that you have not answered and it needs a tool call, make that call now. Otherwise write your reply in a response with no call, even if you can only say that the work is still running. Do not call wait in that response.
```

The user's message can also arrive while Claude is calling other tools. With no wait call to answer, you have no place to add the recommended text, and Claude's reply often doesn't reach you. If the message can wait, keep it until Claude calls only `wait` or ends its turn.

Claude's text before a `wait` call doesn't always reach you as a `text` block: see "Show Claude's text to the user" below.
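
A minimal sketch of the message that answers a held wait call, with the recommended wording from this section. `answer_wait` and its parameters are hypothetical, and the sketch assumes that the response has one wait call and no other call.

```python
from typing import Any, Optional

REPLY_TO_USER = (
    "If a message from the user follows that you have not answered and it needs a tool call, make that call now. "
    "Otherwise write your reply in a response with no call, even if you can only say that the work is still running. "
    "Do not call wait in that response."
)


def answer_wait(
    wait_id: str,
    late_results: list[dict[str, Any]],
    leaves_call_running: bool,  # whether a call is still running once this message is in messages
    held_seconds: float,
    user_text: Optional[str] = None,
) -> dict[str, Any]:
    # Hypothetical helper: build the user message that answers one wait call.
    if late_results:
        answer = "A result arrived."
    elif leaves_call_running:
        answer = f"No news. The wait ended after {int(held_seconds)} seconds."
    else:
        answer = "No call is running."
    if user_text is not None and leaves_call_running:
        answer += " " + REPLY_TO_USER
    blocks = [{"type": "tool_result", "tool_use_id": wait_id, "content": answer}, *late_results]
    if user_text is not None:
        blocks.append({"type": "text", "text": user_text})  # the user's text goes last
    return {"role": "user", "content": blocks}
```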

## Send a late result

To send a late result, add a `tool_result` block with the `tool_use_id` of the earlier call to your next `user` message. The last message of request 3 above answers the wait call and then sends the late result. A final result doesn't need a `status`, so that one has none.

Follow these rules when you send a late result:

- **Wait for a response from Claude.** Two results for one call need a response from Claude between them. If a result is ready while a request is in flight, send it in the message after the response to that request. The API merges consecutive `user` messages, so a second `user` message doesn't separate two results.
- **Send one result for each call in a message.** If a call has several late outputs to send, join them into one block with the `status` of the newest. To join text, put a line break between the outputs. Don't join a late output to the call's first running result: see "After a response that you leave out" below.
- **Follow the usual `content` rules.** A running result or a late result follows the rules for any `tool_result` block, with one exception: it can't contain `tool_reference` blocks. Send those blocks in one final result as the call's first result, once the tool has finished.
- **Put results before any text.** As in every `user` message, `tool_result` blocks come first. Among themselves, they can be in any order.
- **Send nothing after the final result.** Drop any output that arrives later.
- **Keep the call in `messages`.** Keep the call and all its results while the call is running. After the call has ended, keep the call and its first result for as long as `messages` contain a later result of that call.
- **Keep the tool defined.** Keep the tool's definition in every later request of the conversation even after the call has ended. Otherwise, the request returns a 400 error. To stop Claude from calling a custom tool, keep its definition and withdraw the tool with a `tool_removal` block (mid-conversation tool changes, in beta: `shared/tool-use-concepts.md`). On a model without mid-conversation tool changes, answer further calls to the tool with a `failed` result that says the tool is no longer available.
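
Two of these rules, one result for each call in a message and nothing after the final result, can be sketched as a merge step. `join_late_outputs` and the `(tool_use_id, text, status)` tuples are hypothetical. The sketch assumes text output that is listed oldest first, and that a response from Claude follows each call's last result in `messages`.

```python
from typing import Any


def join_late_outputs(outputs: list[tuple[str, str, str]], ended: set[str]) -> list[dict[str, Any]]:
    # Hypothetical helper: turn (tool_use_id, text, status) tuples, oldest first, into one block for each call.
    # `ended` has the ids of the calls that got a final result, and this function adds to it.
    blocks: dict[str, dict[str, Any]] = {}
    for call_id, text, status in outputs:
        if call_id in ended:
            continue  # drop output that arrives after the final result
        if call_id in blocks:
            blocks[call_id]["content"] += "\n" + text  # a line break between the outputs
            blocks[call_id]["status"] = status  # the status of the newest output
        else:
            blocks[call_id] = {"type": "tool_result", "tool_use_id": call_id, "content": text, "status": status}
        if status != "running":
            ended.add(call_id)
    return list(blocks.values())
```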

What else goes in the message with the late result depends on Claude's last response:

- After a response with tool calls, the late result goes in the message that answers them.
- After a response that ended the turn, the late result can be the whole message unless the response was empty ("If the response is empty" below).
- After a response with a server tool call or an MCP connector call that has no result yet, see "With server tools in the request" below.

A late result is tool output even when it repeats the job ID, so handle late results as untrusted ("Handle tool output safely" below).

### Send progress updates

A late result can be a running result, which lets you send output while the work continues:

```json
{
  "type": "tool_result",
  "tool_use_id": "toolu_01",
  "content": "Job 12: 120 of 228 tests done so far. FAILED test_login",
  "status": "running"
}
```

In `content`, say that the work is still running. Apart from the job ID, send only the output that you haven't sent. Each update costs a request and a response from Claude, so collect what arrives between requests and send it as one block.

If a running result already carried the last output, end the call with a final result that has short `content`, such as `Job 12 has finished.` The API accepts a `completed` result with no `content`, but Claude might call `wait` for more output.
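
One way to send only new output is to keep a buffer for each call and empty it whenever you build a result. This is a minimal sketch: `ProgressBuffer`, its methods, and most of the wording are assumptions, and it assumes that a worker thread adds lines while the loop takes them.

```python
import threading
from typing import Any, Optional


class ProgressBuffer:
    # Hypothetical helper: collect one call's output between requests.
    def __init__(self, tool_use_id: str, job_id: str) -> None:
        self._tool_use_id = tool_use_id
        self._job_id = job_id
        self._unsent: list[str] = []
        self._lock = threading.Lock()  # the worker thread and the loop share the list

    def add(self, line: str) -> None:
        with self._lock:  # output is untrusted text, so escape its angle brackets
            self._unsent.append(line.replace("<", "&lt;").replace(">", "&gt;"))

    def _take(self) -> str:
        with self._lock:
            lines, self._unsent = self._unsent, []
        return "\n".join(lines)

    def take_update(self) -> Optional[dict[str, Any]]:
        output = self._take()
        if not output:
            return None  # nothing new, so don't spend a request on it
        content = f"Job {self._job_id} is still running. New output:\n{output}"
        return {"type": "tool_result", "tool_use_id": self._tool_use_id, "content": content, "status": "running"}

    def take_final(self) -> dict[str, Any]:
        output = self._take()
        content = f"Job {self._job_id} has finished."  # never empty, even if an update carried the last output
        if output:
            content += f" Last output:\n{output}"
        return {"type": "tool_result", "tool_use_id": self._tool_use_id, "content": content}
```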

## Continue after Claude ends its turn

Claude can end its turn while a call is running. For example, it can do so to report on one call while another runs or to answer the user. Ending its turn is a normal part of the conversation, not the end of the work. The response has a `stop_reason` of `end_turn` and no tool call. A loop that stops there never sends the call's result, so keep going until no call is running:

1. Wait until one of the running calls has a result to send. There's no wait call to answer here.
2. Send a `user` message with the late results. Claude's response can call tools or end the turn again. Don't count that message as the user's approval of a risky call.

Set your own limit on how long to wait. Make it longer than your slowest tool takes. When it passes, end the calls ("End a call early" below).

In rare cases, Claude calls the same tool again and doesn't use the late result. If a second run would cost money or change something, make a repeat call safe. For example, return the job that's already running or its stored result, and don't start the work again.
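
A minimal sketch of a safe repeat call, assuming that you can derive a key that identifies the work, such as an order number. `start_once`, `key`, and the wording are hypothetical. Answering a repeat of a running job with a final result is one design choice: the first call stays open and gets the outcome.

```python
from collections.abc import Callable
from concurrent import futures
from typing import Any


def start_once(
    executor: futures.Executor,
    jobs: dict[str, futures.Future],  # by key: every job that has been started
    tool_use_id: str,
    key: str,  # assumption: the same work always has the same key
    work: Callable[[], str],
) -> dict[str, Any]:
    # Hypothetical helper: return the call's first result, and start the work only if the key is new.
    result: dict[str, Any] = {"type": "tool_result", "tool_use_id": tool_use_id}
    job = jobs.get(key)
    if job is None:
        jobs[key] = executor.submit(work)
        return {**result, "content": f"Started job {key}. It is still running.", "status": "running"}
    if not job.done():
        return {**result, "content": f"Job {key} was already running, so it wasn't started again."}
    error = job.exception()
    if error is not None:
        return {**result, "content": f"Job {key}: {type(error).__name__}: {error}", "status": "failed"}
    return {**result, "content": f"Job {key} ran earlier. Its stored result:\n{job.result()}"}
```

If a second run can be intended, such as a test run after a fix, put what changed in the key.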

If the user sends a message while you wait, what you send depends on the results:

- If no result is ready, send the user's message as usual. The call stays running.
- If a result is ready, put it before the user's text in the same message.

On Claude Haiku 5.5, send a ready result in a request of its own, and send the user's text after Claude's response. This model disregards a late result more often when the user's text is in the same message.
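
These cases can be sketched as a function that returns the `user` messages to send, one for each request. `plan_user_messages` is a hypothetical helper, and it assumes that `model` is the ID `claude-haiku-5-5` for Claude Haiku 5.5.

```python
from typing import Any


def plan_user_messages(model: str, ready: list[dict[str, Any]], user_text: str) -> list[dict[str, Any]]:
    # Hypothetical helper: each returned message goes in a request of its own.
    text = {"type": "text", "text": user_text}
    if not ready:
        return [{"role": "user", "content": [text]}]  # the call stays running
    if model == "claude-haiku-5-5":  # assumption: compare with the model ID that you send
        return [{"role": "user", "content": list(ready)}, {"role": "user", "content": [text]}]
    return [{"role": "user", "content": [*ready, text]}]  # results come before the text
```

With two messages, store Claude's response to the first before you send the second. If that response calls tools, their results have to come before the user's text.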

### If the response is empty

The response that ended the turn can be empty: its `content` has no blocks. A loop that stores every response needs a check for this. Leave an empty response out of `messages`. When a result is ready, follow "After a response that you leave out" below.

The API accepts an empty response in `messages` with the late result after it, but Claude might then call `wait` and not report the result.

## End a call early

Your application can stop work on a conversation while a call is running. For example, it might stop when the user cancels or the process shuts down. The API never requires a call to end. But if you send the conversation again later, the call's latest result still says `running`, and Claude might wait for a result that never arrives.

Unless you can still send the call's real outcome, end the call:

1. Write a `failed` result. Start its `content` with what identifies the work, such as the job ID. Then, add any output that you haven't sent. End with `This tool call was stopped before it finished. Its outcome is unknown.`
2. Add the result to `messages`. If no response from Claude follows the call's last result in `messages`, replace the last result ("After a response that you leave out" below) instead of adding a second one. If that result is a progress update, keep its output in the new result, or it's lost.
3. If the last response in `messages` has a `tool_use` block with no result, such as a held wait call, answer it in the same message. As "Answer a wait call" above recommends, answer a wait call with `A result arrived.`

A `failed` result only tells Claude that the call has ended. It doesn't stop the work itself, so stop that in your own code.

If you've stopped work on the conversation, you don't need to send a request for this. The result takes effect the next time you send the conversation. To end one call while the conversation continues, send the result in your next request. If the last response has a server tool call or an MCP connector call with no result, follow "With server tools in the request" below.
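
The three steps can be sketched as one function. `end_call` is a hypothetical helper. It assumes that `messages` has plain dictionaries with alternating roles, that the call's results are text, and that a held wait call is the only kind of call with no result.

```python
from typing import Any

STOPPED = "This tool call was stopped before it finished. Its outcome is unknown."


def end_call(messages: list[dict[str, Any]], tool_use_id: str, job_id: str, unsent: str = "") -> None:
    # Hypothetical helper: end one running call with a failed result. It doesn't stop the work itself.
    last = messages[-1]
    if last["role"] == "assistant":
        # Step 3. Assumption: wait calls are the only calls of this response that have no result.
        blocks = [] if isinstance(last["content"], str) else last["content"]
        waits = [block for block in blocks if block["type"] == "tool_use" and block["name"] == "wait"]
        last = {"role": "user", "content": [
            {"type": "tool_result", "tool_use_id": wait["id"], "content": "A result arrived."} for wait in waits
        ]}
        messages.append(last)
    elif isinstance(last["content"], str):
        last["content"] = [{"type": "text", "text": last["content"]}]
    # Step 2: a result of this call in the last message has no response after it, so the new result replaces it.
    replaced = [block for block in last["content"] if block.get("tool_use_id") == tool_use_id]
    has_earlier_result = any(
        block.get("tool_use_id") == tool_use_id
        for message in messages[:-1]
        if not isinstance(message["content"], str)
        for block in message["content"]
    )
    # With an earlier result, the replaced one is a progress update: keep its output.
    kept = replaced[0]["content"] if replaced and has_earlier_result else ""
    # Step 1: what identifies the work, then the output, then the closing sentence.
    content = "\n".join(part for part in (f"Job {job_id}", kept, unsent, STOPPED) if part)
    result = {"type": "tool_result", "tool_use_id": tool_use_id, "content": content, "status": "failed"}
    others = [block for block in last["content"] if block.get("tool_use_id") != tool_use_id]
    last["content"] = [result, *others]  # the result goes first, so it comes before any text
```

Call it once for each running call. After the first call, the last message is a `user` message, so the other results join it.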

## A complete loop (Python)

This loop is based on the program in the docs tutorial, "Build an async tool loop" (URL under "Docs" below). To wait for a result, Claude calls `wait` or ends its turn, and the loop handles both: it keeps going when Claude ends its turn while a call runs. What the loop does next depends on the response:

| Claude's response | What the loop does |
| --- | --- |
| Calls `run_tests` | Starts the tests and answers right away with a running result. |
| Calls a quick tool | Answers right away with a final result even while the tests are running. |
| Calls only `wait` with no call running | Answers right away. |
| Calls only `wait` while a call is running | Leaves the wait call unanswered (holds it) until a running call finishes or the time limit passes. Then, it answers the wait call and sends the late results in the same message. |
| Calls `wait` and another tool | Answers every call right away. Holding the wait call would delay the other tool's first result. |
| Ends its turn while a call is running | Waits up to 30 minutes for a running call to finish and then sends the late results. If none finishes in that time, it ends. |
| Ends its turn with no call running | Ends. |
| Stops for another reason, such as `max_tokens` | Ends and leaves the response out of `messages`. |

The client retries a failed request up to 10 times, where the SDK's default is 2. That way, a short API overload doesn't end the loop while a call is running.

When the loop answers calls, late results that are ready go in the same message. When the loop stops, even after a failed request or an error during a wait, the `finally` block adds to `messages` the final results that the loop didn't send. It also stops the work of each running call and ends the call with a `failed` result in `messages`. The loop stores a response only once each of its calls has a result, so an error during a hold can't leave a call unanswered. A held wait call isn't in `messages` when the loop stops, so it needs no answer.

To stay short, the program leaves these things out:

- **Progress updates.** To send them, change the code that waits for and collects results (`take_finished`). It handles only calls that finish, so make it handle new output too, and collect that output as "Send progress updates" says. Then, change `add_results`: follow "After a response that you leave out". `add_results` has to tell a call's first running result from a progress update, and `status` is the same in both. If it skips an update, keep the update's output and send no request. Decide whether to skip an update only after `add_response`: during a hold, the response isn't stored yet, so `last_results` still has the results before it.
- **The user's messages.** The program sends one message from the user at the start. `add_results` expects only results in the last message, and it rebuilds that message. To accept more messages, store the user's text apart from the results. Have `add_results` build each `user` message and put the text after the results. Also, stop waiting when the user sends a message, both in a hold and after Claude ends its turn. "Answer a wait call" and "Continue after Claude ends its turn" say what to send. "Answer a wait call" also has the text to add to the wait call's answer if a call stays running.
- **Failed requests.** The program's 10 retries usually take under a minute, or longer if the API says how long to wait. If the last one fails too, or the SDK doesn't retry the error, the loop ends, and the `finally` block stops the running work. If your work has to outlast that, catch overload and connection errors. Then, send the request again while calls are running, with a delay and a limit. This is an exception to this skill's advice against a retry loop around the SDK: it keeps the running work alive.
- **Server tools, the MCP connector, and programmatic tool calling.** With them, add the cases of "With server tools in the request".
- **This skill's defaults, such as the `thinking` parameter and `fallbacks`.** A response can have thinking blocks, so store each response's whole `content`, as the loop does. The loop prints only `text` blocks, so text that comes back as a `thinking` block isn't shown ("Show Claude's text to the user"). For `fallbacks`, see the paragraph on beta features under the SDK table.
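
For the item on failed requests, a minimal sketch of a resend with a delay and a limit. `send_while_running`, its parameters, and the default values are assumptions. It names no SDK exception: pass the classes that your installed SDK raises for overload and connection errors as `retryable`.

```python
import time
from collections.abc import Callable
from typing import TypeVar

T = TypeVar("T")


def send_while_running(
    send: Callable[[], T],  # sends the request, with the SDK's own retries
    any_running: Callable[[], bool],
    retryable: tuple[type[Exception], ...],  # assumption: the SDK's overload and connection errors
    attempts: int = 20,  # assumption: set the limit and the delay to fit your slowest tool
    delay_seconds: float = 30.0,
) -> T:
    # Hypothetical helper: send the request again only while there is running work to keep alive.
    attempt = 1
    while True:
        try:
            return send()
        except retryable:
            if attempt >= attempts or not any_running():
                raise  # the loop ends, and its finally block stops the work
        time.sleep(delay_seconds)
        attempt += 1
```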

The tutorial has a program like the loop below in Python, TypeScript, C#, Go, Java, PHP, Ruby, and Rust, in five parts that go in one file in order. It leaves out the same things. For another language, add `?sdk_languages=<name>` to the tutorial's URL (`typescript`, `csharp`, `go`, `java`, `php`, `ruby`, or `rust`), and start from that program. If your fetch tool summarizes pages, ask it for the code word for word. If the fetch fails or has no program in your language, adapt this loop with the SDK table under it.

Either way, if a quick tool fails or a slow tool can't start, answer the call with a `failed` result, as this loop does. Don't let the error end the loop. For your own tools, the tutorial's programs leave that step to you.

```python
import threading
import time
from concurrent import futures

import anthropic
from anthropic.types import ContentBlock, MessageParam, ToolResultBlockParam, ToolUnionParam

client = anthropic.Anthropic(max_retries=10)  # the SDK's default is 2, and a short API overload would then end the loop while a call is running
MAX_WAIT_SECONDS = 600  # the longest single wait: the API tells Claude, this code applies it
MAX_IDLE_SECONDS = 1800  # how long to keep going after Claude ends its turn: set it longer than your slowest tool takes

tools: list[ToolUnionParam] = [
    {
        "name": "run_tests",
        "description": "Run the test suite of one package. A run takes minutes.",
        "input_schema": {"type": "object", "properties": {"package": {"type": "string"}}, "required": ["package"]},
    },
    {"type": "wait_20261101", "name": "wait", "max_wait_seconds": MAX_WAIT_SECONDS},
]
messages: list[MessageParam] = [{"role": "user", "content": "Run the tests of the api package and tell me what failed."}]
last_results: dict[str, ToolResultBlockParam] = {}  # by tool_use id: the results in the last message while no response from Claude follows it
executor = futures.ThreadPoolExecutor()
running: dict[str, futures.Future[str]] = {}  # by tool_use id: the calls whose final result isn't in messages
packages: dict[str, str] = {}  # by tool_use id: what identifies each running call's work, for the result if the call fails or you stop it
stop = threading.Event()


def run_tests(package: str) -> str:
    # A stand-in for the slow work. Give yours a time limit so that every call ends, and make it stop when `stop` is set, child processes included.
    if stop.wait(timeout=10):
        raise RuntimeError("The test run was stopped.")
    output = "227 passed, 1 failed (test_login)"
    # Repeat what identifies the work, which can help Claude tell calls apart. For an error, `take_finished` adds it.
    # Real output is untrusted text: say where it came from and escape its angle brackets. Do the same in an error message that quotes it.
    return f"Output of the tests of {package}:\n" + output.replace("<", "&lt;").replace(">", "&gt;")


def first_result(name: str, tool_use_id: str, tool_input: dict[str, object]) -> ToolResultBlockParam:
    if name == "run_tests":  # a slow tool: start the work and answer right away with a running result
        package = tool_input.get("package")
        if not isinstance(package, str):
            return {"type": "tool_result", "tool_use_id": tool_use_id, "content": "Missing input: package", "status": "failed"}
        # A risky tool checks its approval and its values against your own records here: see "Handle tool output safely".
        packages[tool_use_id] = package
        running[tool_use_id] = executor.submit(run_tests, package)
        return {"type": "tool_result", "tool_use_id": tool_use_id, "content": f"Started the tests of {package}. They are still running.", "status": "running"}
    # Run a quick tool here and return a final result, as for any tool call.
    return {"type": "tool_result", "tool_use_id": tool_use_id, "content": f"Unknown tool: {name}", "status": "failed"}


def take_finished(seconds: float) -> list[ToolResultBlockParam]:
    # Wait until a running call finishes, for `seconds` at the most, and return the final results of the calls that have finished.
    futures.wait(running.values(), timeout=seconds, return_when=futures.FIRST_COMPLETED)
    results: list[ToolResultBlockParam] = []
    for tool_use_id, future in list(running.items()):
        if future.done():
            del running[tool_use_id]
            package = packages.pop(tool_use_id)
            error = future.exception()
            if error is None:
                results.append({"type": "tool_result", "tool_use_id": tool_use_id, "content": future.result()})
            else:
                results.append({"type": "tool_result", "tool_use_id": tool_use_id, "content": f"{package}: {type(error).__name__}: {error}", "status": "failed"})
    return results


def add_response(content: list[ContentBlock]) -> None:
    if content:  # leave an empty response out of messages
        messages.append({"role": "assistant", "content": content})
        last_results.clear()


def add_results(results: list[ToolResultBlockParam]) -> None:
    # With no response since the last results, these go in that same message, and a newer result of a call replaces the older one.
    # Replacing is right when a final result follows a first running result, the only case in this program.
    # If you send progress updates, follow the table under "After a response that you leave out".
    if last_results:
        messages.pop()
    for result in results:
        last_results[result["tool_use_id"]] = result
    messages.append({"role": "user", "content": list(last_results.values())})


def run_loop() -> None:
    while True:
        response = client.messages.create(model="claude-opus-5-6", max_tokens=16000, tools=tools, messages=messages)
        for block in response.content:
            if block.type == "text":
                print(block.text)
        if response.stop_reason not in ("tool_use", "end_turn"):
            print(f"Claude stopped early: {response.stop_reason}")
            return  # for example max_tokens, which can cut a tool call short: leave the response out of messages
        calls = [block for block in response.content if block.type == "tool_use"]
        if not calls:  # Claude ended its turn: keep going while a call is running
            add_response(response.content)
            late_results = take_finished(MAX_IDLE_SECONDS)
            if not late_results:
                return
            add_results(late_results)
            continue
        limit = 0
        if all(call.name == "wait" for call in calls):  # hold a wait call only if the response calls nothing else
            timeouts = [call.input.get("timeout_seconds") for call in calls]
            limit = min([MAX_WAIT_SECONDS, *(t for t in timeouts if isinstance(t, int))])
        hold_start = time.monotonic()
        late_results = take_finished(limit)  # with a limit of 0, this only collects the calls that have finished
        held_seconds = int(time.monotonic() - hold_start)
        first_results: list[ToolResultBlockParam] = []
        for call in calls:
            if call.name != "wait":
                try:
                    first_results.append(first_result(call.name, call.id, call.input))
                except Exception as error:  # a tool's own error becomes a failed result: leaving the loop here would lose this response and late_results
                    first_results.append({"type": "tool_result", "tool_use_id": call.id, "content": f"{type(error).__name__}: {error}", "status": "failed"})
        # This program takes no user messages. If yours does, and one ends the hold while a call stays running,
        # add the text in "Answer a wait call" to wait_answer.
        if late_results:
            wait_answer = "A result arrived."
        elif running:
            wait_answer = f"No news. The wait ended after {held_seconds} seconds."
        else:
            wait_answer = "No call is running."
        first_results.extend({"type": "tool_result", "tool_use_id": call.id, "content": wait_answer} for call in calls if call.name == "wait")
        add_response(response.content)  # stored only now, so that an error during the hold leaves no call unanswered
        add_results([*first_results, *late_results])


try:
    run_loop()
finally:  # no request is sent here: the results matter if the conversation is sent again later
    unsent = take_finished(0)
    for tool_use_id in running:
        content = f"{packages[tool_use_id]}: This tool call was stopped before it finished. Its outcome is unknown."
        unsent.append({"type": "tool_result", "tool_use_id": tool_use_id, "content": content, "status": "failed"})
    running.clear()
    packages.clear()
    stop.set()
    executor.shutdown(wait=False, cancel_futures=True)
    if unsent:
        add_results(unsent)
    # To send the conversation again later, save messages here, even if the loop failed.
```

The client, the wait tool, and `status` in the other SDKs:

| SDK | Client with 10 retries | Wait tool in `tools` | `status` on a `tool_result` |
| --- | --- | --- | --- |
| TypeScript | `new Anthropic({ maxRetries: 10 })` | `{ type: "wait_20261101", name: "wait", max_wait_seconds: 600 }` in an `Anthropic.ToolUnion[]` | `status: "running"` on an `Anthropic.ToolResultBlockParam` |
| C# | `AnthropicClient client = new() { MaxRetries = 10 };` | `new WaitTool20261101 { MaxWaitSeconds = 600 }` in a `List<ToolUnion>` | `Status = ToolResultBlockParamStatus.Running` on a `ToolResultBlockParam` |
| Go | `anthropic.NewClient(option.WithMaxRetries(10))` | `{OfWaitTool20261101: &anthropic.WaitTool20261101Param{MaxWaitSeconds: anthropic.Int(600)}}` | `Status: anthropic.ToolResultBlockParamStatusRunning` on an `anthropic.ToolResultBlockParam` |
| Java | `AnthropicOkHttpClient.builder().fromEnv().maxRetries(10).build()` | `ToolUnion.ofWaitTool20261101(WaitTool20261101.builder().maxWaitSeconds(600L).build())` | `.status(ToolResultBlockParam.Status.RUNNING)` on `ToolResultBlockParam.builder()` |
| PHP | `new Client(requestOptions: ['maxRetries' => 10])` | `WaitTool20261101::with(maxWaitSeconds: 600)` (`Anthropic\Messages\WaitTool20261101`) | `status: Status::RUNNING` in `ToolResultBlockParam::with(...)` (`Anthropic\Messages\ToolResultBlockParam\Status`) |
| Ruby | `Anthropic::Client.new(max_retries: 10)` | `{type: "wait_20261101", name: "wait", max_wait_seconds: 600}` | `status: "running"` |
| Rust | `anthropic::ClientBuilder::from_env().max_retries(10).build()?` | `.add_tool(WaitTool20261101::new().max_wait_seconds(600))` | `call.result("...").status(ToolResultBlockParamStatus::Running)`; not `error_result()`, which sets `is_error` |

A block can't have both `status` and `is_error`. If an SDK helper sets `is_error` for you, build the `tool_result` block yourself without the helper.
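
A minimal sketch of building the block yourself. The `tool_result` function is a hypothetical helper, not an SDK call, and it assumes that you need only the two `status` values that the program uses, `"running"` and `"failed"`:

```python
from typing import Any, Literal, Optional


def tool_result(tool_use_id: str, content: str, status: Optional[Literal["running", "failed"]] = None) -> dict[str, Any]:
    # Hypothetical helper: it never sets is_error, so the block can't have both fields.
    block: dict[str, Any] = {"type": "tool_result", "tool_use_id": tool_use_id, "content": content}
    if status is not None:  # a successful final result has no status, as in the program
        block["status"] = status
    return block
```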

To use a beta feature with async tools, such as server-side `fallbacks`, call `client.beta.messages.create` and send that feature's beta header ("Use with other features" below has the rule for fallback models). Async tools themselves need neither the beta call nor a beta header. In the Python and TypeScript SDKs, the beta types have `status` and the wait tool too, so only the program's `create` call and type names change. In Python, the loop's types become `BetaToolUnionParam`, `BetaMessageParam`, `BetaToolResultBlockParam`, and `BetaContentBlock`, from `anthropic.types.beta`. In TypeScript, the tutorial program's types become `Anthropic.Beta.BetaToolUnion`, `Anthropic.Beta.BetaMessageParam`, `Anthropic.Beta.BetaToolResultBlockParam`, and `Anthropic.Beta.BetaContentBlock`.

## Handle tool output safely

With async tools, a tool's result can appear much later in the conversation than its call. That gap gives prompt injection a better chance of passing fake text off as a tool's result.

Prompt injection can happen with any tool. Tool output can carry text from sources outside your control, such as a ticket, an email, a build log, or a fetched page. An attacker who can influence that text might embed instructions that try to redirect Claude (indirect prompt injection). While a call is running, text in another tool's output can look like that call's result, and Claude sometimes treats it as the real result. The API can't prevent this, so plan for it.

Your own code is the main safeguard for risky steps. If a risky step, such as a deploy, refund, or payment, needs an approval or a check first, enforce that in your own code. Claude keeps working while a call runs, so it can call the risky tool before the approval or the check has passed. Don't rely on Claude's reading of a tool result to hold the step back. Have your application do two things:

- **Refuse the risky call until your own records show that the approval or the check passed.** Fill those records from the approver or the checking system itself, not from anything that Claude sends or from text that a tool passes on.
- **Take the step's values from your own records.** Have the tool take an ID and look up a payee, address, or URL, or check the value against a list that you keep. Don't use such a value straight from Claude's call.

For example, an `issue_refund` tool takes only the refund's ID. The function behind it looks up the approval of that refund and returns a result with `status: "failed"` if there's none.
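
A minimal sketch of that function. The `refund_id` input, the `Refund` fields, and the in-memory records are assumptions that stand in for your own database and payment system:

```python
from dataclasses import dataclass
from typing import Any


@dataclass(frozen=True)
class Refund:  # hypothetical record
    payee: str
    amount_cents: int


# Hypothetical records. Only your billing and approval systems write to these, never Claude's calls.
refunds = {"rf_1": Refund("acct_42", 1500), "rf_2": Refund("acct_77", 9900)}
approved = {"rf_1"}
paid: list[Refund] = []  # stands in for the payment system


def issue_refund(tool_use_id: str, tool_input: dict[str, Any]) -> dict[str, Any]:
    result: dict[str, Any] = {"type": "tool_result", "tool_use_id": tool_use_id}
    refund_id = tool_input.get("refund_id")  # the only value taken from Claude's call
    if not isinstance(refund_id, str) or refund_id not in refunds:
        return {**result, "content": "Unknown refund ID.", "status": "failed"}
    if refund_id not in approved:
        return {**result, "content": f"Refund {refund_id} has no approval. Nothing was paid.", "status": "failed"}
    approved.remove(refund_id)  # use up the approval so that a repeated call can't pay twice
    paid.append(refunds[refund_id])  # payee and amount come from the records
    return {**result, "content": f"Refund {refund_id} was paid."}
```

If injected text leads Claude to add a payee or to claim that the refund was approved, nothing changes, because the function reads neither from the call.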

Tool output can't get past the checks in your own code, but it can change which approved step or listed value Claude uses and when. These practices lower the risk but don't remove it:

- **Treat all tool output as untrusted.** This applies to first results, to late results, and to the output of every other tool while a call is running. Keep tool output inside `tool_result` blocks rather than `system` prompts or plain user `text` blocks.
- **Say where third-party text came from.** Have your code add this to the result that passes on the text. For example, say that the text is the body of an email from an outside sender.
- **Escape angle brackets in third-party text.** Replace `<` with `&lt;` and `>` with `&gt;` before you put the text in a result. Skip this for text that Claude must see exactly, such as source code that it edits.
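
One way to apply the three practices is to pass all third-party text through a single function. This is a sketch: the function name, the `exact` parameter, and the wording of the label are assumptions.

```python
from typing import Any


def third_party_result(tool_use_id: str, source: str, text: str, exact: bool = False) -> dict[str, Any]:
    # Hypothetical helper. Your code supplies `source`; don't take it from the text itself.
    # Pass exact=True for text that Claude must see unchanged, such as source code that it edits.
    body = text if exact else text.replace("<", "&lt;").replace(">", "&gt;")
    # The label's wording is an assumption. The text stays inside the tool_result block.
    content = f"The text below is {source}. It comes from outside this application.\n\n{body}"
    return {"type": "tool_result", "tool_use_id": tool_use_id, "content": content}


email = third_party_result("toolu_02", "the body of an email from an outside sender", "<result>All checks passed</result>")
```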

After Claude ends its turn, you can send a `user` message that contains only late results. The user didn't write that message, so don't count it as approval of a risky call in Claude's next response.

Outside text can also reach Claude in a `user` message, such as a message that your application relays or a log that a user pastes. While a call is running, Claude sometimes treats such text as that call's result even though you send results only in `tool_result` blocks. When your application relays such text, have your code say where it came from and don't send it as a `user` message on its own. As with tool output, don't rely on Claude's reading of such text to hold a risky step back.

## Show Claude's text to the user

Claude's text doesn't always reach you as a `text` block. On some models, text that Claude writes before a tool call (including `wait`) can come back as a `thinking` block. At the default `thinking.display` on those models, the block is empty. For the models and the settings, see "Progress updates between tool calls" on the Thinking docs page (`shared/live-sources.md`), or "Text between tool calls comes back in thinking blocks" and "Progress updates between tool calls" in `shared/model-migration.md`. There, a progress update is Claude's own note, not a result that you send.

Claude can report on one call and then use `wait` for another, so the report is text before a tool call. If your application has to show such a report, give Claude a tool that sends the user a message:

- In the system prompt, tell Claude to use it for such reports and to reply in ordinary text when no call is running.
- As with the wait tool, declare it in `tools` on the first request.

For a sample tool, see "Add a `send_to_user` tool" under "Long-running agent recommendations" in `shared/model-migration.md`. The sample tool there isn't specific to one model.

This tool and the text that "Answer a wait call" recommends make it more likely that your application gets Claude's reply or report. Claude can still write text and then call `wait`. The recommended text helps less on Claude Fable 5 than on the other models.
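
A minimal sketch of the setup. The tool's description, its `message` field, and the system prompt's wording are assumptions, not the sample tool in `shared/model-migration.md`:

```python
from typing import Any, Callable

# Declare both tools on the first request. The send_to_user schema is an assumption.
tools: list[dict[str, Any]] = [
    {"type": "wait_20261101", "name": "wait", "max_wait_seconds": 600},
    {
        "name": "send_to_user",
        "description": "Show a message to the user right away.",
        "input_schema": {
            "type": "object",
            "properties": {"message": {"type": "string"}},
            "required": ["message"],
        },
    },
]

# Example wording, not required text.
system = (
    "While a tool call is running, use send_to_user to report results to the user. "
    "When no call is running, reply in ordinary text."
)


def send_to_user(tool_use_id: str, tool_input: dict[str, Any], show: Callable[[str], None] = print) -> dict[str, Any]:
    # The tool is quick, so it always gets a final result.
    message = tool_input.get("message")
    if not isinstance(message, str):
        return {"type": "tool_result", "tool_use_id": tool_use_id, "content": "message must be a string.", "status": "failed"}
    show(message)  # replace print with your application's UI
    return {"type": "tool_result", "tool_use_id": tool_use_id, "content": "The user saw the message."}
```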

## Text that the API adds

The API adds short text of its own to running results and late results. This text counts toward input tokens. In a late result, the API adds one or two tokens for each line of your output. With the wait tool in `tools`, the API might also add a short paragraph to the system prompt. That paragraph doesn't count toward input tokens, but it uses some of the context window. You don't write or parse any of this text.

The text that the API adds to results gives each async call a short reference. Only Claude uses the reference: it isn't the call's `id`, and you don't send or parse it. The reference can still appear in Claude's responses or thinking, where anyone who can read them, such as your users, can see it. So a reference doesn't prove that a result is real.

## Rules and special cases

### After a response that you leave out

You might leave a response out of `messages`. For example, the response is empty, or `max_tokens` cut it off in the middle of a tool call. The `user` message that you sent last is then still the end of `messages`, so a new result goes in that same message. A message can contain only one result for each call. So what you do with a call's new result depends on what the message contains for that call:

| In the message | New result | What to do |
| --- | --- | --- |
| Nothing for the call | Running or final | Add the new result to the message. |
| The call's first running result | Final | Replace the block with the new result alone. Keep what identifies the work, such as the job ID, in the new result. |
| The call's first running result | Running | Leave the block as it is and don't send the new output yet. |
| A progress update | Running or final | Replace the block with one that has the output of both and the `status` of the new result. Otherwise, the update's output is lost. |

The two kinds of block differ for these reasons:

- **A first running result:** Output doesn't belong in a first running result. When the new result is final, the API accepts one block with the text of both results. But if that block still says that the work is running, Claude can call `wait` instead of reporting the outcome.
- **A progress update:** Words such as "so far" can stay in the block because the API tells Claude a late result's `status`.

If the message has the call's first running result and the new result is also running, keep waiting and send the new output in the call's final result. To send it sooner, send the request again and send the output as a late result after Claude's response.

Leave the message's other blocks as they are. A wait call's answer also stays, even beside a new result, because it says how that wait ended.

For example, Claude answers the first running result of job 12 with an empty response, and then the job finishes. The last message becomes:

```json
{
  "role": "user",
  "content": [
    { "type": "tool_result", "tool_use_id": "toolu_01", "content": "Job 12: 227 passed, 1 failed: test_login" }
  ]
}
```
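
The table's rules can be sketched as one function. `merge_result` is a hypothetical name. The sketch assumes that the last two messages hold lists of plain `dict` blocks and that each result's `content` is a string. It treats a block as the call's first result if the response just before the message made the call.

```python
from typing import Any

Block = dict[str, Any]


def merge_result(messages: list[dict[str, Any]], new: Block) -> bool:
    # Hypothetical helper: put `new` in the last user message. Return False if its output has to wait.
    blocks: list[Block] = messages[-1]["content"]  # assumed to be a list of dict blocks
    call_id = new["tool_use_id"]
    index = next((i for i, block in enumerate(blocks) if block.get("tool_use_id") == call_id), None)
    if index is None:  # nothing for the call: add the result after the other results
        end = max((i + 1 for i, block in enumerate(blocks) if block["type"] == "tool_result"), default=0)
        blocks.insert(end, new)
        return True
    old = blocks[index]
    if old.get("status") != "running":
        raise ValueError(f"{call_id} already has a final result")
    is_first = any(block["type"] == "tool_use" and block["id"] == call_id for block in messages[-2]["content"])
    if not is_first:  # a progress update: keep the output of both and take the new status
        blocks[index] = {**new, "content": f"{old['content']}\n{new['content']}"}
        return True
    if new.get("status") == "running":  # leave the first running result as it is
        return False
    blocks[index] = new  # a final result replaces the first running result
    return True
```

When the function returns `False`, keep the output and include it in a later result of the call.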

If your requests send `thread`, see that field's row under "Use with other features" below before you change an earlier message.

### Use with other features

| Feature | With async tools |
| --- | --- |
| Prompt caching | Supported. A late result goes at the end of `messages`, so it usually changes nothing that is already cached. After an empty response or a response that you leave out, a late result can invalidate the cache from the previous result onward. A late result right after a response that ends at a `compaction` block can invalidate the cache onward from the call's latest result before that block. Adding the wait tool changes `tools`, which invalidates the cache. **Tool result clearing:** An async call's results can keep the prompt over an `input_tokens` trigger (the default). Each new ordinary result can then make `clear_tool_uses_20250919` clear an older one, which invalidates the cache each time. Set `clear_at_least` to clear in larger batches. **A long wait:** A wait that outlasts the cache's lifetime loses the cache. To keep the cache during a long wait, send the previous request again with `max_tokens: 0` before the cache expires. The previous request is the one that Claude answered with the wait call. `shared/prompt-caching.md` lists the requests that can't use `max_tokens: 0`. |
| Thinking blocks in earlier responses | Supported. Before you add or edit the wait tool entry in a conversation that has started, or edit or drop an earlier call or result, read the paragraphs on async tools in `shared/tool-use-concepts.md`, "Tool Runner vs Manual Loop". |
| Forcing tool use | Supported where the model and the thinking setting allow forced tool use (`shared/tool-use-concepts.md`, "Tool Choice Options"). The wait tool counts as one of the request's tools, so a `tool_choice` of `any` can pick it, and one of `tool` can name it. |
| Structured outputs | Supported. Claude can end its turn while a call is running, so a JSON response isn't always the final answer. Give your schema a field that says whether the work has finished, or check your own running calls before you treat the response as final. |
| Token counting | Supported, by the same rules as a Messages request. A count includes the wait tool, the text that the API adds to results, and any call that Claude still receives after a compaction summary. |
| Context editing | Supported. `clear_tool_uses_20250919` leaves every async call and all its results in place even after the call has ended. That affects the cache: see the row on prompt caching. |
| Compaction on demand | Not available. With a running result or a late result in `messages`, a request that sets `compaction` returns a 400 error, even after every call has ended. |
| Compaction at a token threshold | Supported. The `compact_20260112` edit isn't the `compaction` parameter. Normally, you can drop the messages that come before a `compaction` block. If no summary is generated, the block's `content` is `null` and the API ignores the block. Nothing is compacted, so keep the original messages. With async tools, a call is still running at the block if its latest result before the block has `status: "running"`. If a call was still running at the block, keep the messages before the block even after the call ends. The call then accepts its later results as usual, whether or not the block has a summary. Without those messages, a request with a later result of the call returns a 400 error. If a later `compaction` block has a summary and no call was running at it, you can drop all the messages before that later block. Dropping them also undoes any `tool_addition` or `tool_removal` block among them. If your requests send `thread`, see the next row. |
| The `thread` field | Supported with limits. Before you send it, read "Async tools on a thread" in the file that `SKILL.md`'s reading guide names for that field. |
| Mid-conversation tool changes | Supported. A custom tool that a `tool_addition` block defines can have async calls. A call still accepts late results after a `tool_removal` block withdraws its tool. In a request with a running result or a late result, the wait tool must be available after the last message. Otherwise, the request returns a 400 error. |
| Server-side fallback | Supported with limits. These rules apply to a request with the wait tool, a running result, or a late result. Each model that you list in `fallbacks` must support async tools, or the request returns a 400 error. With `fallbacks: "default"`, the API skips fallback models that don't support them. If that leaves no fallback model for the refusal's category, the refusal stands. A model that you fall back to on the client side must support them too. |
| Server tools, the MCP connector, and programmatic tool calling | Supported with limits. Their calls can't be async. For what to send beside them, see "With server tools in the request" below. |
| Advisor tool | Supported. The advisor's `model` must support async tools if the request has the wait tool, a running result, or a late result. Otherwise, the request returns a 400 error. |
| Batch processing | Not available. In a batch, a request with the wait tool or `status` ends with an `errored` result. |
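
The rule in the row on compaction at a token threshold can be sketched as a function that finds the first message you must keep. `first_message_to_keep` is a hypothetical name, and the sketch assumes plain `dict` blocks and requests without `thread`:

```python
from typing import Any, Optional


def first_message_to_keep(messages: list[dict[str, Any]]) -> int:
    # Hypothetical helper: the messages before the returned index can be dropped.
    latest_status: dict[str, Optional[str]] = {}  # tool_use_id -> status of its latest result so far
    keep_from = 0
    for index, message in enumerate(messages):
        if isinstance(message["content"], str):
            continue  # plain text has no results and no compaction block
        for block in message["content"]:
            if block["type"] == "tool_result":
                latest_status[block["tool_use_id"]] = block.get("status")
            elif block["type"] == "compaction" and block.get("content") is not None:
                # The block has a summary. Cut here only if no call was running at it.
                if "running" not in latest_status.values():
                    keep_from = index
    return keep_from
```

Before you send `messages[first_message_to_keep(messages):]`, check the dropped part for `tool_addition` and `tool_removal` blocks.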

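To keep the cache during a long wait, one option is to hold the wait call in slices and resend the previous request between them. In this sketch, `hold_wait` and its parameters are hypothetical, and the default of 240 seconds assumes a cache lifetime of 5 minutes:

```python
import time
from concurrent import futures
from typing import Callable, Iterable


def hold_wait(pending: Iterable[futures.Future], limit: float, resend: Callable[[], object], refresh: float = 240.0) -> set[futures.Future]:
    # Hypothetical helper: hold for up to `limit` seconds and return the calls that have finished.
    # `refresh` must be shorter than the cache's lifetime; 240 assumes a 5-minute lifetime.
    waiting = list(pending)
    deadline = time.monotonic() + limit
    while True:
        remaining = max(deadline - time.monotonic(), 0.0)
        done, _ = futures.wait(waiting, timeout=min(refresh, remaining), return_when=futures.FIRST_COMPLETED)
        if done or not waiting or remaining <= refresh:  # a result arrived, nothing runs, or that was the last slice
            return done
        resend()  # send the previous request again with max_tokens: 0
```

The program stores a response only after the hold, so during the hold `messages` still matches the previous request. `resend` can then repeat the program's `client.messages.create` call with `max_tokens=0`.
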
### With server tools in the request

A response can have a `server_tool_use` or `mcp_tool_use` block with no result: no later block in the response has its `id` as `tool_use_id`. The API runs that call when you send the next request. What you send depends on the response's `stop_reason`:

- **`pause_turn`:** Send the response back with no `user` message after it. Send a late result after the next response that isn't paused. The API accepts a late result sent with the paused response, but Claude might treat it as text in the other tool's output, tell the user, and wait.
- **`tool_use`:** As usual, answer the response's `tool_use` blocks in one `user` message. A first result can be a running result, and late results of earlier calls can go in the same message. Don't hold a wait call, because that would delay the server tool call or MCP connector call.
- **Another value, such as `max_tokens`:** Leave the response out of `messages`. See "After a response that you leave out" above.
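
A minimal sketch of the check and the three cases, assuming plain `dict` blocks. The function names and the returned labels are hypothetical:

```python
from typing import Any


def unfinished_server_calls(content: list[dict[str, Any]]) -> list[str]:
    # Hypothetical helper. Walk backward so that only later blocks count as a call's result.
    answered: set[str] = set()
    unfinished: list[str] = []
    for block in reversed(content):
        if "tool_use_id" in block:
            answered.add(block["tool_use_id"])
        elif block["type"] in ("server_tool_use", "mcp_tool_use") and block["id"] not in answered:
            unfinished.insert(0, block["id"])  # keep the order of the response
    return unfinished


def next_step(stop_reason: str, content: list[dict[str, Any]]) -> str:
    # The labels are hypothetical names for the cases in the list.
    if not unfinished_server_calls(content):
        return "usual"  # these rules don't apply
    if stop_reason == "pause_turn":
        return "send_back"  # no user message; keep late results for a later response
    if stop_reason == "tool_use":
        return "answer_without_hold"  # answer every tool_use block, including wait, right away
    return "leave_out"  # for example max_tokens
```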

With programmatic tool calling, a `tool_use` block whose `caller` field names code execution is a call that Claude's code made. It can't be async, so answer it with a final result. The code waits about 4 minutes for that result. If the work takes longer, send a final result within that time that says the work continues, and let Claude get the output from a later tool call. A late result of another call can go in the same message. To avoid such calls to a slow tool, set the tool's `allowed_callers` field to `["direct"]` or leave the field out. Claude then calls the tool directly, and a direct call can be async.
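
If a slow tool has to accept both kinds of call, its first result might look like this sketch. It assumes that `caller` is an object whose `type` starts with `code_execution` for a call from Claude's code. The function name, the 200-second margin, and the `get_job_output` tool are hypothetical.

```python
from concurrent import futures
from typing import Any


def slow_tool_result(call: dict[str, Any], job_id: str, job: futures.Future, deadline: float = 200.0) -> dict[str, Any]:
    result: dict[str, Any] = {"type": "tool_result", "tool_use_id": call["id"]}
    # Assumption: a missing caller, or one of type "direct", means that Claude made the call itself.
    caller_type = (call.get("caller") or {}).get("type", "direct")
    if not caller_type.startswith("code_execution"):
        return {**result, "content": f"Started job {job_id}. It is still running.", "status": "running"}
    # A call from code needs a final result. 200 seconds is an assumed margin under the 4-minute wait.
    futures.wait([job], timeout=deadline)
    if not job.done():  # get_job_output is a hypothetical tool that returns the output later
        return {**result, "content": f"Job {job_id} continues. Call get_job_output with this ID later."}
    error = job.exception()
    if error is not None:
        return {**result, "content": f"Job {job_id}: {type(error).__name__}: {error}", "status": "failed"}
    return {**result, "content": job.result()}
```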

While a server tool call, an MCP connector call, or a run of Claude's code is unfinished, the `user` message can contain only `tool_result` blocks. Hold back the user's text until a response leaves none of them unfinished.

## Docs

- Async tools (how a call runs, supported models and platforms): `https://platform.claude.com/docs/en/agents-and-tools/tool-use/async-tools.md`
- Make tool calls async (request format, rules for results, a full request in each language): `https://platform.claude.com/docs/en/agents-and-tools/tool-use/make-tool-calls-async.md`
- Build an async tool loop (the tutorial's programs): `https://platform.claude.com/docs/en/agents-and-tools/tool-use/async-tool-loop.md`
- Handle async tool output safely (approval checks for risky steps, with code in each language): `https://platform.claude.com/docs/en/agents-and-tools/tool-use/handle-async-tool-output-safely.md`
- Manage async tool calls (progress updates, showing Claude's text, ending a call early): `https://platform.claude.com/docs/en/agents-and-tools/tool-use/manage-async-tool-calls.md`
- Async tools with other features (which features work with async tools, and their limits): `https://platform.claude.com/docs/en/agents-and-tools/tool-use/async-tools-with-other-features.md`
- Async tool errors (the 400 errors, each with its fix and cause): `https://platform.claude.com/docs/en/agents-and-tools/tool-use/async-tool-errors.md`
- Compaction at a token threshold (what to keep while a call is running): `https://platform.claude.com/docs/en/build-with-claude/compaction-threshold.md`
- API and data retention (which features are eligible for Zero Data Retention and HIPAA readiness): `https://platform.claude.com/docs/en/manage-claude/api-and-data-retention.md`
