# Claude Platform on AWS

**Anthropic-operated** access to the Claude Developer Platform through AWS infrastructure - SigV4 authentication, AWS IAM access control, and AWS Marketplace billing. Because Anthropic operates it, **the API surface has same-day parity with the first-party API**. For per-feature exceptions, see `shared/platform-availability.md` (the single source of truth; do not rely on an inline exception list here). Model IDs are the bare first-party strings (`claude-opus-5-6`, `claude-sonnet-5-6`) - **no provider prefix**.

> **Not the same as Amazon Bedrock.** Bedrock is partner-operated: AWS runs the service, release schedules vary, only a subset of features is available, and model IDs carry an `anthropic.` prefix. Claude Platform on AWS and Bedrock coexist; pick Claude Platform on AWS (this page) for AWS-native IAM/billing with full Anthropic API parity, or Bedrock for its own ecosystem.
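
When code is ported from Bedrock, a prefixed model ID is easy to carry over by accident. A minimal guard, assuming that any ID containing `anthropic.` is Bedrock-style; `require_bare_model_id` is a hypothetical helper, not part of any SDK:

```python
def require_bare_model_id(model: str) -> str:
    """Hypothetical helper: return `model` unchanged, or reject a Bedrock-style ID."""
    # Assumption: any ID containing "anthropic." was written for Bedrock.
    if "anthropic." in model:
        raise ValueError(f"use the bare first-party model ID, not {model!r}")
    return model


print(require_bare_model_id("claude-opus-5-6"))  # claude-opus-5-6
```

The sketch rejects rather than strips the prefix, since a Bedrock ID may differ from the first-party ID in more than its prefix.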

---

## Client & install

| Language | Install | Client |
|---|---|---|
| Python | `pip install -U "anthropic[aws]"` | `from anthropic import AnthropicAWS` -> `AnthropicAWS()` |
| TypeScript | `npm install @anthropic-ai/aws-sdk` | `import AnthropicAws from "@anthropic-ai/aws-sdk"` -> `new AnthropicAws()` |
| Go | `go get github.com/anthropics/anthropic-sdk-go/v2` | `import anthropicaws "github.com/anthropics/anthropic-sdk-go/v2/aws"` -> `anthropicaws.NewClient(ctx, anthropicaws.ClientConfig{})` |
| C# | `dotnet add package Anthropic.Aws` | `new AnthropicAwsClient()` |
| Java | `com.anthropic:anthropic-java-aws`, beside `anthropic-java` at the same version | `import com.anthropic.aws.backends.AwsBackend;` -> `AnthropicOkHttpClient.builder().backend(AwsBackend.fromEnv()).build()` |
| Ruby | `gem install anthropic aws-sdk-core` | `Anthropic::AWSClient.new(aws_region: "...", workspace_id: "...")`, or `Anthropic::AWSClient.new` with the two values below in the environment. `AWS` is in capitals: `AwsClient` is a `NameError` |
| PHP | `composer require anthropic-ai/sdk aws/aws-sdk-php` | `new Anthropic\Aws\Client(awsRegion: '...', workspaceId: '...')`, or `new Anthropic\Aws\Client()` with the two values below in the environment |
| Rust | `cargo add anthropic --features aws` | `anthropic::platforms::aws::Client::from_env()?` |
| `ant` CLI | See `shared/anthropic-cli.md` -> Install and auth | No client to construct: with the two values below set, `ant` commands other than `ant beta:worker` go to Claude Platform on AWS. A missing workspace ID doesn't throw, so confirm with `ant auth status` |
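
Because the `ant` CLI doesn't throw on a missing workspace ID, a script that shells out to it may want its own preflight check. A minimal sketch, assuming `ant` is on `PATH`; `run_ant` is a hypothetical wrapper, not part of the CLI or any SDK:

```python
import os
import subprocess

REQUIRED_ENV = ("AWS_REGION", "ANTHROPIC_AWS_WORKSPACE_ID")


def run_ant(args, env=None):
    """Hypothetical wrapper: run `ant` only if both required values are set."""
    env = dict(os.environ if env is None else env)
    # Treat unset and empty-string values alike as missing.
    missing = [name for name in REQUIRED_ENV if not env.get(name)]
    if missing:
        raise RuntimeError(f"missing environment variables: {', '.join(missing)}")
    # Assumption: `ant` is on PATH. check=True raises on a non-zero exit status.
    return subprocess.run(["ant", *args], env=env, check=True)
```

For example, `run_ant(["auth", "status"])` fails before launching the CLI if either variable is unset.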

After construction, **use the client exactly as you would use `Anthropic()`** - `client.messages.create(...)`, `client.beta.sessions.*`, etc., with bare model IDs.

```python
from anthropic import AnthropicAWS

client = AnthropicAWS()  # region + workspace_id from env; see below
message = client.messages.create(
    model="claude-opus-5-6",  # bare first-party ID, no "anthropic." prefix
    max_tokens=1024,
    messages=[{"role": "user", "content": "Hello"}],
)
print(message.content)
```

---

## Required configuration

Two values must be available (constructor args or environment) - **there is no default fallback** for either:

| Value | Env var | Notes |
|---|---|---|
| AWS region | `AWS_REGION` | Required. Unlike `AnthropicBedrock`, this client has no `us-east-1` fallback. |
| Workspace ID | `ANTHROPIC_AWS_WORKSPACE_ID` | Required. Routes requests to your Claude workspace. |
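
The lookup rule can be sketched as follows. This is an illustration, not SDK source: `resolve_config` is hypothetical, and its argument names are borrowed from the Ruby row of the client table.

```python
import os


def resolve_config(aws_region=None, workspace_id=None, env=None):
    """Hypothetical sketch: constructor arg or env var, else fail. No defaults."""
    env = os.environ if env is None else env
    region = aws_region or env.get("AWS_REGION")
    workspace = workspace_id or env.get("ANTHROPIC_AWS_WORKSPACE_ID")
    if not region:
        raise ValueError("AWS region is required (no us-east-1 fallback)")
    if not workspace:
        raise ValueError("workspace ID is required")
    return region, workspace


# Placeholder values: region from the argument, workspace ID from the environment.
print(resolve_config(aws_region="us-west-2", env={"ANTHROPIC_AWS_WORKSPACE_ID": "my-workspace"}))
# ('us-west-2', 'my-workspace')
```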

Endpoint pattern: `https://aws-external-anthropic.{region}.api.aws/v1/...`. Requests are SigV4-signed with service name `aws-external-anthropic`.
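
The region appears in both the hostname and the SigV4 credential scope (`date/region/service/aws4_request`), so the two need to agree. A minimal sketch of those two strings, which may help when debugging a signature mismatch; both function names are hypothetical, the region and date are placeholders, and the SDK clients handle signing for you:

```python
from datetime import date

SERVICE = "aws-external-anthropic"  # SigV4 service name


def base_url(region: str) -> str:
    """Hypothetical helper: scheme and host of the endpoint pattern."""
    return f"https://{SERVICE}.{region}.api.aws"


def credential_scope(day: date, region: str) -> str:
    """Hypothetical helper: standard SigV4 scope; `day` is the UTC request date."""
    return f"{day:%Y%m%d}/{region}/{SERVICE}/aws4_request"


print(base_url("us-west-2"))
# https://aws-external-anthropic.us-west-2.api.aws
print(credential_scope(date(2030, 1, 2), "us-west-2"))
# 20300102/us-west-2/aws-external-anthropic/aws4_request
```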

## Authentication

The client resolves AWS credentials via the standard precedence chain: explicit constructor args -> environment (`AWS_ACCESS_KEY_ID`/`AWS_SECRET_ACCESS_KEY`/`AWS_SESSION_TOKEN`) -> shared profile -> assumed role / instance metadata.
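
A precedence chain means the first source that yields credentials wins and later sources are never consulted. A minimal sketch of that behavior, not the SDK's resolver; all names are hypothetical, and the profile and role sources are stubs:

```python
def from_env(env):
    """Hypothetical provider: needs both keys; the session token is optional."""
    key_id, secret = env.get("AWS_ACCESS_KEY_ID"), env.get("AWS_SECRET_ACCESS_KEY")
    if key_id and secret:
        return key_id, secret, env.get("AWS_SESSION_TOKEN")
    return None


def resolve_credentials(providers):
    """Return (source name, credentials) from the first provider that yields any."""
    for name, provider in providers:
        credentials = provider()
        if credentials is not None:
            return name, credentials
    raise LookupError("no AWS credentials found")


env = {"AWS_ACCESS_KEY_ID": "env-id", "AWS_SECRET_ACCESS_KEY": "env-secret"}  # placeholders
chain = [
    ("constructor", lambda: None),  # no explicit args passed
    ("environment", lambda: from_env(env)),
    ("profile", lambda: ("profile-id", "profile-secret", None)),  # stub
    ("role/metadata", lambda: None),  # stub
]
print(resolve_credentials(chain)[0])  # environment
```

One practical consequence: leftover keys in the environment shadow a correctly configured shared profile.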

**Short-term API keys** are also supported for cases where SigV4 isn't practical (e.g., browsers, simple scripts). Mint one with the per-language token-generator package and pass it as `api_key` on the client. The key's lifetime is the **shortest of** the requested duration, the time until the underlying credential expires, and **12 hours**. For package names and IAM details, fetch the Claude Platform on AWS page listed in `shared/live-sources.md`.
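
The lifetime rule is a three-way minimum. A minimal sketch for estimating when to mint a new key; `key_lifetime` is a hypothetical helper, and treating a non-expiring credential as imposing no bound is an assumption:

```python
from datetime import datetime, timedelta, timezone

MAX_LIFETIME = timedelta(hours=12)


def key_lifetime(requested, credential_expiry, now):
    """Hypothetical helper: shortest of request, credential time left, and 12 hours."""
    bounds = [requested, MAX_LIFETIME]
    # Assumption: None means the underlying credential does not expire.
    if credential_expiry is not None:
        bounds.append(credential_expiry - now)
    return min(bounds)


now = datetime(2030, 1, 1, tzinfo=timezone.utc)  # placeholder time
# 24 hours requested, but the credential expires in 1 hour.
print(key_lifetime(timedelta(hours=24), now + timedelta(hours=1), now))  # 1:00:00
# 24 hours requested with a non-expiring credential: the 12-hour cap applies.
print(key_lifetime(timedelta(hours=24), None, now))  # 12:00:00
```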

---

## What to tell users

- Treat it as first-party: every section of this skill applies unchanged, subject to the per-feature exceptions in `shared/platform-availability.md`. Do **not** apply Bedrock's feature-availability mask. Managed Agents differs in only three ways:
  1. A session can run autonomously (no user events) for at most **6 hours** before it needs reauthentication - send any user-role event to continue.
  2. Sessions on **self-hosted** environments **cannot attach memory stores** (rejected at session create) - cloud environments attach them as usual.
  3. Self-hosted workers authenticate with IAM/SigV4 or an AWS-Console API key plus the `AnthropicSelfHostedEnvironmentAccess` managed policy - Console-generated environment keys don't work against the AWS endpoint.
- Model IDs are bare (`claude-opus-5-6`). Do **not** add an `anthropic.` prefix.
- In the SDKs, a missing region or `workspace_id` throws at client-construction time (no request is sent); the `ant` CLI doesn't throw on a missing workspace ID. A **403** means the request reached the server - check for a **wrong** `workspace_id` or a missing IAM action on the principal. See the IAM actions reference in `shared/live-sources.md`.
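
For long-running sessions, the 6-hour autonomous limit can be tracked on the caller's side. A minimal sketch, assuming the window is measured from the most recent user-role event; `needs_user_event` and the 15-minute margin are hypothetical:

```python
from datetime import datetime, timedelta, timezone

AUTONOMOUS_LIMIT = timedelta(hours=6)
MARGIN = timedelta(minutes=15)  # hypothetical safety margin


def needs_user_event(last_user_event, now):
    """Hypothetical helper: True once the session is within MARGIN of the limit."""
    # Assumption: the 6-hour window restarts at each user-role event.
    return now - last_user_event >= AUTONOMOUS_LIMIT - MARGIN


start = datetime(2030, 1, 1, tzinfo=timezone.utc)  # placeholder time
print(needs_user_event(start, start + timedelta(hours=5)))  # False
print(needs_user_event(start, start + timedelta(hours=5, minutes=50)))  # True
```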
