# Cost Optimization - Cutting Spend per Completed Task

> **If you arrived via `/claude-api cost-optimize`:** this is the right file. Execute the steps below in order rather than summarizing the guide back to the user - presenting the profile, the ranked plan, and the findings IS part of the execution. Start with Step 0 (establish scope, quality bar, and baseline), and finish with Step 4's two deliverables: the cost profile and the changes.

API spend is optimized in units of **cost per completed task, not cost per token**. A model with a higher sticker price can be the cheaper option if it finishes the job in fewer turns, and a cheaper model that fails still bills its tokens, then the retry, then whatever the failure costs downstream. Every judgment below reads cost and quality together.
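
A minimal sketch of that arithmetic, assuming failed attempts are retried until one succeeds and that attempts succeed independently. The helper name and every number are hypothetical, chosen only to show the crossover:

```python
def cost_per_completed_task(cost_per_attempt: float, success_rate: float,
                            failure_cost: float = 0.0) -> float:
    """Hypothetical helper: expected spend per success, retrying until one lands."""
    attempts = 1 / success_rate   # assumes independent attempts (geometric mean)
    failures = attempts - 1       # every attempt except the last one failed
    return attempts * cost_per_attempt + failures * failure_cost


# Made-up numbers, not real prices or success rates.
low_sticker = cost_per_completed_task(0.10, success_rate=0.5, failure_cost=0.50)
high_sticker = cost_per_completed_task(0.30, success_rate=0.8, failure_cost=0.50)
print(f"{low_sticker:.2f} {high_sticker:.2f}")  # 0.70 0.50
```

With these inputs, the option that costs three times as much per attempt is the cheaper one per completed task.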

The levers divide into two kinds, and the order of the steps is load-bearing:

- **Free wins** - prompt caching, input-token hygiene (including a prompt audit), loop hygiene, output-token hygiene, batch processing - lower what you pay without lowering output quality. They go first, and caching stays on permanently.
- **Tradeoffs** - budgets, effort, model choice, multi-model architectures - exchange cost for intelligence. They go last, because each one changes what the model can do, and overshooting costs quality that the free wins never touch.

**Where this workflow sits**: the `prompt-audit` subcommand (`shared/prompt-audit.md`) audits only the prompt surface (prompts, skills, tool descriptions). This workflow is the holistic cost pass - request shape, caching, loop structure, output, batching, effort, model - and runs that audit as one sub-lever of input hygiene (§ 2.2) rather than restating its patterns. Once the project has an eval, the levers become a hillclimb: one change at a time against the eval, keep or revert (Step 3). When response time rather than spend is the constraint, `latency-optimize` (`shared/latency-optimization.md`) is the sibling workflow. Several levers here add latency (batch above all, and re-running failures at higher effort), so when both matter, report seconds beside dollars.

Measured expectations below give the direction and rough size of each effect from Anthropic's published runs (sources at the end); the per-model figures live on those pages and change with each model release, so most are not restated here. They are directional, not guarantees: the validation loop in Step 3 is what makes a number true for this project. Fetching the Pricing and Cost Optimization pages is a required step, not background reading (Step 0 -> Fetch before you size), and wherever a measured figure on a fetched page differs from what is quoted here, the page wins. For which history edits are valid, the Preserved thinking page governs (§ 2.1); the client-side prune recipes in the cost guide and the cookbook do not account for it.

---

## Step 0: Establish scope, quality bar, and baseline

**First, establish three things - from the request and the repository where they answer it, and from the user where they don't.** Unlike the prompt audit, this workflow is interactive by design: when context for a lever is missing, or a step would spend real money, work through it with the user rather than assuming. The audit is not expected to finish in one shot. State all three at the top of the report (the baseline value itself may read "pending Step 1" at first).

1. **Scope.** If the request names files or directories, that is the scope. Otherwise it is every place the project calls the Claude API - request builders, agent loops, batch jobs. Note distinct traffic classes (an interactive path and a nightly job are different workloads even on one key): the profile, the ranking, and every validation later run per class, and "cost per task" means nothing blended across classes. **Also establish which platform** the code targets (first-party Anthropic API, Claude Platform on AWS, Claude Models on Google Cloud (Anthropic managed), Bedrock, Vertex, or Foundry) - feature availability varies, and it filters which levers are even on the table.
2. **Quality bar.** Find the project's eval, test suite, or outcome checks for its LLM calls. If none exists, say so prominently in the report: without one, savings cannot be told apart from regressions. Do not stop - free wins are safe to propose regardless - but mark every tradeoff lever "needs an eval before applying", and ask the user what outcome check they can provide. An eval only validates the traffic class it covers: mark levers on uncovered paths the same way. If the only check is the user's own manual review, it gates free wins - it never clears a tradeoff. The full no-eval endgame - including a minimal eval recipe that unblocks tradeoffs - is in Step 3.
3. **Baseline cost per task.** The baseline is whatever honest number is cheapest to obtain, in this order:
   - **From history, free**: with Step 1's usage and cost reports, compute the baseline from them - the reports supply the dollars, but the per-task denominator must come from the user or the application's own logs. Alternatively, roll up the application's own logged `usage` objects per task, not per request, pricing four token counts each at its own rate: regular input, cache writes (1.25x input for the 5-minute duration, 2x for 1-hour), cache reads (a fraction of base input that differs by model), and output. That multiplier structure is the one published on the pricing page; take the values from the page when you fetch the rates, not from memory.
   - **From a baseline run, paid**: run the project's eval (or, with no eval, replay a representative sample of real requests) and roll up the same way. This spends real API money: state the expected cost - from Step 1's token estimates and live pricing, and "estimated - pending Step 1" is an acceptable first answer - **and get the user's approval before running it.** If the user declines the spend, estimate the baseline from the code and any bill figure they can read off the Console, label it an estimate, and continue.

   **Fetch before you size - this gates every rate and every measured figure in the audit.** Before any dollar amount, multiplier, or published figure is written into the report or into code, fetch two rows from `shared/live-sources.md`: **Pricing** (per-model rates and multipliers) and **Cost Optimization** (current measured expectations and the starting-model recommendation). Fetch both in one turn. When a lever that edits conversation history, `system`, or `tools` (§ 2.2, § 2.3, a model switch) enters the shortlist, also fetch the Preserved thinking page (URL in § 2.1) before proposing its diff, to learn which models run the check and what a failed check does on each. Record in the report which pages were fetched and when, so a reader can see it happened, and cite the fetched page beside each figure taken from it. Remembered rates or figures, for any model, are not a source.

   If a fetch fails, say so in the report and fall back as follows. For rates: with Step 1's usage and cost reports, derive effective realized rates by dividing `GET /v1/organizations/analytics/cost` amounts (cents) by `/usage`'s matching token counts over the same range, with both ends on UTC midnights and `ending_at` at or before the earlier of the `data_refreshed_at` values the two endpoints have returned. Group both reads by `model` and `service_tier`, plus `context_window`, `speed` and `inference_geo` where prices differ by them. Group `/cost` also by `token_type`; each of its values is the name of the matching `/usage` field. Drop the `priority` rows: their token cost reads zero. On seat-based Claude Enterprise plans, both endpoints reflect usage credits only; ask the user for rates if you can't derive them. For a model whose prices change with prompt length (the Pricing page's long context pricing), check the derived rate against the Pricing page before using it. Without those reports, ask the user for the current rates. For measured expectations: size them in relative buckets with no figures. Only if none of these is available and the user still wants a number may one appear, and it must then be labeled "unverified - from memory" every place it appears.

   For counting tokens in prompts and files, see `shared/token-counting.md` (`count_tokens` returns the count without running inference). Sanity-check an estimated baseline against any known monthly bill: divergence usually means multi-turn history growth the single-turn estimate missed.
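
The free, log-based baseline can be sketched as below. Assumptions: each log record carries hypothetical `task_id`, `traffic_class`, and `model` keys beside the raw `usage` object; the 1-hour share of cache writes, when present, sits under `usage["cache_creation"]`; and the rates shown are placeholders to be replaced with values from the fetched Pricing page.

```python
from collections import defaultdict
from dataclasses import dataclass


@dataclass(frozen=True)
class Rates:
    """Hypothetical container: USD per million tokens, from the fetched Pricing page."""
    input: float
    write_5m: float
    write_1h: float
    cache_read: float
    output: float


def request_cost(usage: dict, r: Rates) -> float:
    # Assumption: writes not itemized as 1-hour were 5-minute writes.
    write_1h = (usage.get("cache_creation") or {}).get("ephemeral_1h_input_tokens", 0)
    write_5m = usage.get("cache_creation_input_tokens", 0) - write_1h
    return (usage["input_tokens"] * r.input
            + write_5m * r.write_5m
            + write_1h * r.write_1h
            + usage.get("cache_read_input_tokens", 0) * r.cache_read
            + usage["output_tokens"] * r.output) / 1_000_000


def baseline(log: list, rates: dict, completed: set) -> dict:
    """Spend per completed task, per traffic class; failed tasks still add spend."""
    spend, done = defaultdict(float), defaultdict(set)
    for rec in log:
        spend[rec["traffic_class"]] += request_cost(rec["usage"], rates[rec["model"]])
        if rec["task_id"] in completed:
            done[rec["traffic_class"]].add(rec["task_id"])
    return {c: s / len(done[c]) if done[c] else float("inf") for c, s in spend.items()}


# Placeholder model name, rates, and log records - none of these are real.
rates = {"model-x": Rates(input=1.0, write_5m=1.25, write_1h=2.0, cache_read=0.2, output=4.0)}
log = [
    {"task_id": "a", "traffic_class": "chat", "model": "model-x",
     "usage": {"input_tokens": 1000, "cache_creation_input_tokens": 8000, "output_tokens": 500}},
    {"task_id": "a", "traffic_class": "chat", "model": "model-x",
     "usage": {"input_tokens": 500, "cache_read_input_tokens": 8000, "output_tokens": 500}},
]
print(baseline(log, rates, completed={"a"}))
```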

## Step 1: Profile where the tokens go

The profile can be measured or estimated. Measure when the organization's access allows it; fall back to reading the code. Either way, the levers that pay are decided by the workload's shape, not by the list of what exists.

### Measure it - the Usage and Cost Analytics API (preferred)

If the user has a credential for the **Usage and Cost Analytics API** (which one depends on the organization type and platform: `shared/admin-api.md` -> Usage and Cost Analytics; individual accounts have none), pull the real numbers instead of estimating. These are report reads, not model calls - they consume no tokens. Read `shared/admin-api.md` -> Usage and Cost Analytics before the first query: its date limits, row paging and empty-result rules shape every read below. Full parameters and response schemas: the **Usage and Cost Analytics API** URL in `shared/live-sources.md`.

- **Token profile**: `GET /v1/organizations/analytics/usage` with `group_by[]=model`, `time_bucket_width=1d`, a `starting_at` and `ending_at` on UTC midnights, and `limit=1000` (omit the bucket width for one row per model over the whole range; other dimensions include `api_key_id`, `workspace_id`, `service_tier`, and `context_window`). Each row splits into exactly the quantities the levers below act on: `uncached_input_tokens`, `cache_read_input_tokens`, `cache_creation.ephemeral_5m_input_tokens` / `ephemeral_1h_input_tokens`, and `output_tokens`.
- **Dollar profile**: `GET /v1/organizations/analytics/cost` over the same range, with `group_by[]=model`, `group_by[]=cost_type` and `group_by[]=token_type`, summing `amount` (cents; what it includes: Cost fields in `shared/admin-api.md`). `token_type` shows the cache split in dollars; add `service_tier` to see what already batches. `web_search`, `code_execution` and `session_usage` come back as their own `cost_type` rows.
- **Caveats by platform**: on Claude Platform on AWS, each request covers one region's workspaces, so query every region the code uses and add them up. A Claude Enterprise organization can't split by API key, workspace or service tier, so the per-key, per-workspace and batch-share reads don't apply there, and on a seat-based plan, both endpoints reflect usage credits only. The Usage and Cost Analytics page does not list Amazon Bedrock, Vertex AI, or Microsoft Foundry traffic: if the code targets one of those, do not assume these reports cover it - ask whether that traffic shows up in an organization whose usage reports the user has a credential for, and otherwise profile from the application's logged `usage` objects or the platform's own billing view.
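
The same two reads feed the realized-rate fallback from Step 0. A minimal sketch of the join, assuming the rows are already paged in and flattened to dicts, both reads were grouped by `model` and `service_tier`, and a `token_type` naming a nested `/usage` field uses a dotted path; check those shapes against the API reference. The helper names and sample rows are hypothetical.

```python
from collections import defaultdict
from decimal import Decimal


def token_count(usage_row: dict, token_type: str) -> int:
    # Assumption: "cache_creation.ephemeral_5m_input_tokens" addresses a nested field.
    value = usage_row
    for part in token_type.split("."):
        value = value[part]
    return value


def realized_rates(usage_rows: list, cost_rows: list) -> dict:
    """Hypothetical helper: USD per million tokens, keyed by (model, tier, token_type)."""
    cents = defaultdict(Decimal)
    for row in cost_rows:
        # Skip priority rows, and (assumed) non-token rows that carry no token_type.
        if row["service_tier"] == "priority" or not row.get("token_type"):
            continue
        key = (row["model"], row["service_tier"], row["token_type"])
        cents[key] += Decimal(str(row["amount"]))
    rates = {}
    for (model, tier, token_type), amount in cents.items():
        tokens = sum(token_count(r, token_type) for r in usage_rows
                     if (r["model"], r["service_tier"]) == (model, tier))
        if tokens:  # no matching usage means no rate can be derived
            rates[(model, tier, token_type)] = amount / 100 * 1_000_000 / tokens
    return rates


# Made-up rows: two daily usage buckets and two cost rows.
usage_rows = [{"model": "model-x", "service_tier": "standard",
               "uncached_input_tokens": 2_000_000}] * 2
cost_rows = [
    {"model": "model-x", "service_tier": "standard",
     "token_type": "uncached_input_tokens", "amount": "400"},
    {"model": "model-x", "service_tier": "priority",
     "token_type": "uncached_input_tokens", "amount": "0"},
]
print(realized_rates(usage_rows, cost_rows))
```

Add `context_window`, `speed`, or `inference_geo` to the key wherever prices differ by them; otherwise the derived rate is a blend.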

The measured profile answers directly: the real cache hit rate (`cache_read_input_tokens` against uncached input), how much traffic already rides the batch tier, the input/output balance, and where spend concentrates by model, key, and workspace. **Check that the measured footprint plausibly matches the audited code** (same models, a believable order of magnitude): the report covers the whole organization, and a key shared across projects blends their traffic - making per-project reads, including Step 3's post-cutover confirmation, unattributable. On a mismatch, reconcile against the code estimate, narrow both endpoints' reads with `products[]` (`messages_api`, `message_batches_api`, `managed_agents_api`; the organization's figures also include Claude Code and Console use) and with `api_key_ids[]` / `workspace_ids[]` where the separation exists, and recommend per-project keys or workspaces as a measurement prerequisite where it doesn't. A `products[]` filter keeps only rows attributed to those products: rows with no product and traffic attributed to a different product are left out, so check the filtered total against an unfiltered one. Optimization effort follows the audited scope's spend, not the org blend.
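
One way to reduce the rows to those headline numbers, assuming flattened `/usage` rows. Counting cache writes in the hit-rate denominator is a choice made for this sketch (written tokens were not served from cache); the helper names and sample values are hypothetical.

```python
def token_profile(rows: list) -> dict:
    """Hypothetical helper: cache-read share of input, and output tokens per input token."""
    read = sum(r["cache_read_input_tokens"] for r in rows)
    uncached = sum(r["uncached_input_tokens"] for r in rows)
    written = sum(r["cache_creation"]["ephemeral_5m_input_tokens"]
                  + r["cache_creation"]["ephemeral_1h_input_tokens"] for r in rows)
    total_input = read + uncached + written  # assumption: writes count as misses
    output = sum(r["output_tokens"] for r in rows)
    return {"cache_read_share": read / total_input, "output_per_input": output / total_input}


def left_out_share(filtered_cents: float, unfiltered_cents: float) -> float:
    """Share of organization spend that a products[] filter excluded."""
    return 1 - filtered_cents / unfiltered_cents


# Made-up row and totals.
rows = [{"uncached_input_tokens": 300, "cache_read_input_tokens": 600, "output_tokens": 100,
         "cache_creation": {"ephemeral_5m_input_tokens": 100, "ephemeral_1h_input_tokens": 0}}]
print(token_profile(rows))        # {'cache_read_share': 0.6, 'output_per_input': 0.1}
print(left_out_share(750, 1000))  # 0.25
```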

### Estimate it from the code

Without those reports (no credential for them, or traffic on a cloud platform they do not cover) - and even with them, for the structural facts no usage report can show - read the request-building code:

> **Per-model defaults, parameter support, and per-platform feature availability change across releases.** For any "what happens when `thinking`/`effort` is omitted", "does this model accept `effort`", "what levels does it support", or "is this feature available on Bedrock/Vertex/Foundry" question, read the answer from SKILL.md -> Thinking & Effort, `shared/models.md`, or `shared/platform-availability.md` (or the live Models API) - never assume, and never encode the answer in this guide.

- **Prefix**: how large are the system prompt and tool schemas, and is anything dynamic (timestamps, request IDs) interpolated into them?
- **Reference material**: is documentation or a manual inlined into every request?
- **Tools**: how many schema tokens, and does every request need every tool?
- **Loop**: how many turns deep, and do bulky tool results accumulate across them?
- **Dynamic workflows** (Managed Agents): does the agent start workflow runs? The workflow it writes starts the run's agents, which spend tokens: read it before you change the agent or the user's code (reading it is a paid model call, under the standing approval rule; see `shared/managed-agents-multiagent.md` § Dynamic workflows -> Reading the workflow the agent wrote).
- **Media**: are images, PDFs, or large files entering the context at full size?
- **Output**: how long are visible responses, and what is `max_tokens` set to?
- **Model and effort**: which model, which effort, and was either ever swept against an eval? Look up what the model does when both are omitted (SKILL.md -> Thinking & Effort) - an unset default that runs thinking is a hidden output-token line item, and because default effort differs by model, an unset `effort` can run a level higher or lower after a model change. Note too whether the model is a generation or two behind the current one in its tier - moving up is a lever (§ 2.7).
- **Caching**: are there `cache_control` breakpoints already, and what do `cache_read_input_tokens` / `cache_creation_input_tokens` show in practice?
- **Latency tolerance**: is a user waiting on every response, or can some work batch?
- **Price modifiers**: does any request set `speed`, `inference_geo`, or another parameter billed at a premium over the standard rate (rates: the Pricing URL in `shared/live-sources.md`)? If a meaningful share of responses end in `stop_reason: "refusal"`, size that as its own line item - some refusals are billed (`shared/model-migration.md` -> `refusal` stop reason). The token counts alone show neither.

### Ask for the app's own usage logs first

Before ranking on estimates, **ask the user whether the application already logs `response.usage` per request** - and if so, to paste a representative day's worth. That turns cache hit rate, the input/output split, and thinking-token spend from guesses into measurements at zero API cost, and it decides which tier of the ranking table below applies. Two fields sharpen it where the response carries them: `usage.output_tokens_details.thinking_tokens` meters thinking spend directly, and a request that runs a server-side step such as compaction itemizes that step's tokens under `usage.iterations` - sum the iterations rather than reading the top-level counts alone. If the app doesn't log usage yet, note that adding it is itself a free-win diff (Step 3) and proceed on the code estimate.
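
A minimal sketch of reading those logs, assuming each entry in `usage.iterations` carries the same four meters as the top level, that the list covers every step of the request, and that thinking tokens are counted inside `output_tokens`. Confirm all three against a real logged response; the helper names and sample values are hypothetical.

```python
METERS = ("input_tokens", "cache_creation_input_tokens",
          "cache_read_input_tokens", "output_tokens")


def billed_tokens(usage: dict) -> dict:
    """Hypothetical helper: sum per-iteration meters when present, else use the top level."""
    parts = usage.get("iterations") or [usage]  # assumption: iterations cover every step
    return {m: sum(p.get(m) or 0 for p in parts) for m in METERS}


def thinking_share(usages: list) -> float:
    """Thinking tokens as a share of top-level output tokens (assumed to include them)."""
    thinking = sum((u.get("output_tokens_details") or {}).get("thinking_tokens") or 0
                   for u in usages)
    output = sum(u["output_tokens"] for u in usages)
    return thinking / output if output else 0.0


# Made-up entry: a compaction step followed by the reply.
logged = {
    "input_tokens": 2000, "output_tokens": 400,
    "output_tokens_details": {"thinking_tokens": 100},
    "iterations": [{"input_tokens": 90000, "output_tokens": 1500},
                   {"input_tokens": 2000, "output_tokens": 400}],
}
print(billed_tokens(logged)["input_tokens"])  # 92000
print(thinking_share([logged]))               # 0.25
```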

**Estimating cache hit rate without usage data.** If the app logs request timestamps, simulate the TTL walk over the requests that share a prefix: sort their timestamps, count a hit whenever the gap to the previous request is <= TTL (reads refresh the entry), and run it for each cache TTL the platform offers (see `shared/prompt-caching.md`) - the difference between durations is the longer-TTL lever's ceiling on the user's real traffic. If only aggregate volume is known, approximate with Poisson arrivals: hit rate ~ `1 - e^(-lambda·TTL)`, where lambda is requests per second and TTL is in seconds. Either beats comparing the average gap to the TTL, which ignores burstiness.
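
Both estimates fit in a few lines. A minimal sketch, assuming every timestamp belongs to a request with the same cacheable prefix; the helper names and the timestamps are placeholders, and the read and write multipliers should be confirmed against the Pricing page.

```python
import math


def simulated_hit_rate(timestamps: list, ttl_s: float) -> float:
    """TTL walk: a request hits when the previous one started at most ttl_s earlier."""
    ts = sorted(timestamps)
    if not ts:
        return 0.0
    hits = sum(later - earlier <= ttl_s for earlier, later in zip(ts, ts[1:]))
    return hits / len(ts)  # the first request is always a miss


def poisson_hit_rate(requests_per_s: float, ttl_s: float) -> float:
    """Probability that an exponential inter-arrival gap is at most ttl_s."""
    return 1 - math.exp(-requests_per_s * ttl_s)


def prefix_cost(hit_rate: float, write_mult: float, read_mult: float) -> float:
    """Average cost per prefix token, in multiples of the base input rate."""
    return hit_rate * read_mult + (1 - hit_rate) * write_mult


READ_MULT = 0.1                             # standard rate; differs by model, use the fetched value
timestamps = [0, 30, 60, 1200, 1230, 2400]  # made-up bursty traffic, in seconds
for ttl_s, write_mult in ((300, 1.25), (3600, 2.0)):
    rate = simulated_hit_rate(timestamps, ttl_s)
    print(ttl_s, round(rate, 3), round(prefix_cost(rate, write_mult, READ_MULT), 3))
```

The sample's average gap is 480 seconds, so an average-gap comparison would predict no hits at the 5-minute duration; the walk finds that half the requests hit.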

### Rank the levers

Before touching code, size each lever the profile makes applicable so the shortlist can be ordered. **How you quote the size depends on what data you have** - an estimate and a measurement must not look the same in the report:

| Data available | Quote each ceiling as |
|---|---|
| Step 1's usage and cost reports | **Dollar range**, labeled `measured` |
| App-side `usage` logs, or a user-reported bill total only | **% of current bill**, with dollars only as a parenthetical "(~ $Y at your reported $X/mo)" - the % is the claim; the $ is the user's own arithmetic |
| Neither (pure code read) | **Relative buckets** - "largest / medium / small", or an order-of-magnitude band - no specific figures |

**Before sizing, drop any lever the target platform doesn't support** (`shared/platform-availability.md` is the single source of truth - do not assume 1P availability carries to Bedrock, Vertex, Foundry, Claude Platform on AWS, or Claude Models on Google Cloud (Anthropic managed)). A lever that can't ship on the user's platform isn't worth ranking; list it under "skipped" with the availability reason instead.

Within whichever unit applies, size each lever from two inputs: the measured (or estimated) spend components, and the measured expectations described in Step 2 and quantified on the Cost Optimization page. Use the copy fetched in Step 0 for any per-model figure; if that fetch failed, carry the ceiling as a relative bucket. For example:

- **Caching ceiling**: the spend on input that is shared and byte-stable across requests (the would-be prefix), minus the same tokens re-billed at the cache-read rate of the model in use - a fraction of base input that differs by model (the Pricing URL in `shared/live-sources.md`; `shared/prompt-caching.md` § API reference carries the break-even arithmetic). Blend the measured `uncached_input_tokens` with the code profile here: unique per-request payload can never cache, so on a workload that is mostly payload (or already well cached) this ceiling is honestly small. Sanity-bound the result against the published agent-loop range (a several-fold reduction at high hit rates - current figures: the Cost Optimization URL in `shared/live-sources.md`).
- **Batch ceiling**: 50% of the spend on standard-tier traffic that no one is waiting on. The model-grouped profile cannot see that split - segment first: group by `service_tier` to find what already batches, use a finer `time_bucket_width` to spot scheduled spikes, and ask the user which traffic can wait.
- **Input-hygiene ceiling**: the share of input spend going to reference material, tool schemas, or oversized media that the § 2.2 levers would remove or defer.
- **Effort/model ceiling**: the published tradeoff curves (the Cost Optimization page) applied to the biggest spend concentrations - carried as a range, since the quality cost is unknown until the eval runs.
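
The first two ceilings reduce to short formulas. A minimal sketch that assumes a 100% hit rate and ignores the cache-write premium, so it overstates the saving (acceptable only because it is a ceiling); the helper names, spend figures, and shares are hypothetical, and the read multiplier is the standard 0.1x, which differs by model.

```python
def caching_ceiling(uncached_input_spend: float, stable_share: float,
                    read_mult: float) -> float:
    """Saving if the byte-stable share were always read from cache (no write premium)."""
    return uncached_input_spend * stable_share * (1 - read_mult)


def batch_ceiling(standard_tier_spend: float, deferrable_share: float,
                  discount: float = 0.5) -> float:
    """Saving if all traffic that can wait moved to batch; confirm the discount first."""
    return standard_tier_spend * deferrable_share * discount


bill = 1000.0  # made-up monthly bill and components
caching = caching_ceiling(600.0, stable_share=0.5, read_mult=0.1)
batch = batch_ceiling(900.0, deferrable_share=0.2)
print(f"caching {caching / bill:.0%}, batch {batch / bill:.0%}")  # caching 27%, batch 9%
```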

Ceilings that claim the same tokens (caching an inlined document versus deleting it) are mutually exclusive: compute each ceiling unconditionally, rank, then deflate each for its overlap with the levers above it, so the shortlist can never sum past the bill.
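
One way to do the deflation, sketched under an assumption: the bill is split into named spend buckets, and each lever claims a fraction of each bucket it touches. The bucket names, lever names, and fractions are hypothetical.

```python
def rank_and_deflate(buckets: dict, levers: dict) -> list:
    """Hypothetical helper: (lever, unconditional ceiling, deflated ceiling), ranked."""
    def ceiling(pool: dict, claims: dict) -> float:
        return sum(pool[b] * frac for b, frac in claims.items())

    ranked = sorted(levers, key=lambda n: ceiling(buckets, levers[n]), reverse=True)
    remaining, shortlist = dict(buckets), []
    for name in ranked:
        claims = levers[name]
        shortlist.append((name, ceiling(buckets, claims), ceiling(remaining, claims)))
        for b, frac in claims.items():
            remaining[b] *= 1 - frac  # lower-ranked levers only see what is left
    return shortlist


# Made-up bill of 1000, split into three buckets.
buckets = {"manual": 400.0, "payload": 300.0, "output": 300.0}
levers = {
    "cache_manual": {"manual": 0.75},
    "delete_manual": {"manual": 1.0},
    "batch_all": {"manual": 0.5, "payload": 0.5, "output": 0.5},
}
for row in rank_and_deflate(buckets, levers):
    print(row)
```

Here the unconditional ceilings sum to 1200, more than the bill; deflated, they sum to 700, and caching a manual that a higher-ranked lever deletes drops to zero.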

Present the ranked shortlist with the profile evidence behind each number, labeled as ranked by savings ceiling, not application order (Step 2's § 2.x numbering decides the sequence). Say where the list stops: a lever whose ceiling is a small fraction of the bill, or would not repay the approved runs and effort needed to validate it, does not earn an eval cycle. Most levers will not earn a place on any given workload (the "Workload shape -> lever" table near the end of this file is the map for matching profile to levers). On a small bill the honest shortlist may be empty: "nothing here is worth changing" is a successful finding, not a failure - report it plainly. Expected savings are planning numbers, not results - Step 3's measurements are the results.

## Step 2: Work the levers in order

Free wins may be applied directly when the request asked for edits (a bare subcommand invocation has not asked - propose). Tradeoff levers (2.6 onward) are always presented with their measured quality cost and applied only on the user's explicit acceptance - never trade accuracy for cost silently. And every run that exercises the model - the baseline, each lever's validation pass - spends real API money: get explicit approval before each one, with the expected cost, or once as a Step 3 measurement budget that covers them.

Pricing multipliers quoted below (cache write rates, batch discount) are current as of writing - confirm against the Pricing URL in `shared/live-sources.md` before computing any ceiling. The cache-read rate differs by model and is deliberately not quoted here.

### 2.1 Prompt caching - first, and it stays on

Every turn of an agentic task resends the entire growing conversation - system prompt, tool definitions, every prior turn - so a 40-turn task sends its first turn 40 times and task cost grows with roughly the square of turn count. Caching does not stop the resending; it reprices everything already cached to the model's cache-read rate, a small fraction of base input.
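
A toy model of that growth, assuming each turn appends the same number of tokens and, with caching on, every request reads the previous request's full context from cache and writes only the new tail. The helper name and token sizes are placeholders.

```python
def task_input_cost(turns: int, prefix: int, per_turn: int,
                    write_mult: float = 1.0, read_mult: float = 1.0) -> float:
    """Input cost in base-rate token equivalents; the defaults model no caching."""
    cost, already_sent = 0.0, 0
    for turn in range(1, turns + 1):
        context = prefix + turn * per_turn  # the whole conversation is resent
        cost += already_sent * read_mult + (context - already_sent) * write_mult
        already_sent = context              # assumption: no cache misses
    return cost


print(task_input_cost(20, prefix=2000, per_turn=1000))  # 250000.0
print(task_input_cost(40, prefix=2000, per_turn=1000))  # 900000.0
# Standard read multiplier; take the model's own from the fetched Pricing page.
print(round(task_input_cost(40, 2000, 1000, write_mult=1.25, read_mult=0.1)))  # 138300
```

Doubling the turns multiplies uncached input cost by 3.6 in this model; caching leaves the quadratic term in place but scales it by the read multiplier.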

For design and placement - the prefix-match invariant, classifying inputs by stability, breakpoint patterns, the anti-pattern table - **read `shared/prompt-caching.md` and follow its workflow**; do not improvise `cache_control` markers. Points that matter specifically for cost:

- **Measured expectation**: the largest single lever on every model and benchmark Anthropic measured - it cut agent-loop cost several-fold at high hit rates.
- **Explicit breakpoints when many independent conversations share a static prefix** (or prefix layers change at different rates). Automatic caching only amortizes within one conversation; in the cookbook's worked example, one explicit breakpoint on the static system prefix roughly halved cost per task across a queue of independent tasks. The robust shape for agent loops - one explicit breakpoint on the static prefix plus top-level automatic caching for the tail - and the cases where automatic alone is a pure surcharge are in `shared/prompt-caching.md` § Automatic vs explicit breakpoints.
- **Use the 1-hour cache duration when the loop waits on humans between turns.** It writes at 2x instead of 1.25x, so it pays only through the misses it prevents, and on gaps longer than an hour it costs more than the default. Decide from the distribution of start-to-start gaps between requests (generation time counts against the TTL), not their average - the table in `shared/prompt-caching.md` § Choosing the TTL, which also covers the `max_tokens: 0` keep-alive that can beat the longer duration for pauses well short of an hour, more so where the model's cache reads are cheapest.
- **Audit for mid-task cache-breakers**: dynamic content above a breakpoint; changing `thinking` or top-level `effort` between requests (treat either as starting the cache over - `shared/prompt-caching.md` § Invalidation hierarchy); setting or changing a structured-output format; switching `speed`; changing a task budget mid-task; every context-editing pass; a thinking block the API drops (the messages cache changes from that block onward); switching models mid-conversation (caches are per-model).
- **Not breakers, and where to put a change that is one**: setting effort explicitly to the model's default is the same as omitting it. A per-message effort change keeps the cache only where the model and the `thinking` setting the code sends both accept it, and returns a 400 otherwise (which models and settings: the **Per-message Effort** URL in `shared/live-sources.md`). Most edits to `system` or `tools` have an append-only form that keeps the prefix: a mid-conversation system message (a `role: "system"` message inside `messages`) instead of editing `system`, `tool_addition` / `tool_removal` blocks instead of editing `tools`, and a turn-scoped reminder (`clear_at`) for text that should not persist. The table in `shared/prompt-caching.md` § Invalidation hierarchy lists each with its model availability. When a model or top-level effort change is wanted anyway, make it where the cache is already going to break: on the first request after a compaction (not the one that triggers it), or between conversations.
- **On models that run the preserved-thinking check, an edit to `system`, `tools`, or earlier messages breaks the model's earlier reasoning as well as the cache.** Each thinking block is tied to the conversation that produced it, and the edits that invalidate it are the same edits that restart the cache, so one discipline serves both: keep `system` and `tools` fixed for the session and treat `messages` as append-only. `cache_control` markers, `effort`, `max_tokens`, and `tool_choice` are outside the check. A diff that moves content out of `system` or `tools` is still an edit for conversations in flight when it deploys: have the diff keep sending the stored `system` and `tools` bytes to those conversations and the new bytes to new conversations only. Where the harness cannot do that, say in the report that in-flight conversations take one cold miss and, where the check is enforced, are rejected until their thinking blocks are dropped (next bullet).
- **What an invalid edit costs**: by default the request is rejected where the check is enforced. Opting into dropping the failing blocks instead leaves them unbilled, but the session can still cost more, because the model may think again to rebuild them (the Preserved thinking page documents the opt-in field and the beta header required both for that field and for the response's list of dropped blocks). Which models are checked and what a failed check does change with releases - read both from that page (`https://platform.claude.com/docs/en/build-with-claude/preserved-thinking/prefix-checks.md`), never from this guide - and hand off to the `preserved-thinking-migration` subcommand (`shared/preserved-thinking-migration.md`) to find and fix a harness's edits.
- **Short prefixes**: the minimum cacheable prefix is per-model, so after any model change re-check whether a short prompt still caches, or now does - table in `shared/prompt-caching.md` § API reference.
- **Verify from usage, not from code review - and re-verify after every prompt-assembly change**: on a warmed-up loop, `cache_read_input_tokens` should dominate regular `input_tokens`, and `cache_creation_input_tokens` should be roughly one turn's worth, not the whole conversation (the Cost Optimization page gives the current bar for how much of its input a healthy loop reads from the cache). If the meters show otherwise, hunt for a cache-breaker with the healthy-loop signature in `shared/prompt-caching.md` § Verifying cache hits - unless the workload's input is mostly unique per-request payload (which can never cache), or the misses are concurrent-batch artifacts (§ 2.5); neither is a breaker, and neither has a fix. To localize the breaker, reach for cache diagnostics first where the platform has it (availability in `shared/platform-availability.md`): include a `diagnostics` object on every request (`previous_message_id: null` on the first, the previous response's `id` after that), and the response's `diagnostics` object names where the two requests diverged - no payload logging needed. The Cache diagnostics page (`https://platform.claude.com/docs/en/build-with-claude/cache-diagnostics.md`) has the current shape. On other platforms, fall back to the payload-diff method in `shared/prompt-caching.md` § Verifying cache hits.
- **The cache probe, when there is no usage history to read**: a scratch script for the project's own stack that sends one representative request twice, byte-identical; prints all four usage meters (`input_tokens`, `cache_creation_input_tokens`, `cache_read_input_tokens`, `output_tokens`) for both; and exits non-zero if the second request's `cache_read_input_tokens` is zero. Ship it alongside the caching diff so the user can run the before/after themselves. It spends real tokens and may execute the project's tools - run it only under the standing approval rule, and point it at a scratch environment if the request's tools mutate state.
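
The core of the cache probe can be sketched as below. The `send` callable is a hypothetical seam for the project's own client, assumed to take a request dict and return the response's `usage` as a dict; the fake at the bottom stands in for the API so the sketch runs without spending tokens.

```python
import copy

METERS = ("input_tokens", "cache_creation_input_tokens",
          "cache_read_input_tokens", "output_tokens")


def probe(send, request: dict) -> int:
    """Send the same request twice; return an exit code (0 means the second read cache)."""
    usage = {}
    for label in ("first", "second"):
        usage = send(copy.deepcopy(request))  # a copy, so send() cannot alter the next call
        print(label, {m: usage.get(m) or 0 for m in METERS})
    return 0 if usage.get("cache_read_input_tokens") else 1


def make_fake_send():
    """Offline stand-in with made-up counts: writes on the first call, reads afterwards."""
    calls = []

    def send(request: dict) -> dict:
        key = "cache_read_input_tokens" if calls else "cache_creation_input_tokens"
        calls.append(request)
        return {"input_tokens": 50, "output_tokens": 10, key: 4000}

    return send


exit_code = probe(make_fake_send(), {"messages": []})
```

Against the real API, pass the return value to `sys.exit`. With the Python SDK, `send` might look like `lambda req: client.messages.create(**req).usage.model_dump()` - adapt that to the project's stack.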

### 2.2 Input tokens - progressive disclosure

Send the model what the task needs and let it fetch the rest. Each sub-lever has a skip-when; the caveat at the end of this section governs all of them.

- **Large reference document in every prompt** -> move it behind a tool or skill so the model retrieves sections on demand. Skip when most calls consult most of it anyway - a document in the cached prefix is cheap - or when the eval shows misses on cases that hinge on rules the model now has to go looking for.
- **Tool recaps in the system prompt** -> delete them. Tool schemas already render into the request; prose restating them only inflates the prefix.
- **Many or heavy tool schemas** -> tool search with `defer_loading` on rarely-used tools, so definitions load only when needed. Pays once schemas run past roughly 10K tokens (MCP servers reach that fast); below that the search step is overhead. Measurement gotcha: the token-counting endpoint rejects server tools - read billed input off a `max_tokens: 1` request instead (a paid, if tiny, model call: it sits under the standing approval rule).
- **Images and PDFs at full resolution** -> pre-downscale to what the task needs. Vision inputs are tokenized by pixel area at roughly one token per 28×28 patch, so cost scales with resolution, not information content; 1280×720 is a safe default that caps an image near 1,200 tokens (current formula - verify via the Vision docs in `shared/live-sources.md`).
- **Large tables and artifacts inlined** -> Files API plus code execution: mount the file, let the model compute in the sandbox, and only the answer enters context. Skip when there is nothing to extract or compute - the sandbox round-trip only adds tokens (and sandbox container time bills hourly beyond a free allowance).
- **Fetched web pages** -> dynamic filtering in the web fetch tool keeps boilerplate out of the context.
- **The same passage printed more than once in one search result** (one list per sub-query) -> print each passage once, tagged with the queries that returned it, and keep the label the model cites it by. Don't swap a repeat for a pointer ("already shown above"): the model may search again or drop facts it needed. Leave results from earlier turns as they are. Skip when repeats are a small share of input tokens.
- **Chained tool calls whose intermediates don't matter** -> programmatic tool calling runs the calls from code so only the filtered result enters context; its documentation reports 24% fewer input tokens on agentic search benchmarks, with a higher score.
- **Broad data-dump tools** -> prefer narrow accessors (`get_policy(claim_id)` over `get_all_policies()`), and give list tools `limit`/`fields`/`date_range` parameters.
- **Unbounded user-supplied input** -> the token-counting endpoint as an ingestion gate (`shared/token-counting.md`): count first, then truncate, summarize, or route oversize payloads to the Files API.
- **The prompt text itself** -> run the `prompt-audit` subcommand (`shared/prompt-audit.md`) as part of this step; its pattern tables are the reference for dated prompt text (this guide deliberately does not restate them), and its report and proposed diff fold into this workflow's deliverables. Skip when the prompt surface is small and recently audited. Prompts written for an older model make a newer one over-work: in Anthropic's support-desk evaluation, prompts carried over unaudited cost noticeably more per ticket on the newer model for no change in accuracy, and the audited versions were cheaper and, in one migration, more accurate (current figures: the Cost Optimization URL in `shared/live-sources.md`).
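
Two of the sub-levers above are mechanical enough to sketch: picking a downscale target for images, and printing each search passage once. The helper names and the result shape (query -> list of `(label, text)` pairs) are assumptions, and the token estimate uses the rough 28×28 patch rule, to be verified against the Vision docs.

```python
import math


def fit_within(width: int, height: int, max_w: int = 1280, max_h: int = 720) -> tuple:
    """Hypothetical helper: target size that keeps the aspect ratio and never upscales."""
    scale = min(max_w / width, max_h / height, 1.0)
    return max(1, round(width * scale)), max(1, round(height * scale))


def approx_image_tokens(width: int, height: int) -> int:
    """Rough estimate only: one token per 28x28 patch, partial patches rounded up."""
    return math.ceil(width / 28) * math.ceil(height / 28)


def dedupe_passages(results: dict) -> str:
    """Render each passage once under its citation label, tagged with its queries."""
    merged = {}  # insertion order keeps the first-seen ranking
    for query, passages in results.items():
        for label, text in passages:  # assumption: one label always means one passage
            entry = merged.setdefault(label, {"text": text, "queries": []})
            if query not in entry["queries"]:
                entry["queries"].append(query)
    return "\n\n".join(f"[{label}] (queries: {', '.join(e['queries'])})\n{e['text']}"
                       for label, e in merged.items())


print(approx_image_tokens(*fit_within(3840, 2160)))  # 1196
rendered = dedupe_passages({"q1": [("d1", "alpha"), ("d2", "beta")], "q2": [("d1", "alpha")]})
print(rendered)
```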

**Caveat for the whole section**: a smaller prefix is not automatically a cheaper task. Deferring context means the model may spend discovery turns fetching what it previously read inline. Validate against the eval - on the cookbook's workload, wrapping the manual in a tool matched the explicit-breakpoint config on cost and lost accuracy. These changes edit `system` or `tools`, so where the harness can, apply them to new conversations only; otherwise say in the report what a conversation already in flight pays when they deploy: a restarted cache and, on models that run the preserved-thinking check, invalid thinking blocks in its history (§ 2.1). Tools declared up front with `defer_loading` are the form that stays valid.
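
A rough comparison shows why deferral can break even or lose. This sketch counts cost in uncached-input-token equivalents per task; the function names, token counts, and the `read_mult` and `out_mult` values are illustrative assumptions (take real multipliers from the Pricing URL), and it ignores later re-reads of fetched sections, which flatters deferral.

```python
def inline_cost(doc_tokens, requests_per_task, read_mult):
    """Whole document sits in a warm cached prefix and is read on every request."""
    return requests_per_task * doc_tokens * read_mult


def deferred_cost(discovery_turns, context_tokens, section_tokens,
                  call_tokens, read_mult, write_mult, out_mult):
    """Each discovery turn re-reads the context, emits a tool call, and caches a section."""
    per_turn = (context_tokens * read_mult
                + call_tokens * out_mult
                + section_tokens * write_mult)
    return discovery_turns * per_turn


# Assumed multipliers relative to the uncached input price.
READ, WRITE, OUT = 0.1, 1.25, 5.0
inline = round(inline_cost(30_000, 3, READ))                                # 9000
two_turns = round(deferred_cost(2, 5_000, 2_000, 200, READ, WRITE, OUT))    # 8000
three_turns = round(deferred_cost(3, 5_000, 2_000, 200, READ, WRITE, OUT))  # 12000
```

Under these numbers a single extra discovery turn flips the result, which is why the eval, not the prefix size, decides.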

### 2.3 Agent-loop hygiene - keep long loops from compounding

Only relevant when the profile shows deep loops with bulky accumulating results; short loops never trigger these and the added machinery is pure overhead.

- **Context editing** (clearing old tool uses or thinking) **is a context-window tool, not a savings lever.** Every clearing pass rewrites the cached conversation, which works against prompt caching - in the run measured for the platform docs, context editing cost more than it saved. Use it to make room in the window; set the trigger high enough that clears stay infrequent, and clear in a few large batches rather than every turn (`clear_at_least` sets the minimum a clear must remove, so a clear is skipped unless it removes enough to be worth the cache write). On models that run the preserved-thinking check it is also the safe way to clear: the check compares the conversation as sent, so server-side clearing and compaction do not count as edits, whereas the same trim done client-side does.
- **Compaction** (the server-side summarize-and-continue edit) pays only in sessions long enough to need it; on the long run measured for the platform docs it took roughly a third off the bill, and on the short run it saved nothing. Where the platform offers on-demand compaction the docs prefer it to the token-threshold form (status and platforms: the **Compaction** URL in `shared/live-sources.md`). A custom `instructions` string replaces the default summarization prompt rather than adding to it, so write it to keep the task-critical state the default would have kept; and the summarization call is billed like any other request (it shows under `usage.iterations`).
- **Client-side pruning at natural boundaries - gated on models that run the preserved-thinking check**: collapsing bulky tool results to one-line extracts when a work phase completes rewrites earlier turns. On those models (the Preserved thinking page says which - URL in § 2.1) that invalidates every later thinking block, and the `preserved-thinking-migration` guide lists it as having no workaround (`shared/preserved-thinking-migration.md` § Severity tiers). There, size tool results and images before the first request that carries them and clear later through the server-side edits above; client-side, what stays valid is a compaction that replays nothing earlier (one summary message), or a prune after which the client drops every later thinking block, at the cost of that reasoning. Elsewhere the prune works as before: keep the message array byte-identical between prunes so each prune is one cold cache miss rather than a new miss every turn.
- **Subagents for self-contained bulky steps**: a nested loop absorbs its own heavy tool results and hands back one line, optionally on a cheaper model. Skip when the deciding model needs the intermediate context to judge well - and note the subagent starts a fresh prefix with no cache shared with the parent.
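
One way to estimate whether a clear (or a client-side prune) is worth its cache write is a break-even calculation. This is a simplified sketch: it assumes everything kept after the clear point is rewritten once instead of read, and that the removed tokens would otherwise have been read from cache on every remaining request. The function name and the 0.1 read multiplier are assumptions; check current multipliers on the Pricing URL.

```python
def break_even_clear(kept_after_tokens, remaining_requests, read_mult, write_mult):
    """Tokens a clear must remove before it saves more than it costs."""
    # Cost: the kept suffix is written to cache instead of being read from it.
    rewrite_cost = kept_after_tokens * (write_mult - read_mult)
    # Saving: each removed token skips one cache read per remaining request.
    saving_per_token = remaining_requests * read_mult
    return rewrite_cost / saving_per_token


# Hypothetical loop: 50K tokens kept after the clear point, 0.1x reads (assumed).
near_end = round(break_even_clear(50_000, 10, 0.1, 1.25))   # 57500
long_run = round(break_even_clear(50_000, 100, 0.1, 1.25))  # 5750
```

The threshold falls as the remaining loop gets longer, so the result is a plausible starting value for `clear_at_least`, to be confirmed against measured usage.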

### 2.4 Output tokens

- **`max_tokens` is a backstop, not a tuning knob.** The model never sees it; hitting it cuts the response off mid-thought with `stop_reason: "max_tokens"`. In Anthropic's coding runs a tight cap cut off a large share of attempts, few of which solved the task - capped runs spent less per attempt and bought proportionally fewer solves, so cost per solved task didn't improve. Set it to 64,000 for agentic work (also the published starting point at `xhigh` or `max` effort), or up to the model's maximum output (listed in `shared/models.md`) where a single cut-off attempt is costly. Stream responses that large, and treat `stop_reason: "max_tokens"` as a failed attempt rather than retrying at the same cap. Before setting it, check the target model's section of the Effort page (the **Effort Parameter** URL in `shared/live-sources.md`): a `max_tokens` value recommended there replaces the 64,000.
- **To shorten visible responses**, specify the exact output shape in the prompt, ideally with an example. To shorten reasoning, use the effort parameter (§ 2.6) - not `max_tokens`, and not an unchecked switch-off of thinking: some current models reject a disabled or budgeted `thinking` configuration with a 400, so read SKILL.md -> Thinking & Effort for the target model before proposing any `thinking` change. Where thinking is always on, effort is the main control over thinking spend, and a workload that ran without thinking can bill more output tokens after moving to such a model.
- **Stop sequences as content-aware early exits**: register a sentinel the model emits when it cannot proceed (for example `<CANNOT_REVIEW>`), so it stops instead of spending tokens explaining.
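
A minimal sketch of the backstop and the sentinel together, using plain dicts for the request body and the response. It assumes the Messages API's `stop_sequences` request field and the `stop_reason` / `stop_sequence` response fields; the helper names, the instruction wording, and the outcome labels are hypothetical.

```python
SENTINEL = "<CANNOT_REVIEW>"


def build_request(model, system, user_text):
    """Request body with a generous backstop and an early-exit sentinel."""
    return {
        "model": model,
        "max_tokens": 64_000,  # backstop only; stream responses this large
        "stop_sequences": [SENTINEL],
        # Hypothetical wording: the model must be told when to emit the sentinel.
        "system": f"{system}\nIf you cannot proceed, output {SENTINEL} and nothing else.",
        "messages": [{"role": "user", "content": user_text}],
    }


def classify(response):
    """Map a finished response to a hypothetical outcome label."""
    reason = response["stop_reason"]
    if reason == "max_tokens":
        return "failed"  # cut off mid-thought: do not retry at the same cap
    if reason == "stop_sequence" and response.get("stop_sequence") == SENTINEL:
        return "declined"  # model exited early instead of explaining
    return "normal"  # any other stop reason goes to the usual handling
```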

### 2.5 Batch processing

Batch takes 50% off **every token in the request, including cache reads and writes** - the discounts stack. It is the second-largest free lever after caching for unattended agent work: evaluation runs, backfills, scheduled jobs.
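
To see the stacking, price one request from its `response.usage` fields with and without batch. In this sketch the per-million prices and the 0.1 read multiplier are placeholders, not real rates (take those, and the write multiplier for your cache TTL, from the Pricing URL); `request_cost` is a hypothetical helper.

```python
def request_cost(usage, in_price, out_price, read_mult, write_mult, batch=False):
    """Dollar cost of one request; prices are per million tokens."""
    input_units = (usage["input_tokens"]
                   + usage["cache_creation_input_tokens"] * write_mult
                   + usage["cache_read_input_tokens"] * read_mult)
    dollars = (input_units * in_price + usage["output_tokens"] * out_price) / 1_000_000
    # The batch discount applies after the cache multipliers, so the two stack.
    return dollars * 0.5 if batch else dollars


usage = {"input_tokens": 1_000, "cache_creation_input_tokens": 0,
         "cache_read_input_tokens": 20_000, "output_tokens": 500}
# Placeholder prices ($1 in, $5 out per million) and an assumed 0.1x read multiplier.
sync_cost = request_cost(usage, 1.0, 5.0, 0.1, 1.25)
batch_cost = request_cost(usage, 1.0, 5.0, 0.1, 1.25, batch=True)
```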

- Results arrive asynchronously within 24 hours; that window is an expiry, not an SLA. Keep user-facing work synchronous.
- Batch requests are single-shot - no mid-batch tool loop. A tool loop can sometimes be flattened into one batchable request by pre-fetching its inputs; in the cookbook's worked example that ran at roughly half the interactive config's cost. It is an architecture decision, though, not a parameter: it changes how the model reasons (the flattened run held its pass rate less firmly), and cache hits inside a concurrent batch are best-effort.
- Not available for Managed Agents sessions (current mechanics and availability: the **Batch Processing** URL in `shared/live-sources.md`).
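
A sketch of flattening a tool loop into single-shot batch entries, assuming the `custom_id` plus `params` entry shape (confirm it at the Batch Processing URL). The `prefetch` callable, the task fields, and the 4,096-token cap are hypothetical stand-ins for whatever the loop's tools used to fetch.

```python
def flatten_to_batch(tasks, prefetch, model, system):
    """One batch entry per task, with tool inputs inlined instead of fetched."""
    entries = []
    for task in tasks:
        # Hypothetical: prefetch(task) returns the texts the tools would have returned.
        context = "\n\n".join(prefetch(task))
        entries.append({
            "custom_id": task["id"],  # key for matching results back to tasks
            "params": {
                "model": model,
                "max_tokens": 4_096,  # assumed cap for a single-shot answer
                # identical across entries, with an explicit breakpoint; batch hits are best-effort
                "system": [{"type": "text", "text": system,
                            "cache_control": {"type": "ephemeral"}}],
                "messages": [{"role": "user",
                              "content": f"{context}\n\n{task['question']}"}],
            },
        })
    return entries


tasks = [{"id": "claim-1", "question": "Is this claim covered?"}]
entries = flatten_to_batch(tasks, lambda t: ["policy text", "claim text"],
                           "some-model", "You review claims.")
```

Match results by `custom_id` rather than position, and run the flattened form through the eval before trusting the saving.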

### 2.6 Effort and budgets - the first tradeoffs

From here down, every lever trades capability for cost. Sweep on the eval, one change at a time.
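
For the effort lever, a one-change-at-a-time sweep can look like this minimal sketch. It assumes each sample is a request body as a dict and that `send` (hypothetical, like `sweep_effort`) calls the API with mutating tools already stubbed and returns whatever the eval needs to score.

```python
import copy


def sweep_effort(requests, levels, send):
    """Run every request at one effort level before starting the next level."""
    results = {}
    for level in levels:
        rows = []
        for request in requests:  # stable order keeps cache reads comparable
            cell = copy.deepcopy(request)  # never mutate the frozen sample
            # The only field that differs between cells.
            cell.setdefault("output_config", {})["effort"] = level
            rows.append(send(cell))  # hypothetical: returns output plus usage
        results[level] = rows
    return results
```

Pass only levels the target model accepts with the `thinking` setting the code sends.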

- **Sweep effort before touching the model** (on models that expose an effort parameter - check `shared/models.md` or the **Effort Parameter** URL in `shared/live-sources.md`). Use only the levels the model accepts with the `thinking` setting the code sends - some settings reject the top levels with a 400 (read that model's whole row in SKILL.md -> Thinking & Effort, not only its Effort levels cell). Effort scales thinking and tool-call depth without changing the model. Test each level in a separate session - changing top-level effort mid-session invalidates the cache and distorts the comparison. Sweep mechanics that keep the comparison honest:
  - Cells are byte-identical except `output_config.effort`; same model throughout. Complete every sample request at one setting before starting the next, in a stable order, so cache reads are comparable across settings - and if the cache meters still differ materially between settings, say so and weight the read toward output-side cost.
  - Include a hard case the user knows about: curves are flattest on easy tasks, and the hard tail is where higher effort earns its cost.
  - **Side-effect gate**: if replaying a sample request executes tools that mutate real state, point the replay at a scratch environment or stub those tools first; a sweep is never worth a production mutation. If that isn't possible, sweep only the requests that are safe to replay and say so.
  - Read the curve as flat (the lower setting does this workload's work), steep (the higher setting is earning its cost - now a measured number rather than a fear), or mixed (name which tasks flipped - those are the candidates for the re-run-failures and per-user-turn effort levers below). Differences of a task or two of pass rate, or cents of mean cost, are within noise on single runs; the remedy is repeat trials at the settings in contention, offered with their cost.
  - The curve is per-workload *and* per-model. Keep the sample and the outcome check where the report says they live, and re-sweep after a model migration, a major prompt change, or a workload shift. Default effort differs by model, and the token allocation behind each level can change between models, so after a migration run a fresh sweep from the new model's own default (SKILL.md -> Thinking & Effort) rather than carrying a level over.

  What to expect by workload shape:
  - Research and knowledge work: nearly flat curves - in Anthropic's runs `low` gave up a few points for a third to a half off cost per task, `medium` matched `high`'s accuracy for noticeably less, and `high` bought nothing measurable over `medium`. Lower effort is also faster.
  - Long-horizon coding: a real tradeoff - each step down gave up a few points of pass rate (single digits in the published runs) for a substantially lower cost per task, and the highest settings bought little for a large multiple of the cost.
  - Hard work does not automatically need high effort: on one deep-research benchmark the published scores were nearly level across `low`, `medium`, and `high` while cost per task climbed. Only the sweep says whether more effort still buys accuracy on this workload.
  - Current curves per model: the Cost Optimization URL in `shared/live-sources.md`.
- **Re-run failures at higher effort** - when the workload has a usable failure signal (tests, a checker, a validator). Run everything at a low setting and re-run only the failures at a higher one: in Anthropic's coding runs this matched or slightly beat the pass rate of running everything at the higher setting, for a little over half the cost, counting the failed cheap attempts. Use this for the saving, not the lift, and price in the checker and the doubled wall-clock time on failures.
- **Vary effort between user turns** when the sweep's curve is mixed: run routine user turns at the lower setting and raise effort only for the ones that need it. Use the per-message form, which keeps the cached prefix (where it's accepted, when a change takes effect and how long it holds: the **Per-message Effort** URL in `shared/live-sources.md`). Something has to decide which turns are hard: the task type where the application knows it, or a classifier, whose own cost and mistakes count. Validate it on the eval like any other tradeoff.
- **Tell the model that time matters, and show it the elapsed time**, when wall-clock time matters: the published runs finished sooner and cost less per task for a small score cost. Append the clock as a new message after the newest user message (a mid-conversation system message where the model accepts one), never by rewriting `system` - recipe and figures: the Cost Optimization URL in `shared/live-sources.md`. Validate it like any other tradeoff.
- **Task budgets** (the model sees the budget and paces itself - this is the budget control that saves money): start from the 99th percentile of per-task token spend without a budget, then test up or down. The budget is advisory - it steers the model rather than stopping it - so verify adherence on the workload. Measured on coding: pass rate fell a few points as the budget tightened while cost per task fell by a much larger share - budgets bought efficiency at a price in pass rate that grows as they tighten. Budgets below the documented floor are rejected; very tight budgets can produce refusal-like behavior; set the budget once on the first request - a mid-task change invalidates the cache. Check model availability before wiring it in (beta, and not available on every current model) - parameter shape, the streaming requirement, and supported models are in this skill's SKILL.md -> Task Budgets (Quick Reference) and `shared/model-migration.md` -> Task Budgets.
- **Backstops that don't save per-task money but cap the damage**: a Managed Agents session budget is a hard dollar stop; a workspace spend limit is the final backstop on the whole workspace. On the Default Workspace the workspace limit can miss some usage, such as Managed Agents sessions; the organization's spend limit covers that usage.
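
Two of the levers above reduce to short routines: re-running failures at higher effort, and picking a starting task budget. This is a sketch under stated assumptions: `attempt` is a hypothetical callable that runs and checks one task and returns `(passed, cost)`, `floor` stands for the documented minimum budget, and the percentile uses the nearest-rank method.

```python
import math


def run_with_escalation(tasks, attempt, low, high, check_cost=0.0):
    """Try each task at `low`; retry only failures at `high`. Returns (solved, spend)."""
    solved, spend = 0, 0.0
    for task in tasks:
        for effort in (low, high):
            passed, cost = attempt(task, effort)  # hypothetical run-and-check
            spend += cost + check_cost  # failed cheap attempts and the checker both count
            if passed:
                solved += 1
                break
    return solved, spend


def starting_budget(unbudgeted_tokens, floor):
    """99th percentile (nearest rank) of per-task spend, never below the floor."""
    ordered = sorted(unbudgeted_tokens)
    rank = math.ceil(99 * len(ordered) / 100)
    return max(ordered[rank - 1], floor)
```

Compare `spend / solved` against running every task at the higher setting; the escalation only earns its place if that ratio drops without the solve count falling.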

### 2.7 Model selection - last, deliberately

Model choice constrains the intelligence ceiling, which is why it comes after every lever that doesn't. (The exception is when the project has an eval and you are running the hillclimb loop: there `shared/evals/cost-hillclimb.md` walks model x effort early, because an eval can detect the case where a stronger model at lower effort is the cheaper cell. Without an eval that case is invisible and a model swap stays the riskiest change - keep it last.)

- **Check for an upgrade before a step-down.** If the workload runs a model a generation or two behind the current one in its tier, the cheapest lever can be the model string: in the published runs the cheapest upgrade was often the new model at a lower effort setting. That direction is not guaranteed - on a coding benchmark Claude Fable 5.2 at its default effort cost more per solved task than Claude Fable 5.1, and on one research benchmark it cost less per task but scored lower - so measure it on this workload before assuming it saves. It is still a migration - run the `migrate` subcommand for the breaking changes, re-run the prompt audit (§ 2.2), and re-sweep effort from the new model's default.
- **Price candidates in cost per completed task on your own traffic**, including the larger model at reduced effort - per-token price lists do not predict the ranking. In Anthropic's runs on one coding subset, a model with twice the token prices of the tier below it, run at `low` effort, matched that lower model at its default effort for about 7% more per solved task. Claude Fable 5.1 and the model one tier below it both largely saturate that subset, so the lower model at its default effort matched Claude Fable 5.1 for a fraction of the cost. Which model to start from is not this guide's call: take the current starting-point recommendation and per-task comparisons from the Cost Optimization URL in `shared/live-sources.md`, and current rates from the Pricing URL there. At the other end, the smallest model answered knowledge questions at a fraction of the cost per question of the model one tier below Claude Fable 5.1, with markedly lower accuracy - it fits high-volume work with checkable outputs, not long agentic loops.
- **Price the tail, not the median.** Compare models on the hardest tenth of the workload: on the typical task every model looks similar and the cheapest looks best, but the bill is decided by the tasks the cheap model fails - and the tail is where the money goes even when nothing fails (on one 20-problem research run, two problems carried 43% of the spend).
- **The stepping-down method**: sweep effort on the current model first. If `low` passes the eval, drop one model tier and **confirm which parameters and effort levels the target tier supports** (SKILL.md -> Thinking & Effort), including the `thinking` configuration the current code sends, which the target may reject. Reset effort to that tier's default (not a hardcoded level; the default and the supported range vary by model) and re-sweep down from there; on a tier without `effort` support, evaluate at its single default only. Move one notch at a time, against the eval - and when there is no cheaper tier, the lever is exhausted; say so rather than inventing a step. Current model lineup and discovery: `shared/models.md`; for model-swap mechanics and per-target breaking changes, the `migrate` subcommand (`shared/model-migration.md`). Switch between conversations, not inside one: a mid-conversation switch cold-starts the cache and, where the new model cannot read the old one's thinking blocks, continues without that reasoning (`shared/preserved-thinking-migration/causes.md` § Switching models mid-conversation).
- **Two models can beat one, in exactly two measured shapes** - both are architecture changes; validate like one, and any design that routes a single conversation between models inherits the model-switch costs above:
  - **Advisor** (a cheaper executor runs the loop and consults a frontier model on hard decisions): pays when the capability gap between the two models is wide and the executor actually consults. The consult rate is the fragile variable - lowering effort can drop a pairing from consulting on most tasks to almost none, and then it scores below the executor alone - and gating the consult well requires a cheap signal; asking the executor to recognize the hard cases itself demands the very judgment it's missing. Benchmark first: on Anthropic's coding benchmark the flagship pairing landed about on the executor model's own effort curve - the advisor bought roughly what more effort did - so sweep effort and price the stronger model alone before adding the advisor.
  - **Orchestrator** (a frontier model plans and delegates bulk work to cheaper workers): buys something only when there is bulk to hand off - many independent pieces, ideally too many for one context window. On work larger than any context window it cost about half as much as the frontier model solo, for a lower score; on routine search work it paid as tail insurance (about half the average cost, less still at the expensive tail) but reversed on the harder full set. When the work is one dependent chain, or fits in a single context, the orchestrator pays for a plan, a handoff, and a merge that a single model gets for free - in every such case measured, the coordinator's model alone at lower effort came out ahead.
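
Pricing a candidate per completed task, and on the tail, can be sketched as follows. The record fields (`id`, `passed`, `cost`), the `hard_ids` set marking the hardest tenth, and the sample numbers are all hypothetical.

```python
import math


def price_candidate(runs, hard_ids):
    """Cost per solved task overall and on the hard tail, plus spend concentration."""
    def per_solve(rows):
        solved = sum(r["passed"] for r in rows)
        # Failed attempts still bill, so they stay in the numerator.
        return sum(r["cost"] for r in rows) / solved if solved else math.inf

    costs = sorted((r["cost"] for r in runs), reverse=True)
    top = math.ceil(len(costs) / 10)  # the costliest tenth of tasks
    return {
        "cost_per_solve": per_solve(runs),
        "tail_cost_per_solve": per_solve([r for r in runs if r["id"] in hard_ids]),
        "top_tenth_share": sum(costs[:top]) / sum(costs),
    }


# Hypothetical cheap model: solves nine easy tasks, fails the one hard task.
runs = [{"id": i, "passed": True, "cost": 1.0} for i in range(9)]
runs.append({"id": 9, "passed": False, "cost": 4.0})
report = price_candidate(runs, hard_ids={9})
```

Here the median task costs 1.0 and looks cheap, while the tail cost per solve is infinite because the hard task was never completed.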

## Step 3: Apply, measure, keep or revert - one lever at a time

- Work down the ranked shortlist to decide which levers earn a diff - but **apply shortlisted levers in the § 2 order** (free wins -> effort/budgets -> model), not in savings-rank order: the ranking decides inclusion and where the eval budget goes; the § 2.x numbering decides sequence. Each lever that earns a place becomes **its own diff** (one lever per diff, so a revert is clean and each effect is attributable), applied and then measured: re-run the eval covering that lever's traffic class, and read pass rate and cost per task together against the previous kept configuration (the baseline for the first lever only). A lever that saves money and gives back accuracy is not an optimization - revert it and record why. A lever touching a path no eval covers cannot be validated by the eval you have: a free win there is measured on cost only, and the report says so; a tradeoff there stays an unapplied proposal (Step 0.2's marking rule).
- **Ask for the measurement budget once, not per run.** Present the validation plan with its total expected runs and cost - an effort sweep is several configurations at several trials each - and get it approved as a budget; within an approved budget, individual runs need no fresh approval. A shadow-run on live traffic roughly doubles production spend while it runs: it is its own approval.
- **Never keep or revert on a one-case swing.** Repeat trials within the approved budget until the decision clears the noise. The published bar - around fifty cases and at least five trials per configuration - is the standard for the production cutover; a smaller project eval is acceptable for per-lever decisions when trials are repeated. And validating a caching diff needs a warm cache: run the sample sequentially and measure from the second request on, or the 1.25x writes dominate and the free win reads as a regression.
- **When the user can provide no outcome check at all**: free wins become cost-only-measured diffs (or proposals, if no spend is approved), and tradeoffs stay unapplied proposals carrying the published expectations. Offer a manual before/after spot-check of a handful of real answers - the user's review gates free wins, never a tradeoff. For an effort sweep specifically, a cost-only run is still worth offering: the same matrix with no pass-rate column, with each task's outputs at each setting laid side by side - exactly what the user needs in front of them to judge quality themselves. State plainly in the report which mode ran, and do not invent a grader to fill the gap. If the application doesn't log usage, adding `response.usage` logging is itself a free-win diff, and where Step 1's reports are unavailable it is the measurement channel for everything after it.
- **Minimal eval recipe** - the cheapest thing that clears a tradeoff lever, so "needs an eval" is a next step rather than a dead end. Offer to build it with the user:
  - **Inputs**: a fixed set of ~20-30 real requests pulled from production logs or written by the user - enough for per-lever keep/revert decisions (the ~50-case bar above is for the final production cutover). Freeze them; every config runs the identical set.
  - **Judgment per output**: whichever is cheapest for the workload - golden answers to diff against, a short rubric the user scores each output on, or an automated checker (tests pass, JSON validates, required fields present). A model-graded judge is acceptable when nothing cheaper exists, but it is itself an approved API spend.
  - **Runner**: a script that runs the frozen inputs through one config, records each output plus `response.usage`, and reports pass rate and cost per task. Each config is one invocation; the sweep is a loop over configs.
  - **Cost and approval**: estimate it (inputs × configs × baseline cost per task) and get the user's go-ahead before running - this is real API spend under the standing approval rule.
- Keep-or-revert is decided locally, on the eval evidence. Shadow-run the winning configuration on live traffic before cutover, keep the eval running after it, and confirm the savings in the usage and cost reports **after** cutover - only where the traffic is attributable (Step 1's shared-key caveat applies to the confirmation read too). Read both sides of the comparison from the same API, with the same bucket width, both ends on bucket boundaries, and `ending_at` at or before a `data_refreshed_at` you have already seen. For a same-day token comparison, a Console organization can read `usage_report/messages` with hourly buckets for both sides. No legacy report has today's dollars: read those from `/analytics/cost` once its `data_refreshed_at` covers both sides (`shared/admin-api.md` -> Usage and Cost Analytics).
- Expect most levers not to fit any given workload. On the cookbook's worked example, most didn't earn a place - tool schemas too small for tool search, loops too short for editing or compaction, no numeric work for code execution - and the levers that came closest on cost each gave back a correct answer. The profile from Step 1 exists so optimization isn't blind.
- Plot configurations as score versus cost per task and take the Pareto frontier - that is what the cutover decision reads from.
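
The minimal eval runner and the frontier read can be sketched together. This assumes three hypothetical callables - `call` (returns the output and `response.usage` for one input), `check` (the outcome judgment), and `price` (usage to dollars at current rates) - and the config names and scores in the example are made up.

```python
def run_config(inputs, config, call, check, price, trials):
    """Run the frozen inputs through one config; return pass rate, cost per task, records."""
    records = []
    for _ in range(trials):
        for item in inputs:  # sequential, so the cache is warm after the first request
            output, usage = call(config, item)  # hypothetical API wrapper
            records.append({"input": item, "output": output, "usage": usage,
                            "passed": check(item, output), "cost": price(usage)})
    pass_rate = sum(r["passed"] for r in records) / len(records)
    cost_per_task = sum(r["cost"] for r in records) / len(records)
    return pass_rate, cost_per_task, records


def pareto_frontier(configs):
    """Names of configs that no other config beats on both score and cost."""
    frontier, best_score = [], float("-inf")
    # Cheapest first; on a cost tie, the higher score comes first.
    for name, (score, cost) in sorted(configs.items(), key=lambda kv: (kv[1][1], -kv[1][0])):
        if score > best_score:
            frontier.append(name)
            best_score = score
    return frontier


# Hypothetical (pass rate, cost per task) pairs.
scores = {"baseline": (0.90, 0.40), "cached": (0.90, 0.20),
          "cached+low": (0.84, 0.12), "bigger": (0.93, 0.55)}
frontier = pareto_frontier(scores)  # ['cached+low', 'cached', 'bigger']
```

`baseline` drops out because `cached` reaches the same score for less; gaps between neighboring frontier points still have to clear the noise bar before they decide anything.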

## Workload shape -> lever

Adapted from the cookbook's takeaways table, for mapping a profile to levers (row 1's watch-out is extended):

| Where the cost is | Reach for | Skip it or watch out when |
|---|---|---|
| Same system prompt and tools re-billed on every call | Prompt caching with auto first, then an explicit breakpoint on the static prefix when many independent conversations share it or prefix layers change at different rates, and the 1-hour TTL or a keep-alive where gaps run past five minutes (§ 2.1) | Anything dynamic sits above the breakpoint - move that content into the user turn. And a cache that already reads well needs nothing: concurrent-batch misses (§ 2.5) aren't breakers, and a 1-hour TTL doesn't reach calls that are hours apart |
| Large reference document in every prompt | Move it behind a tool or skill | Each call needs most of the document rather than a section, or the eval shows misses on cases that hinge on rules the model has to go looking for |
| Many or heavy tool schemas | Tool search with `defer_loading` | Under roughly 10K schema tokens, where the search step is overhead |
| Images, PDFs, or large files in context | Downscale images to what the task needs, and use the Files API plus code execution for tables and PDFs | There is nothing to extract or compute so the sandbox only adds tokens |
| Unbounded user-supplied input | Token counting as an ingestion gate | |
| Bulky results piling up across a long loop | Context editing or compaction server-side; a client-side prune at natural boundaries, gated on models that run the preserved-thinking check (§ 2.3) | Loops are short or the cleared content is still needed. Every edit breaks the cache from that point, and a client-side edit of earlier turns also invalidates later thinking on models that run the preserved-thinking check |
| One self-contained step with bulky intermediates | Subagent, optionally on a cheaper model | The deciding model needs that intermediate context to judge well |
| Long visible responses | Specify the output shape with an example, with `max_tokens` as a backstop and a stop-sequence sentinel for early exits | |
| Thinking and tool calls dominate, and the eval has headroom | Lower `effort` first; check for a newer model in the tier (§ 2.7), then drop a model tier and re-sweep effort | Always a direct capability trade, so step down one notch at a time against the eval |
| Mostly routine cases with a few hard ones | Advisor tool on a cheaper driver | There is no cheap signal to gate the consult, leaving the driver to spot hard cases itself |
| No one is waiting on the response | Batch API, flattening a tool loop into one request by pre-fetching its inputs if you have to | A user is waiting, or flattening changes how the model reasons |

## Step 4: Deliverables

1. **The cost profile and plan**: the Step 0 assumptions (scope, quality bar, baseline), the Step 1 token profile, and the levers chosen with the measured expectation each one carries - plus the levers deliberately skipped and why, so the next person doesn't re-litigate them. Label the shortlist table as ranked by savings ceiling, not application order, so it can't be misread as the diff sequence.
2. **The changes**: one diff per lever so effects attribute - applied and measured (expected versus measured cost per task, pass rate held or not) where the user approved the runs; left as proposals carrying their expected savings and published quality cost where they didn't, or where a tradeoff lever still needs an eval. When nothing cleared the ranking floor, this deliverable is "no changes recommended" - a successful outcome; say it plainly rather than manufacturing a lever.

**Report skeleton** (section order and required columns - keep the rest flexible):

- **Scope / quality bar / baseline / platform / pages fetched, with dates** (Step 0 assumptions)
- **Token profile** (Step 1)
- **Ranked shortlist** - table columns: `Lever | Type (free win / tradeoff) | Savings ceiling | Data source (measured / usage logs / code estimate)`. Ceiling is in the unit tier the data supports (Step 1 -> Rank the levers). Caption the table "ranked by savings ceiling, not application order."
- **Proposed changes** - one diff per lever, numbered in § 2 application order (free wins -> effort/budgets -> model), each tagged *applied and measured* / *proposed* / *needs an eval*
- **Levers skipped** and why (including any dropped for platform availability)
- **Next step / approvals needed** - measurement budget ask, eval prerequisite (name `/claude-api build-eval` for a fuller eval than Step 3's minimal recipe; with an eval, Step 3 measures this shortlist, or `/claude-api hillclimb` with the goal "Cut cost per request" runs its own search), or "no changes recommended"
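
The skeleton orders the same levers two ways - by savings ceiling in the shortlist, by § 2 number in the proposed changes. A small sketch of keeping them apart, with hypothetical field names and made-up ceilings:

```python
def shortlist_table(levers):
    """Markdown shortlist, ranked by savings ceiling (not application order)."""
    rows = ["| Lever | Type | Savings ceiling | Data source |", "|---|---|---|---|"]
    for lv in sorted(levers, key=lambda lv: lv["ceiling"][1], reverse=True):
        low, high = lv["ceiling"]
        rows.append(f"| {lv['name']} | {lv['type']} | ${low}-${high} | {lv['source']} |")
    return "\n".join(rows)


def application_order(levers):
    """Diff sequence follows the section number: free wins, effort/budgets, model."""
    return [lv["name"] for lv in sorted(levers, key=lambda lv: lv["section"])]


levers = [  # hypothetical ceilings, all in the same unit tier (measured dollar ranges)
    {"name": "Model step-down", "type": "tradeoff", "ceiling": (700, 900),
     "source": "measured", "section": (2, 7)},
    {"name": "Prompt caching", "type": "free win", "ceiling": (500, 600),
     "source": "measured", "section": (2, 1)},
]
```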

## Sources and live references

The measured results above come from two published Anthropic sources, and the usage and cost report facts in Step 1 from a third. Step 0 requires the first source and the Pricing page before anything is sized; fetch the cookbook and the Usage and Cost Analytics API docs when the user needs the full write-ups or schemas:

- The platform guide **Optimizing for cost and intelligence** - fetch the Cost Optimization URL in `shared/live-sources.md`.
- The cookbook **Cost optimization on the Claude API** (`https://platform.claude.com/cookbook/cost-optimization-cost-optimization`) - a runnable end-to-end worked example of this workflow.
- The **Usage and Cost Analytics API** docs - the URL in `shared/live-sources.md`; the API reference pages linked from it carry the full parameter and response schemas.
- Per-model prices: always the **Pricing** URL in `shared/live-sources.md`, never remembered rates.
- The **Preserved thinking** page (URL in § 2.1) - required whenever the plan includes a lever that edits history, `system`, or `tools`.
