# Cost-reduction search: how to structure it

Guidance for running an eval-driven search whose central goal is **reducing cost** (at
equal-or-better quality) for a Claude-powered app - typically during a migration from an
older model and prompt to a current one. This is the procedure the hillclimb loop
(`eval-hillclimb.md`) follows when the user's Step 1 goal is cost; it assumes there is an
eval to measure quality against. Without one, use `shared/cost-optimization.md` instead,
the no-eval checklist (caching -> input trim -> agent-loop hygiene -> output -> batch ->
effort -> model last). The lever order differs on purpose: with an eval you can *detect*
that a stronger model at lower effort is the cheaper cell, so the model × effort walk
comes early here; without one, a model swap is the riskiest change and belongs last.
Numbers in this file reflect measured behavior on representative benchmark evals
(practitioner reports are marked as such). They are stated so you can anticipate the
shape of results; always re-measure on the user's own eval.

## The search order

Work the levers in this order. Each position exists because running it later corrupts
or wastes the steps in between.

**Step 0 - Caching health: check first, re-verify after every lever change.**
Caching is configuration, not a search lever: its health gates the accuracy of every
cost measurement below, and its dominant failure mode is silent invalidation. Quick
health check: cache breakpoints are set; the cached prefix contains no dynamic content;
`cache_read_input_tokens` is nonzero in responses. Do not restate or re-derive caching
design here; follow the skill's prompt-caching guidance (`shared/prompt-caching.md` in
the shipped package). Its load-bearing practices: re-verify cache health after every
change, not just at setup; know what a healthy cache loop looks like in the usage
fields; and when reads drop, hunt down the specific invalidator. Re-run this health
check after EVERY model or effort decision below.

Two scoping facts matter for every step below: the cache is per-model, and on the
Messages API the top-level effort shapes the rendered prompt. A mid-conversation change
of the top-level effort can invalidate all or part of the cache (the **Effort
Parameter** URL in `shared/live-sources.md`; a raw-API probe on a current top-tier model
re-billed the full prefix on 3 of 3 effort switches and on none of 9 same-effort
continuations). The per-message form keeps the cache on the models and `thinking`
settings that accept it (the **Per-message Effort** URL). Reports from first-party
product surfaces about keeping the cache do not transfer to API customers, because the
serving path differs: check any such claim with an API-side probe. The upshot: a lever
change can silently convert a healthy cache into a cost regression that looks like model
behavior, so re-verify cache health after every step of the model×effort walk (Step 2),
not only at setup.
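
A minimal sketch of the usage-field half of that check, assuming each response's `usage`
object has been logged as a dict in turn order. The helper names and the 0.5 threshold
are hypothetical, and the token counts are made up for illustration.

```python
def cache_read_share(usage: dict) -> float:
    """Fraction of one request's prompt tokens that were served from the cache."""
    read = usage.get("cache_read_input_tokens") or 0
    written = usage.get("cache_creation_input_tokens") or 0
    fresh = usage.get("input_tokens") or 0  # neither read from nor written to the cache
    total = read + written + fresh
    return read / total if total else 0.0


def cache_misses(usages: list[dict], min_share: float = 0.5) -> list[int]:
    """Indices of turns after the first whose read share fell below min_share."""
    # ASSUMPTION: 0.5 is an illustrative threshold; turn 0 is expected to be cold.
    return [i for i, u in enumerate(usages) if i > 0 and cache_read_share(u) < min_share]


# Made-up conversation: turn 2 re-writes the whole prefix, as after an effort switch.
turns = [
    {"input_tokens": 50, "cache_creation_input_tokens": 9000, "cache_read_input_tokens": 0},
    {"input_tokens": 60, "cache_creation_input_tokens": 400, "cache_read_input_tokens": 9000},
    {"input_tokens": 60, "cache_creation_input_tokens": 9400, "cache_read_input_tokens": 0},
]
print(cache_misses(turns))  # [2]
```

A flagged turn says where to look, not what broke; diff that request against the previous
one to find the invalidator.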

**Step 1 - Audit the existing prompt and request config.**
Dated prompt content and legacy request parameters corrupt every later comparison. In
the harder arm of a measured migration (a heavily dated, extended prompt), the model
upgrade alone barely moved accuracy, while auditing the same prompt moved it more than
ten times as far; the milder arm of the same migration (lightly planted cruft) measured
a multiple of ~2×, so the multiple scales with how dated the prompt is. A planted legacy
thinking configuration (a dated budget-tokens shape) was rejected outright - field-level,
on every current model, probe-verified - and had to be re-authored before any comparison
could run at all. The period-correct form that does run everywhere inflates cost instead
of crashing, which is worse, because nothing forces you to notice it. Newer models follow
legacy scaffolding MORE literally, so a model swap judged under a dated prompt can
mis-rank models, and can even *add* cost. The audit is cheap, runs once, and de-noises
everything after it. Before any measurement you intend to keep, run `prompt-audit` (the
procedure ships as `shared/prompt-audit.md`) and check request parameters against the
current API surface (see the model-migration guide).
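
The request-config half of the audit can be partly mechanized. This is a sketch, assuming
the request body is available as a plain dict; `LEGACY_KEYS` is a hypothetical review
list seeded with the budget-tokens field mentioned above, to be filled from the
model-migration guide rather than from memory.

```python
# ASSUMPTION: hypothetical review list; populate it from the model-migration guide.
LEGACY_KEYS = {"budget_tokens"}


def find_legacy_keys(config, path: str = "") -> list[str]:
    """Return the dotted path of every key in LEGACY_KEYS, at any nesting depth."""
    hits = []
    if isinstance(config, dict):
        for key, value in config.items():
            here = f"{path}.{key}" if path else key
            if key in LEGACY_KEYS:
                hits.append(here)
            hits.extend(find_legacy_keys(value, here))
    elif isinstance(config, list):
        for i, item in enumerate(config):
            hits.extend(find_legacy_keys(item, f"{path}[{i}]"))
    return hits


# "example-model" is a placeholder, not a real model id.
request = {"model": "example-model", "thinking": {"type": "enabled", "budget_tokens": 8000}}
print(find_legacy_keys(request))  # ['thinking.budget_tokens']
```

A hit is a prompt to probe that field on the target model, not proof that it is rejected.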

**Step 2 - Model × effort: walk the staircase, don't sweep the grid.**
The cheapest configuration is frequently a *stronger* model at *lower* effort: the
stronger model tends to spend fewer tokens on the same task (a measured direction,
not a fixed magnitude), so it can win on cost as well as score. That
configuration is invisible to any procedure that fixes the model at default effort and
then tunes effort - and a full factorial grid finds it only by paying for every cell,
most of them in the expensive corner. Treat model × effort as one surface and search
it with a *staircase walk*: lay the cells out with model tier on one axis and effort
on the other. Cost rises with effort within each row - across tiers the measured
cost bands can overlap (see the bottom-up exception below) - and quality rises
(weakly) along both axes, so the cells that clear a pre-registered quality floor
form an upper-right region, the cheapest acceptable cell sits near that region's
lower-left boundary, and a monotone
walk from the top-left corner traces that boundary in roughly (tiers + effort notches)
cells instead of (tiers × effort notches) - and the cells it skips are the expensive
corner. (On cheap evals the walk buys pre-registrable discipline more than dollars:
one measured program's full grid cost ~$20 all-in.) Scope note: the "stronger model at lower effort" pattern is measured at list
prices on ordinary-sized tasks and is benchmark-dependent - the walk verifies it on
the user's own eval rather than assuming it.

*Set up the grid.* Rows are model tiers ordered by capability; columns are effort
notches (low -> high). Two regularities make the walk work, and the second is the
load-bearing assumption to name in the plan: within a row, cost rises with effort
(measured in every row of both programs behind this guide); and at fixed effort,
quality rises with tier (held in every measured pair; where it bends, the walk
mis-prunes, which is part of what the registered confirm exists to catch). Quality
along the *effort* axis is only weakly monotone - in one measured family the high
notch scored below low on single-run screens (a tie within the measured ~±6 noise
band, while costing 1.7× the tokens) - so the walk never leans on it. The frontier
tier above the default top row, where one exists, sits *outside* the grid as an
extension: it has repeatedly priced above the top row's medium cell (~7× the eventual
winner in one measured migration), so treat it as a quality probe, not a cost
candidate. The cost-plausibility screen below decides this per workload.

*Round-0 diagnostic (before the grid spends anything).* From the baseline repeats
already run for the noise bar, read two signals out of the transcripts: output-token
share and turns per task. The third signal - effort sensitivity - costs one or two
cheap cells on the *old* model at a different effort. Output-heavy, multi-turn, and
effort-sensitive -> expect the winner near the top rows' low cells and budget repeats
there. Input-heavy, single-shot, effort-flat -> the exception class, where per-token
price dominates; the entry cell is the same, but expect to step down quickly and
budget repeats for the bottom rows. The diagnostic sets where repeats get spent,
never where the walk enters.
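
One way to turn the three signals into a repeat budget. The cutoffs, the per-task record
shape, reading effort sensitivity as a score delta beyond the noise bar, and the "mixed"
fallback are all assumptions for illustration; the numbers are made up.

```python
from statistics import mean


def repeat_budget(tasks, effort_score_delta, noise_bar, share_cut=0.2, turn_cut=1.5):
    """Say which rows get the repeat budget. Never changes the walk's entry cell."""
    output = sum(t["output_tokens"] for t in tasks)
    total = output + sum(t["input_tokens"] for t in tasks)
    # ASSUMPTION: share_cut and turn_cut are illustrative cutoffs.
    signals = [
        output / total >= share_cut,                  # output-heavy
        mean(t["turns"] for t in tasks) >= turn_cut,  # multi-turn
        abs(effort_score_delta) > noise_bar,          # effort-sensitive
    ]
    if all(signals):
        return "top rows, low cells"
    if not any(signals):
        return "bottom rows"
    return "mixed: spread repeats"  # ASSUMPTION: fallback for split signals


agentic = [
    {"input_tokens": 6000, "output_tokens": 3000, "turns": 8},
    {"input_tokens": 4000, "output_tokens": 2000, "turns": 6},
]
single_shot = [{"input_tokens": 20000, "output_tokens": 300, "turns": 1}]
print(repeat_budget(agentic, effort_score_delta=9, noise_bar=6))      # top rows, low cells
print(repeat_budget(single_shot, effort_score_delta=1, noise_bar=6))  # bottom rows
```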

*Cost-plausibility screen (what "cost-plausible" means).* Project each candidate
tier's low cell from billing texture (a measured token profile) at matched effort: the
tier's token prices times a low-effort texture, which the round-0 diagnostic already
bought on the old model. If only the baseline's own-effort texture exists, discount it
by the measured round-0 effort ratio before applying the bar. (This is the
effort-matching requirement of rule 4 below, applied at screen time: a profile taken at
a higher effort overstates a low cell by roughly the effort ratio, and at the screen
the overstatement lands on the silent-exclusion side.)

A tier moves out to the above-grid extension only when the evidence is overdetermined,
meaning both conditions hold. First, no projection within the documented error band
brings its low cell in under the next tier down's medium cell; a bare point estimate
cannot establish "can't", since measured projection errors have run ~2× optimistic and
2.8× pessimistic. Second, no measured or reported token-economy evidence suggests the
tier closes that gap in this workload's regime (smarter tiers spend fewer tokens per
task, but how much is regime- and pair-dependent, and the measured economies so far are
single-draw readings; treat them as direction, not magnitude). The screen is one-sided
by design: when in doubt the tier stays in the grid, because the walk makes inclusion
errors cheap (the entry probe is that tier's cheapest cell, and a fail prunes a whole
column) while exclusion errors are silent (only the on-fail extension trigger can catch
one). Record the screen's verdict and its basis in the pre-registration.
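
A minimal sketch of the screen. It reuses the 2.8× pessimistic error as the favorable
edge of the band; the prices, token counts, and function names are hypothetical, cache
pricing is ignored, and the next tier's medium cost is assumed to be taken at face value.

```python
PESSIMISTIC_ERROR = 2.8  # a projection has been measured reading this much too high


def project_cost(in_price, out_price, in_tokens, out_tokens, effort_ratio=1.0):
    """Per-task dollars from per-million-token prices times a token texture.

    Pass effort_ratio > 1 when the texture came from a higher effort than the cell.
    """
    return (in_price * in_tokens + out_price * out_tokens) / 1e6 / effort_ratio


def keep_in_grid(low_projection, next_tier_medium, economy_evidence):
    """Exclude a tier only when BOTH conditions point to exclusion."""
    best_case = low_projection / PESSIMISTIC_ERROR
    return best_case < next_tier_medium or economy_evidence


# ASSUMPTION: made-up prices ($10 in, $50 out per million) and a made-up texture.
low = project_cost(10, 50, in_tokens=20_000, out_tokens=4_000)          # 0.4
print(keep_in_grid(low, next_tier_medium=0.2, economy_evidence=False))  # True
print(keep_in_grid(low, next_tier_medium=0.1, economy_evidence=False))  # False
```

In the first call the point estimate (0.4) is twice the bar, yet the tier stays: the
favorable edge of the band (about 0.14) still comes in under 0.2.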

*Enter at the highest cost-plausible new-generation tier at low effort.* Three
reasons. Only the top-left corner gives an unambiguous walk - a pass prunes in one
direction and a fail prunes in the other, while from the bottom-left corner a fail
leaves two uphill directions and no way to choose without probing both. The entry
probe is the top tier's cheapest cell, so it is budget-bounded. And it doubles as the
regime test: if the whole top row fails the floor, the eval sits at or above the
models' capability frontier - upgrading is a quality story, not a cost story; stop
searching for savings and say so. (One honest cost: the top row *before the first
pass* has no incumbent, so its rightward walk is cost-unbounded by construction.
That is the regime probe's price.)

*The walk.*

- **Pass at (tier k, effort e):** record the cell as the incumbent with cost c*, drop
  the rest of row k, and step *down* a tier - from here on, only into cells projected
  under c*. The row-drop needs no quality assumption at all: every cell rightward of
  a pass costs more than the pass, so it cannot beat the incumbent whether or not it
  clears the floor. That makes the rule robust to effort non-monotonicity.
- **Fail at (tier k, effort e):** presume every lower tier at effort e also fails
  (the tier-monotonicity assumption above) and step *right*. Once an incumbent
  exists, step only into cells projected under c*, and cap the rightward walk at one
  or two notches - quality in effort is too weakly monotone to chase further.
- **Overlap probes:** after a fail-then-pass on tier k, cells of tier k-1 projected
  under c* may still be probed. This overlap - the smaller model working hard against
  the smarter model barely trying - is the only place the walk branches.
- **Extension trigger (the one upward move):** if the top row's low cell fails and
  the row's passing cells price near the above-grid extension tier, probe the
  extension's low cell before stopping. This is also the only recovery path for a
  tier the screen wrongly excluded - project it effort-matched (rule 4).
- **Stop** when no unprobed cell projects under c* and the extension trigger is
  quiet. The incumbent is the answer.

In one sentence: enter at the highest cost-plausible new-generation tier at low
effort; step down on pass, right on fail; prune by incumbent cost; the frontier
tier's low cell is the on-fail extension above the grid, and the old model at low is
the round-0 diagnostic below it.
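
The pass, fail, overlap, and stop rules can be sketched as a short loop. `probe` (run a
cell, return score and cost) and `project` (estimate a cell's cost) are hypothetical
callbacks, the grid values are made up, and the extension trigger and near-floor
re-runs are left out for brevity.

```python
import math


def staircase_walk(n_tiers, n_efforts, probe, project, floor, max_right=2, overlap=False):
    """Row 0 is the top tier, column 0 is low effort. Returns (incumbent, probed cells)."""
    incumbent, c_star, trail = None, math.inf, []
    start = 0  # leftmost column not yet pruned by a fail in a higher tier
    fail_then_pass = False  # did the tier above fail and then pass?
    for tier in range(n_tiers):
        effort, rights = (0 if overlap and fail_then_pass else start), 0
        failed = fail_then_pass = False
        while effort < n_efforts and project(tier, effort) < c_star:
            score, cost = probe(tier, effort)
            trail.append((tier, effort))
            if score >= floor:
                if cost < c_star:  # promote on measured cost, not the projection
                    incumbent, c_star = (tier, effort), cost
                fail_then_pass = failed
                break  # drop the rest of the row and step down
            failed = True
            effort += 1  # fail: step right
            if incumbent is not None:
                rights += 1
                if rights > max_right:
                    break
        start = max(start, effort)
        if incumbent is None:
            break  # whole top row failed: a quality story, not a cost story
    return incumbent, trail


# ASSUMPTION: made-up (score, cost) per cell, with projections equal to true cost.
grid = {
    (0, 0): (0.90, 1.0), (0, 1): (0.92, 1.6), (0, 2): (0.93, 2.5),
    (1, 0): (0.70, 0.5), (1, 1): (0.86, 0.8), (1, 2): (0.88, 1.2),
    (2, 0): (0.50, 0.2), (2, 1): (0.60, 0.3), (2, 2): (0.72, 0.5),
}
winner, trail = staircase_walk(
    3, 3, probe=lambda t, e: grid[t, e], project=lambda t, e: grid[t, e][1], floor=0.85
)
print(winner)  # (1, 1)
print(trail)   # [(0, 0), (1, 0), (1, 1), (2, 1), (2, 2)]
```

Five of nine cells are run, and the expensive corner `(0, 2)` is never touched. Setting
`overlap=True` restarts a lower row at low effort after a fail-then-pass on the tier above,
so cells in a pruned column are still probed when they project under c*.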

*Decision machinery the walk cannot run without.*

1. **The floor is pre-registered before round 1** - for example the baseline's best
   repeat, with the rationale stated - never the baseline mean read after the fact.
   In one measured migration the registered floor was set above the baseline mean
   precisely because a one-repeat score at or just under that mean is as likely
   below baseline as at it - such a read is not admissible evidence of parity.
2. **Promotion needs n >= 2 near the floor.** Any cell about to become the incumbent
   whose margin over the floor is inside the noise bar gets a second run before c*
   moves. The errors are asymmetric and the expensive one is the false *pass*: a
   lucky pass sets c* and prunes the true winner, a lower tier failing says nothing
   about whether the pass above it was real, and the final confirm catches the error
   only after the pruned cells are gone. (Measured: a winner that passed at 11 of 20
   on a single run later drew 6 of 20 on the identical configuration.) A false fail
   just sends the walk one cell right - cheaper, and the next rule covers it.
3. **Fails inside the noise bar of the floor get re-tested** before the walk steps
   right on their account.
4. **Pruning is calibrated deferral, not deletion.** Project a cell's cost from
   billing texture: the tier's token prices times a measured token profile MATCHED
   TO THE CANDIDATE'S EFFORT. A low-effort candidate projects from a low-effort
   cell's banked texture; the incumbent's profile at a higher effort overstates the
   candidate by roughly the effort ratio (a measured case read 2.8× too high on an
   incumbent-at-higher-effort basis, and the effort-matched projection reversed the
   verdict to cheaper-than-incumbent). Never project from priors alone: early
   projections in one measured program ran ~2× optimistic, and optimistic
   projections *under*-prune. A pruned cell is deferred; re-admit it if the
   projections recalibrate.
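
Rules 2 and 3 reduce to one check: any first read within the noise bar of the floor, on
either side, buys a second run. In this sketch `run` is a hypothetical callback, deciding
on the mean of the runs is an assumption (register whichever aggregate you use), and the
floor and noise bar are illustrative; the two draws echo the 11 and 6 quoted in rule 2.

```python
from statistics import mean


def judge_cell(run, floor, noise_bar):
    """Return (passed, scores), re-running once when the first read is near the floor."""
    scores = [run()]
    if abs(scores[0] - floor) <= noise_bar:  # covers lucky passes and unlucky fails
        scores.append(run())
    # ASSUMPTION: the mean of the runs is the registered aggregate.
    return mean(scores) >= floor, scores


draws = iter([11, 6])
print(judge_cell(lambda: next(draws), floor=10, noise_bar=5))  # (False, [11, 6])
```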

*What the walk looks like on real evals.* Replay the two measured migrations behind
this guide. On the ordinary-workload eval the walk reaches the eventual winner in two
cells: the entry cell passes at low, and the tier below passes at low once the prompt
is clean (under the surviving cruft it failed there, and was rescued by the Step 4
re-probe; see that step's caveat). The walk then asks the one question the actual
program never did, the next tier further down; the frontier-tier cell that program did
run plays the declared quality-probe role below.

On the frontier-hard eval the entry cell fails the floor, and the same tier's medium
cell passes one point over the floor, inside the noise bar. That is exactly the case
rule 2 above exists for: the cell gets a second run before it promotes to incumbent.
(The confirm's later 11, 6, 11 spread on that identical configuration is the
demonstration: a one-point margin on a single run can be a 6 on the next.) The walk
then steps down to the mid tier's low cell as an overlap probe, one the actual program
never fired (projected cheaper than the cells it did), and on a fail would step right
into the mid tier's medium cell, which the program did fire: it came in under the
incumbent's cost and failed badly. There the walk stops, pruning the mid tier's high
cell without running it; the actual program paid real money to learn that cell was
priced above the incumbent.

That program's winner read -46% vs the same model's high setting and -43% vs the
old-model baseline on fresh-run means, where the single cheapest selection pass read
-50%/-48% on the same comparisons: report the fresh-run means, never the favorable end
of a spread. Both arms were costed from the eval harness's own token ledger. With both
arms re-priced the way the API bills cached tokens (exact token counts from the cache
breakpoints), the reductions run a few points smaller (~-40% on the baseline
comparison), and the arms compare like-for-like either way.

The frontier-hard case is also the cautionary half: the winner's pre-registered confirm
FAILED its stability clause. The identical configuration drew 11 of 20 on the selection
pass and then 11, 6, and 11 across the three fresh confirm runs, so the honest verdict
was "cost cut firm, mean quality comparable within noise, NOISIER than baseline", and
the headline had to be the confirm's number, not the selection round's. Which regime
you are in decides whether upgrading is a cost lever or a quality lever; the entry cell
is what tells you, in one bounded probe.

*Per-cell honesty rules (they apply to every probe in the walk):*

- **Single-run reads are pass/fail evidence, not rankings.** A single eval pass can
  swing several points on sampling alone (a recorded small-set example: ~8 points,
  ±6 across repeats). The honest single-run signals are *telemetry* - realized
  thinking tokens, output tokens, and tool rounds per case - not small score deltas.
  Measure the noise bar BEFORE the walk (repeat runs of the baseline config, or
  pass@k over existing results files), so the floor margin and the promotion rule
  have a number to work with.
- **Confirm the effort dial is alive before crediting a rightward step.** Effort
  curves are per-model-family and not always monotonic: measured cases include a
  family where medium beat high, and a score curve with a knee that endpoint
  sampling cannot see. If a step right does not change realized thinking tokens, the
  dial is dead for that family - further rightward cells are the same cell at a
  higher price, so treat the row as exhausted.
- **Walk cost readings are cache-cold.** Don't count on cells sharing cache: the cache
  is per-model and top-level effort shapes the rendered prompt (Step 0). Production cost
  will be lower than walk cost by the cache discount on whatever share of input is read
  from cache; either warm each cell or annotate the readings. Keep effort fixed within
  any session whose cost is being measured, or cache invalidation noise lands in the
  effort arm's numbers.
- **State the billing basis per cell.** An eval harness's cost ledger can differ from
  what an API customer pays - a harness may count cache reads and writes differently
  from how the API bills them (exact token counts from the cache breakpoints) - and
  the same run can differ materially in reported cost across accountings. Check how
  the ledger prices cache reads and writes before quoting absolute costs; ratios
  between cells on the same basis are more robust than absolutes.
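
The first two rules above can be sketched as follows, assuming the harness records
realized thinking tokens per case. The half-range definition of the noise bar, the 10%
liveness threshold, and all numbers are illustrative assumptions.

```python
from statistics import mean


def noise_bar(repeat_scores):
    """Half the range of repeat scores from one unchanged config."""
    # ASSUMPTION: half-range is one simple estimator; register the one you use.
    return (max(repeat_scores) - min(repeat_scores)) / 2


def dial_is_alive(tokens_before, tokens_after, min_change=0.10):
    """True if a step right moved mean thinking tokens by at least min_change."""
    before, after = mean(tokens_before), mean(tokens_after)
    if before == 0:
        return after > 0
    return abs(after - before) / before >= min_change  # ASSUMPTION: 10% threshold


print(noise_bar([62, 74, 68]))                               # 6.0
print(dial_is_alive([800, 1200, 1000], [820, 1190, 1010]))   # False: row exhausted
print(dial_is_alive([800, 1200, 1000], [1500, 2100, 1800]))  # True
```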

*Declare a quality probe, or the ceiling goes unmeasured.* By construction the walk
never fires the expensive corner, so a migration that passes early never learns what
the top tier at high effort would have bought. If that number is wanted - it usually
is, once - run the top-right cell, or the above-grid frontier tier at low, as ONE
declared quality-reference cell outside the cost walk, marked as such in the plan.
Skippable on tight budgets.

*When entering from the bottom is defensible.* Two cases.

1. **Steady-state tuning** (already on a current-generation model with a tuned prompt,
   just trimming): sweep effort downward from where you are, but ALWAYS add the single
   next-tier-up-at-low probe. The blind spot it closes: a bottom-up sweep that finds
   quality fine and cost high at a lower tier never escalates, so the cheaper-better
   cell one tier up at low is never tested. The measured billing overlap is why this is
   unsafe to skip: in one program the top tier's low cell drew per-run costs both below
   and above the mid tier's medium cell across two draws (~0.8× and ~1.5× its cost, the
   mid cell itself a single draw) while solving more cases in both. Adjacent tiers'
   measured cost bands overlap, so tier order cannot be trusted to give cost order.
   (This is overlap evidence for the hazard, not an observed firing of the blind spot
   itself: in that program the mid tier's cell also failed the floor, so even a
   bottom-up sweep would have escalated.)
2. **A total budget of a cell or two** plus a round-0 diagnostic reading "exception
   class": go straight to the same-tier successor at low and accept the risk of
   missing the inversion.

(For what the effort knob is and when the top of the range earns its cost, see the
skill's effort-level guidance - a pending skill update, not yet in the shipped
package; this section is about how to SEARCH it.)

**Step 3 - Prompt-hillclimb on the frozen model.**
Prompt wins do not transfer across models - measured gains of +30 and +15 points on two
model families were each model-specific, and one newer model's failure mode was not
prompt-addressable at all. Hillclimbing the prompt before the model is frozen wastes
the climb. Run the loop per the hillclimb guide, with the cost-specific rules below.

Do not assume the prompt is where the cost lives. The Step 1 audit tells you what is
*wrong* with a prompt; only measurement tells you what the wrongness *costs*. In one
measured case a dated opener full of turn-inflating ritual (forced plan files,
re-read-after-every-edit, full test suite after every change) audited as an obvious
cost win, and the cleaned opener failed to save anything. Both cleanup cells landed
above the CEILINGS of their pre-registered 80% cost intervals (the cleaned cell's
point prediction was a ~32% cut), and inside the incumbent's own identical-config cost
spread measured later (so "cost more" is within noise; "missed its pre-registered
cost interval entirely" is the solid finding). The engagement census (below) showed the
forced-reasoning ritual was fully ignored while a plan-file instruction was genuinely
obeyed in 17 of 20 runs. Deleting all of it saved nothing, because per-run cost was
bound by turn count and context growth, not by opener text. That is sharper than
"models ignore dead text": even the obeyed scaffolding was not where the cost lived.

Pre-register the falsifier before the cleanup round ("if the cleaned prompt does not
come in under a named cost bar, the prompt lever is exhausted here, say so") so that a
no-win closes the lever with a recorded finding instead of inviting another round of
edits against the same wall.
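
A sketch of reading a cleanup cell against its registration, keeping the three questions
separate. The function name and every number (costs normalized to an incumbent near 1.0)
are hypothetical, not the measured case's values.

```python
def prompt_lever_verdict(measured, interval, cost_bar, incumbent_costs):
    """Compare one cleanup cell's cost with what was registered before the round."""
    low, high = interval
    return {
        # Did the prediction hold?
        "inside_interval": low <= measured <= high,
        # Is the reading indistinguishable from re-running the incumbent?
        "inside_incumbent_spread": min(incumbent_costs) <= measured <= max(incumbent_costs),
        # Did the falsifier fire?
        "lever_exhausted": measured >= cost_bar,
    }


# ASSUMPTION: made-up normalized costs.
verdict = prompt_lever_verdict(
    measured=1.02, interval=(0.55, 0.85), cost_bar=0.90, incumbent_costs=[0.94, 1.00, 1.08]
)
print(verdict)
```

This input misses its interval, sits inside the incumbent's spread, and fires the
falsifier, so the reportable finding is "lever exhausted", not "cost more".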

**Step 4 - After the prompt climb, re-probe one cell down-left.**
Probe one effort notch lower, or one tier lower at the effort that just passed. Cleanup
can make a previously failing cheaper cell viable, so the walk's verdict on those cells
expires when the prompt changes: in one measured migration the mid tier's low cell
went from 0.64 under the dated prompt to 0.98 after the transcript-driven cleanup on
the frozen model. Honest caveat: that rescue came from the round-3 transcript-driven
cleanup, and whether the lighter pre-grid mechanical audit (Step 1) alone recovers such
cells is untested. The earlier program's arc suggests it recovers much of the gap
(audited cells scored far above swap-only cells on the same eval), but treat that as
suggestive, not measured, for this specific re-probe. This is one cell, not a re-opened
search: if it passes under the incumbent's cost, it becomes the configuration the
confirm tests; if not, the incumbent stands.

**Step 5 - Final effort re-sample = the registered joint confirm.**
After the prompt climb (and the Step 4 re-probe, if it promoted a cheaper cell),
re-sample effort around the chosen point at n >= 3 and make that run the pre-registered
confirm of the full (model, prompt, effort) configuration, judged against the three
adoption gates below (registered before it fires) on held-out cases if any exist.
This is the number to report. (The prompt winner was selected at the earlier effort
point; the direct prompt×effort interaction is unmeasured, so a prompt tuned under rich
thinking may not hold at lower effort - the joint confirm is the insurance.)
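
A minimal sketch of the confirm's score summary, using the 11 (selection) and 11, 6, 11
(confirm) draws quoted under Step 2. The function name, the max-minus-min spread, and the
`max_spread` stability bound are assumptions.

```python
from statistics import mean


def confirm_report(selection_score, confirm_scores, max_spread):
    """Headline from fresh confirm runs only; the selection score just shows shrinkage."""
    if len(confirm_scores) < 3:
        raise ValueError("the joint confirm needs n >= 3")
    headline = mean(confirm_scores)
    spread = max(confirm_scores) - min(confirm_scores)
    return {
        "headline": round(headline, 2),
        "shrinkage": round(selection_score - headline, 2),
        "spread": spread,
        "stable": spread <= max_spread,
    }


# ASSUMPTION: max_spread=3 is an illustrative stability clause.
print(confirm_report(11, [11, 6, 11], max_spread=3))
# {'headline': 9.33, 'shrinkage': 1.67, 'spread': 5, 'stable': False}
```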

**Step 6 - Multi-model topologies only behind a task-shape preflight - usually never.**
Across every measured comparison, one strong model at the right effort beat every team
shape on the cost-score plane: cheap tokens pay by *substitution* (the cheap model does
the work instead), never by *addition* (a helper alongside a strong lead) - a strong
lead pays roughly an order of magnitude in its own tokens to consume cheap help. The
bar for any topology candidate is the model×effort frontier from Step 2 ("does this
beat what the effort dial gives for free?"). Documented exceptions worth a preflight:

- the executor is constrained to be cheap or non-Claude (then one up-front plan call by
  the strong model, with zero mid-run interaction, can pay);
- the executor is genuinely weak (advisors pay below the lead's tier, with a floor);
- the task has a visible, checkable artifact (verification transfers; capability does
  not).

## Adoption gates - register before round 1

A candidate change (prompt edit, effort cut, model swap) is adopted only if ALL three
pre-registered gates pass:

1. **Quality band** - held-out score within a named band of the incumbent (state the
   band before running).
2. **Cost margin** - strictly cheaper beyond a registered margin, measured at the
   stated pricing basis.
3. **Mechanism** - the *predicted* mechanism appears in the measurements (e.g. "this
   edit removes duplicate lookups" must show up as fewer tool calls, not just a lower
   bill). A cost tie with the right mechanism and a cost win with the wrong mechanism
   are both rejections: the first is an edit that changed behavior without paying for
   itself, the second is an unexplained confound that will not survive contact with
   production.

The final joint confirm (Step 5 of the search order) reports against these same gates;
three sequential selections, each made on the data that chose it, overstate the
combined win, so the confirm's number - not the per-round selection scores - is the
headline.
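
The three gates as a sketch. Assumptions: the quality band is one-sided (only drops
count), the cost margin is a fraction of incumbent cost, the predicted mechanism is a
single metric expected to fall, and the field names and numbers are hypothetical.

```python
from dataclasses import dataclass


@dataclass(frozen=True)  # frozen: registered before round 1, not edited afterwards
class Gates:
    quality_band: float    # largest tolerated drop in held-out score
    cost_margin: float     # required fractional saving
    mechanism_metric: str  # ASSUMPTION: a metric predicted to decrease


def adopt(gates: Gates, incumbent: dict, candidate: dict):
    """Return (adopted, per-gate results); all three gates must pass."""
    metric = gates.mechanism_metric
    checks = {
        "quality": candidate["score"] >= incumbent["score"] - gates.quality_band,
        "cost": candidate["cost"] < incumbent["cost"] * (1 - gates.cost_margin),
        "mechanism": candidate[metric] < incumbent[metric],
    }
    return all(checks.values()), checks


gates = Gates(quality_band=0.03, cost_margin=0.05, mechanism_metric="tool_calls")
incumbent = {"score": 0.90, "cost": 1.00, "tool_calls": 6}
# Cheaper, but tool calls did not drop: an unexplained win, so it is rejected.
print(adopt(gates, incumbent, {"score": 0.89, "cost": 0.80, "tool_calls": 6}))
# (False, {'quality': True, 'cost': True, 'mechanism': False})
```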

## Measurement discipline

- **Noise bar first.** Before round 1, answer "how big must a delta be to be believed?"
  with a number, from repeat runs of the unchanged config. The same baseline repeats
  feed the round-0 diagnostic of the model×effort walk (Step 2): read output-token
  share and turns per task out of their transcripts while measuring the bar. If the tuned artifact is
  itself a stochastic generation (e.g. a built index or wiki, not a fixed prompt),
  measure *build* variance with a no-change rebuild control before judging any edit.
- **Selection set != holdout.** The split whose score picks winners each round is a
  selection set, even if the guide calls it "test". Pre-register confirm runs for the
  headline and expect train->holdout shrinkage.
- **Pricing basis discipline.** Lock and state the pricing basis up front (which price
  sheet, whether cache-adjusted, promo vs standard). The same run's reported cost can
  diverge severalfold across bases: cache reads bill at a tenth of the fresh-input
  price, so cache-adjusted and flat accountings of one run separate fast at high
  cache rates. Do paper arithmetic with the rate card before spending: it can
  exclude whole configurations with zero eval runs.
- **Register cost in the objective.** An optimizer optimizes exactly what is
  registered: a quality-only climb raised cost per deliverable by 75% in one measured
  search. If the goal is cost-subject-to-quality, the gates above ARE the objective - 
  write them into the plan sign-off.
- **One lever per round, frozen arm.** Move exactly one axis per round so wins and
  regressions are attributable.
- **Make the optimizer predict before it measures.** Require, in each round's
  proposal, a point estimate and an 80% interval for every cell - on score AND cost - 
  plus named falsifiers ("if X happens, the lever is dead; say so"). Compare outcomes
  to intervals after each round, and shift and widen the next round's intervals after
  misses. This turns every round into a correction of the optimizer's own predictions: in
  one measured search the optimizer's round-2 cells both landed just below its
  intervals on cases solved; it said so, re-centered, and the falsifier it registered for round 3 is
  what caught the prompt-lever no-win cleanly.
- **Verify serving identity and wiring before believing any arm.** Record the model id
  from the *response*, not the config; confirm usage fields are present per case; run
  on an eval surface that reports them; disable any auto-retry scoring that passes on
  either attempt. A result without wiring receipts is not evidence.
- **Audit graders before believing persistent failures.** Re-grading has shrunk a
  claimed +9-point win to +3 in a measured case. When a case fails every round, suspect
  the grader before grinding prompt content at it.
- **Routers price only on the full traffic frame.** A difficulty-router evaluated on a
  hard subset self-defeats (everything routes to the big model and you pay the routing
  overhead for nothing); its savings exist only on the full distribution, and are
  paper-only until the predictor is tested.
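
To make the pricing-basis point concrete, this sketch prices one run both ways. The 0.1×
read multiplier comes from the list above; the 1.25× write multiplier, the per-million
prices, and the token counts are assumptions to check against the current rate card.

```python
READ_MULT = 0.1    # cache reads: a tenth of the fresh-input price
WRITE_MULT = 1.25  # ASSUMPTION: cache-write premium; confirm on the rate card


def run_cost(usage, in_price, out_price, cache_adjusted):
    """Dollars for one run; prices are per million tokens."""
    read_mult, write_mult = (READ_MULT, WRITE_MULT) if cache_adjusted else (1.0, 1.0)
    billed_input = (
        usage["input_tokens"]
        + write_mult * usage["cache_creation_input_tokens"]
        + read_mult * usage["cache_read_input_tokens"]
    )
    return (billed_input * in_price + usage["output_tokens"] * out_price) / 1e6


# ASSUMPTION: made-up usage (95% cache reads) and made-up prices.
usage = {"input_tokens": 1_000, "cache_creation_input_tokens": 4_000,
         "cache_read_input_tokens": 95_000, "output_tokens": 2_000}
flat = run_cost(usage, 3, 15, cache_adjusted=False)
adjusted = run_cost(usage, 3, 15, cache_adjusted=True)
print(f"{flat:.4f} {adjusted:.4f} {flat / adjusted:.1f}x")  # 0.3300 0.0765 4.3x
```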

## What drives prompt cost (measured mechanics)

- **Cost scales with extra actions triggered, not prompt length.** In one measured
  decomposition, a single extra tool round added roughly a third of the per-case
  cost, while longer-but-inert prompt text was nearly free - *when cached*.
- **Census engagement before trimming.** Before editing scaffold instructions, count
  in existing transcripts the artifacts each instruction demands (plan-file writes,
  forced reasoning blocks, capped or repeated reads, per-edit suite runs, narration
  phrases) - and subtract the prompt's own occurrences of each marker, or static text
  masquerades as engagement. Near-zero corrected counts mean the model is ignoring
  that text: dead weight, nearly free while cached, and deleting it will not cut cost.
  Expect mixed pictures - in the measured case the forced-reasoning ritual counted
  zero everywhere while a plan-file instruction was engaged in 17 of 20 runs. A
  two-cell ablation (cleaned opener vs cleaned-plus-ritual) is cheap and settles
  whether a suspect block is load-bearing: here the two cells landed within 2% on cost
  and tied exactly on the held quality gate (the partial-credit diagnostic moved, a
  reminder that "tied" is metric-relative) - the ritual was dead weight at the scale
  the test could detect.
- **The expensive patterns are action-triggering instructions.** "Verify twice"
  (+48% per-case cost via duplicate lookups and re-deliberation) and "be maximally
  thorough" (+39% via unneeded tool calls) together cost roughly twice as much as all
  other measured cost-adding patterns combined. Audit for instructions that trigger
  redundant actions before trimming words.
- **Charge a prompt edit its own token mass at the real cache-adjusted price.** A
  standing directive that rides every request must net positive against its own mass:
  one measured 650-character directive produced exactly the predicted behavior change
  and still only tied on cost, because its per-request mass canceled the saving.
- **Brevity caps save money through shorter replies** - a reply-quality tradeoff to
  surface to the user, not a free win. Flag the median reply-length change alongside
  the cost saving.
- **Output tokens are the latency lever too.** In latency-bound products, output-token
  prompting rises in priority: one customer self-reported ~11% output-token cuts with
  quality flat-or-up (a practitioner report, not a benchmark measurement), and streamed
  tokens are directly perceived latency.
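
Two of the mechanics above, sketched: the engagement census with the prompt's own marker
occurrences subtracted, and a directive charged its own token mass. Assumptions: each
transcript contains the prompt exactly once, the cache-write premium is ignored, and the
markers, names, and numbers are hypothetical.

```python
def engagement_census(transcripts, prompt, markers):
    """Per instruction, count runs whose marker appears beyond the prompt's own copies."""
    census = {}
    for name, marker in markers.items():
        static = prompt.count(marker)  # ASSUMPTION: prompt appears once per transcript
        census[name] = sum(t.count(marker) > static for t in transcripts)
    return census


def directive_net_saving(saving, tokens, requests, in_price, cache_hit_rate):
    """Per-case saving minus the directive's own input cost (price per million tokens)."""
    # Reads bill at 0.1x; ASSUMPTION: misses bill at the plain input price.
    effective_price = in_price * (0.1 * cache_hit_rate + (1 - cache_hit_rate))
    return saving - tokens * requests * effective_price / 1e6


prompt = "Write PLAN.md first. Think inside <reasoning> tags."
runs = [prompt + " tool: write PLAN.md", prompt + " tool: edit app.py"]
markers = {"plan file": "PLAN.md", "ritual": "<reasoning>"}
print(engagement_census(runs, prompt, markers))  # {'plan file': 1, 'ritual': 0}

# A $0.008 saving is almost cancelled by 160 tokens riding 30 requests per case.
print(f"{directive_net_saving(0.008, 160, 30, 3, 0.5):.5f}")  # 0.00008
```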

## Stopping rules

- **Prompt rounds:** wins come in rounds 1-2; stop when two consecutive variants fail
  to beat the incumbent beyond the noise band; cap at ~3-4 rounds per model.
- **Effort:** savings saturate stepwise (each step down saves less while variance
  grows). Stop inside the noise band. Lowering effort does not fail a fixed set of
  cases: failures MOVE between runs ("shallower thinking fails wherever the margin is
  thin"), so effort-cut decisions need aggregate non-inferiority over multiple runs,
  never per-case reads.
- **The model×effort walk:** stops itself - when no unprobed cell projects under the
  incumbent's cost and the extension trigger is quiet, the incumbent is the answer.
  Do not keep probing "to be sure";
  the declared quality-reference cell is the sanctioned way to buy information
  outside the walk.
- **Overall:** when the joint confirm passes its gates, ship; when it fails, report the
  best gated configuration honestly rather than re-searching on the confirm data.
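
The prompt-rounds rule as a sketch, assuming one variant per round and that each entry
is that variant's improvement over the incumbent in the same units as the noise band.
The function name and numbers are hypothetical.

```python
def stop_prompt_rounds(improvements, noise_band, max_rounds=4):
    """Stop at the round cap, or after two consecutive variants inside the noise band."""
    if len(improvements) >= max_rounds:  # ASSUMPTION: one variant per round
        return True
    last_two = improvements[-2:]
    return len(last_two) == 2 and all(delta <= noise_band for delta in last_two)


print(stop_prompt_rounds([8, 3], noise_band=5))     # False: only one miss so far
print(stop_prompt_rounds([8, 3, 1], noise_band=5))  # True: two misses in a row
```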
