# Hillclimb state schema (v2)

`state.json` is the single handoff between an **adapter** (which reads
whatever your run directory looks like) and the **renderer** (which
produces `report.html`). Every field below is optional unless marked
**required** - the renderer shows what is present and hides what is
absent, so a minimal state with just `metrics`, `variants` and
`examples` renders fine, and a maximal one with reps, splits, judge
explanations, attachments and CIs renders all of those too.

Dialect: JSON. Arrays preserve order. Field names are `snake_case`.
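
A minimal sketch of the smallest state described above, with only the
three required arrays. The ids, prompt and scores are hypothetical
placeholders.

```ts
// Hypothetical data: one binary metric, two variants, one case.
const minimalState = {
  metrics: [{ id: "correct", kind: "binary" }],
  variants: [{ id: "baseline" }, { id: "v1" }], // baseline first
  examples: [
    {
      id: "case-1",
      prompt: "What is 2 + 2?",
      results: {
        baseline: [{ scores: { correct: 0 } }], // one rep per variant
        v1: [{ scores: { correct: 1 } }],
      },
    },
  ],
};

// The text that would be written to state.json.
const stateJson = JSON.stringify(minimalState, null, 2);
```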

> **Built-in adapter tolerance.** `adapter.load()` is forgiving about
> the on-disk input: in `results.jsonl` the case id may be spelled
> `prompt_id`, `id`, or `case_id`; if `_state.json` omits `metrics`
> they are inferred from the union of `grade` keys. The schema below
> is what the adapter *produces*, not what it requires.
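
Those two tolerances could look roughly like this. It is a sketch, not
the built-in adapter's code: the helper names are hypothetical.

```ts
type ResultRow = {
  prompt_id?: string;
  id?: string;
  case_id?: string;
  grade?: boolean | number | Record<string, number>;
};

// One JSON object per non-blank line.
function parseJsonl(text: string): ResultRow[] {
  return text
    .split("\n")
    .filter((line) => line.trim() !== "")
    .map((line) => JSON.parse(line) as ResultRow);
}

// The case id may be spelled prompt_id, id, or case_id.
function caseId(row: ResultRow): string | undefined {
  return row.prompt_id ?? row.id ?? row.case_id;
}

// Union of `grade` keys across rows.
function inferMetricIds(rows: ResultRow[]): string[] {
  const seen = new Set<string>();
  for (const row of rows) {
    for (const key of Object.keys(row.grade ?? {})) seen.add(key);
  }
  return Array.from(seen);
}
```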

## Top level

```ts
{
  schema: "hillclimb/v2",

  source?: {                      // provenance - shown as a grey header bar
    path:         string,         // relative path of the data dir
    n_files:      number,
    content_sha:  string,         // sha256 over sorted (relpath, file-sha) pairs
    generated_at: string,         // ISO 8601
  },

  metrics: Metric[],              // REQUIRED - what each example is graded on
  perf_fields?: PerfField[],      // runtime fields to surface (default set below)

  variants: Variant[],            // REQUIRED - baseline first
  examples: Example[],            // REQUIRED - every row in the eval set
  metrics_md?: string,            // free-text rubric (markdown)

  // The next three are adapter diagnostics, for stderr / --check only:
  // load() returns them in memory for build-report.mjs to print, and
  // build-report strips all three before writing state.json or report.html
  // (they can carry absolute paths and fs error text).
  warnings?: string[],
  errors?:   string[],
  trace_stats?: object[],

  strtab?: { [key]: string },     // report.html embed only (never state.json):
                                  // strings >=1 KB that repeat across transcripts
                                  // are stored once here and referenced as
                                  // "\u0001S:<key>"; hc-adapt.js resolves them at
                                  // load. Tool payloads >24 KB are also clipped
                                  // in the embed with a pointer to the trace file.

  summary?: {
    narrative?:   string,         // markdown - model-authored running exec
                                  // summary; rewritten after every round,
                                  // finalized as the 4-part summary in Step 5
    best_variant?: string,        // variant id
    headline_metric?: string,     // metric id that test/val/train below
                                  // were computed over; titles the
                                  // score-by-split chart
    test?:  SplitScore,           // headline - shown with CI bars
    val?:   SplitScore,
    train?: SplitScore,
  },
}
```
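
The `strtab` scheme can be sketched as an intern step at build time and
a lookup at load time. Only the `"\u0001S:<key>"` reference format and
the "repeats and >=1 KB" rule come from the schema; the function names,
the counter keys and measuring 1 KB as 1024 UTF-16 code units are
assumptions.

```ts
const REF_PREFIX = "\u0001S:";
const MIN_LEN = 1024; // assumption: 1 KB measured as string length

type Strtab = Record<string, string>;

// Build side: replace each long, repeated string with a reference.
function intern(texts: string[]): { texts: string[]; strtab: Strtab } {
  const counts = new Map<string, number>();
  for (const t of texts) counts.set(t, (counts.get(t) ?? 0) + 1);

  const keys = new Map<string, string>();
  const strtab: Strtab = {};
  const out = texts.map((t) => {
    if (t.length < MIN_LEN || (counts.get(t) ?? 0) < 2) return t;
    let key = keys.get(t);
    if (key === undefined) {
      key = String(keys.size); // hypothetical key scheme: a counter
      keys.set(t, key);
      strtab[key] = t;
    }
    return REF_PREFIX + key;
  });
  return { texts: out, strtab };
}

// Load side: swap a reference for its string; leave anything else alone.
function resolveRef(value: string, strtab: Strtab): string {
  if (!value.startsWith(REF_PREFIX)) return value;
  const key = value.slice(REF_PREFIX.length);
  return Object.prototype.hasOwnProperty.call(strtab, key) ? strtab[key] : value;
}
```

A long system prompt repeated in every transcript is then stored once
rather than once per case and rep.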

## `Metric`

```ts
{
  id:     string,                 // REQUIRED - key used in scores{}
  label?: string,                 // defaults to id; keep <=14 chars - the
                                  // legend has limited width and truncates
                                  // with an ellipsis
  kind:   "binary" | "float" | "judge",
                                  // binary -> % (n/N);  float -> mean±sd;
                                  // judge -> float score with per-rep `explanation`
  scale?: number,                 // upper bound of the raw score range;
                                  // default: 1 for binary, 10 for float/judge.
                                  // Set explicitly for anything else (e.g. 5, 100).
  better?: "higher" | "lower",    // default "higher"; drives delta colouring
}
```
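
The defaults above, and how `better` decides whether a delta counts as
an improvement, can be sketched as follows. The helper names and the
three tone labels are hypothetical.

```ts
type MetricDef = {
  id: string;
  label?: string;
  kind: "binary" | "float" | "judge";
  scale?: number;
  better?: "higher" | "lower";
};

// Fill in the documented defaults.
function withDefaults(m: MetricDef): Required<MetricDef> {
  return {
    id: m.id,
    label: m.label ?? m.id,
    kind: m.kind,
    scale: m.scale ?? (m.kind === "binary" ? 1 : 10),
    better: m.better ?? "higher",
  };
}

// Hypothetical tone labels; a "lower" metric flips the sign of the delta.
function deltaTone(m: MetricDef, delta: number): "better" | "worse" | "same" {
  if (delta === 0) return "same";
  const signed = withDefaults(m).better === "higher" ? delta : -delta;
  return signed > 0 ? "better" : "worse";
}
```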

## `PerfField`

```ts
{ id: string, label?: string, unit?: string }
```

If `perf_fields` is absent the renderer uses the default set:
`cost_usd`, `in_tokens`, `out_tokens`, `web_searches`, `tool_calls`,
`latency_s`. The built-in adapter passes `perf_fields` (and
`metrics`) through from `.claude/hillclimb/<flow>/_state.json` when
present, so writing that file is how you override the columns
without writing a custom adapter.
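
A sketch of that override, assuming a `perf_fields` array replaces the
default set instead of extending it. `perfColumns` and the labels and
units in the sample `_state.json` text are hypothetical.

```ts
type PerfField = { id: string; label?: string; unit?: string };

const DEFAULT_PERF: PerfField[] = [
  "cost_usd", "in_tokens", "out_tokens",
  "web_searches", "tool_calls", "latency_s",
].map((id) => ({ id }));

// Assumption: an explicit list replaces the defaults wholesale.
function perfColumns(s: { perf_fields?: PerfField[] }): PerfField[] {
  return s.perf_fields ?? DEFAULT_PERF;
}

// Hypothetical _state.json contents that keep only two columns.
const flowState = JSON.parse(`{
  "perf_fields": [
    { "id": "cost_usd", "label": "Cost", "unit": "USD" },
    { "id": "latency_s", "label": "Latency", "unit": "s" }
  ]
}`);

const columns = perfColumns(flowState);
```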

## `Variant`

```ts
{
  id:      string,                // REQUIRED - "baseline", "v1", ...
  label?:  string,
  description?: string,
  target?: "system_prompt" | "skill" | "tools" | "code",
  change_rationale?: string,      // markdown - rendered above the diffs
  diffs?: {
    incremental: [{ rel_path: string, unified_diff: string }],  // vN vs vN-1 (change.patch)
    cumulative:  [{ rel_path: string, unified_diff: string }],  // vN vs baseline (recomputed from snapshots)
  },
  model?: string | string[],      // distinct row.model values; "mixed" chip if >1
  suspicious?: { note: string },  // renderer shows a WARNING badge + tooltip
  errors?: { total: number, by_class: { [cls]: number }, truncated: number },
                                  // failed attempts from errors.jsonl + status:truncated rows;
                                  // shown as a "WARNING N not scored" badge, never in the means
  metrics?: { [metric_id]: number },
                                  // summary-only metrics ONLY - metrics that
                                  // appear in examples[].results are ignored
                                  // here (the UI derives those from the rows)
  paired?: { [split]: { [metric_id]: PairedDelta } },
                                  // paired per-case delta vs baseline, per
                                  // criterion. The renderer uses .significant
                                  // to gate cell heat-tinting (within-noise ->
                                  // neutral); the numbers stay here for audit.
}
```

The first variant is treated as the baseline. `summary.best_variant`
names the winner; if absent, the last variant is assumed.
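
As a sketch, with a hypothetical helper.

```ts
type VariantRef = { id: string };

function pickVariants(
  variants: VariantRef[],
  summary?: { best_variant?: string },
): { baseline: VariantRef; best: VariantRef | undefined } {
  if (variants.length === 0) throw new Error("variants must not be empty");
  const bestId = summary?.best_variant;
  return {
    baseline: variants[0], // first entry is the baseline
    best:
      bestId === undefined
        ? variants[variants.length - 1] // absent: last variant
        : variants.find((v) => v.id === bestId),
  };
}
```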

## `PairedDelta`

```ts
{
  mean:  number,                  // mean of per-case (variant_mean - ref_mean)
  ci_lo: number, ci_hi: number,   // Wald CI over per-case deltas
  n:     number,                  // cases present in BOTH variants
  significant: boolean,           // CI excludes zero
}
```

A paired comparison: for each case present in both variants, take the
variant's mean across its reps minus the reference's mean across its
reps, then compute a CI over those per-case deltas. This is more
powerful than comparing two `SplitScore` CIs because between-case
variance cancels - two variants' unpaired CIs can overlap while the
paired delta is clearly non-zero.
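
A minimal sketch of that computation as a Wald interval, `mean ± z * se`.
The 95% level (`z = 1.96`), the `n - 1` sample variance, returning
`null` below two cases, the input shape and the scores are all
assumptions.

```ts
type PairedDelta = {
  mean: number;
  ci_lo: number;
  ci_hi: number;
  n: number;
  significant: boolean;
};
type RepScores = Record<string, number[]>; // case id -> one score per rep

const avg = (xs: number[]): number => xs.reduce((a, b) => a + b, 0) / xs.length;

function pairedDelta(variant: RepScores, ref: RepScores, z = 1.96): PairedDelta | null {
  // One delta per case that has scored reps on BOTH sides.
  const deltas = Object.keys(variant)
    .filter((id) => variant[id].length > 0 && (ref[id]?.length ?? 0) > 0)
    .map((id) => avg(variant[id]) - avg(ref[id]));
  const n = deltas.length;
  if (n < 2) return null; // assumption: no interval from fewer than two cases

  const mean = avg(deltas);
  const variance = deltas.reduce((s, d) => s + (d - mean) ** 2, 0) / (n - 1);
  const half = z * Math.sqrt(variance / n); // z times the standard error
  const ci_lo = mean - half;
  const ci_hi = mean + half;
  return { mean, ci_lo, ci_hi, n, significant: ci_lo > 0 || ci_hi < 0 };
}

// Hypothetical scores: cases differ widely, per-case deltas are 1, 1.5, 1.
const delta = pairedDelta(
  { a: [2, 2], b: [6, 7], c: [10, 10] },
  { a: [1, 1], b: [5, 5], c: [9, 9] },
);
```

In this toy input the reference's case means range from 1 to 9, so its
unpaired interval is wide, while the deltas cluster tightly and the
paired interval stays above zero.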

## `Example`

```ts
{
  id:       string,               // REQUIRED
  prompt:   string,               // REQUIRED
  split?:   "train" | "val" | "test",
  tags?:    string[],             // ORDERED - tags[0] is the primary
                                  // grouping key the UI clusters rows by
                                  // (replaces v1's singular `category`);
                                  // further entries are secondary filters
  meta?:    { [k]: any },         // arbitrary sidecar data
  attachments?: Attachment[],     // input artifacts - render above the first
                                  // user turn in the transcript view
  results: { [variant_id]: RepResult[] },   // REQUIRED (may be empty per variant)
}
```
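
Because `tags` is ordered, the first entry and the rest play different
roles. A sketch, with hypothetical helper names and an assumed
`(untagged)` bucket for rows that have no tags:

```ts
type Tagged = { id: string; tags?: string[] };

// Cluster rows by tags[0], keeping first-seen group order.
function groupByPrimaryTag<T extends Tagged>(examples: T[]): Map<string, T[]> {
  const groups = new Map<string, T[]>();
  for (const ex of examples) {
    const key = ex.tags?.[0] ?? "(untagged)"; // assumed bucket name
    const group = groups.get(key);
    if (group) group.push(ex);
    else groups.set(key, [ex]);
  }
  return groups;
}

// Secondary filter: match only against tags after the first.
function hasSecondaryTag(ex: Tagged, tag: string): boolean {
  return (ex.tags ?? []).slice(1).includes(tag);
}
```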

## `Attachment`

```ts
{
  kind?: "image" | "svg" | "html" | "pdf" | "json" | "text" | "code"
       | "file" | "url",          // inferred from ref if omitted
  ref:  string,                   // path relative to the flow root, data: URI,
                                  // or URL. Paths under 2 MB are inlined as
                                  // data: at build time; larger -> download chip.
  alt?: string,
}
```

`image`/`svg` render inline; `html` in a sandboxed scrollable iframe; `pdf`
via the browser's native viewer in a scrollable embed; `json`/`text`/`code`
in a `<pre>`; `file` (docx/pptx/anything else) and `url` as a download/open
chip. Every kind has a Hide/Show toggle.

## `RepResult`

```ts
{
  rep?:        number,            // 0-based; default = array index
  status?:     string,            // present only when not 'ok' (e.g. 'truncated'); scores is {} then
  scores:      { [metric_id]: number },
  explanation?: { [metric_id]: string },    // judge rationale per metric
  model?:      string,            // model id that produced this rep (from the response)
  perf?:       { [perf_field_id]: number },
  attachment?: string,            // relative path to a per-rep output screenshot
  transcript?: Turn[],
}
```

## `Turn`

```ts
{
  role: "system" | "user" | "assistant" | "tool_call" | "tool_result",
  content:  string,               // markdown for user/assistant/system;
                                  // pretty-printed args/result for tool turns
  name?:    string,               // tool name (tool_call / tool_result)
  thinking?: string,              // assistant extended-thinking (collapsible)
  attachments?: Attachment[],     // artifacts produced/consumed at this turn -
                                  // render below the turn content. Use this for
                                  // files the model wrote, generated plots, etc.
}
```

On the input side, the built-in adapter reads `traces/<id>.json`
directly as a `Turn[]` list - each tool call / result is its own
`{role: "tool_call", name, content}` / `{role: "tool_result", content}`
entry. See `build-eval.md` §Step 3 for the trace-writing spec.
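
A sketch of such a trace with one tool round trip. The tool name
`read_file`, its arguments and all message text are hypothetical.

```ts
type Turn = {
  role: "system" | "user" | "assistant" | "tool_call" | "tool_result";
  content: string;
  name?: string;
  thinking?: string;
};

const trace: Turn[] = [
  { role: "user", content: "Summarize notes.md." },
  {
    role: "tool_call",
    name: "read_file", // hypothetical tool
    content: JSON.stringify({ path: "notes.md" }, null, 2), // pretty-printed args
  },
  { role: "tool_result", name: "read_file", content: "Ship on Friday." },
  {
    role: "assistant",
    content: "The notes say to ship on Friday.",
    thinking: "Only one line to summarize.", // collapsible in the report
  },
];

// The text that would be written to traces/<id>.json: a bare Turn[] list.
const traceJson = JSON.stringify(trace, null, 2);
```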

## `SplitScore`

```ts
{
  score:  number,
  ci_lo?: number,
  ci_hi?: number,
  n?:     number,
  significant?: boolean,          // vs baseline - greys out & badges "within noise" when false
}
```

## Rendering rules

* Every aggregate in the UI is computed from `examples[].results` at
  render time, so the `% (n/N)` shown always matches the rows listed -
  including under split/tag filters.
* `variants[].metrics` is a fallback for metrics that never appear in
  any example's `scores` (e.g. a `train_score` pulled from
  `summary.json`). If a metric does appear per-row, the per-variant
  `metrics` value is ignored.
* Binary metrics with `reps > 1`: the per-cell display is the
  rep-level pass rate, e.g. `67% (2/3)`. Float metrics: `mean ± sd`.
* A variant's `suspicious.note` surfaces as a WARNING badge with the note on
  hover; it does **not** exclude the variant from tables or charts.
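
The cell format and the `variants[].metrics` fallback can be sketched as
below. This is not the renderer's code: the helper names, counting a
binary score of 1 as a pass, the sample standard deviation, two decimals
and the `n/a` placeholder are assumptions.

```ts
type Rep = { scores: Record<string, number> };
type Row = { results: Record<string, Rep[]> };

function formatCell(kind: "binary" | "float" | "judge", metricId: string, reps: Rep[]): string {
  // Reps without this score (e.g. truncated, scores = {}) drop out.
  const xs = reps.filter((r) => metricId in r.scores).map((r) => r.scores[metricId]);
  const n = xs.length;
  if (n === 0) return "n/a"; // assumed placeholder
  if (kind === "binary") {
    const pass = xs.filter((x) => x === 1).length;
    return `${Math.round((100 * pass) / n)}% (${pass}/${n})`;
  }
  const mean = xs.reduce((a, b) => a + b, 0) / n;
  const ss = xs.reduce((a, x) => a + (x - mean) ** 2, 0);
  const sd = n > 1 ? Math.sqrt(ss / (n - 1)) : 0; // assumption: sample sd
  return `${mean.toFixed(2)} ± ${sd.toFixed(2)}`;
}

// The per-variant value is used only if no example scores this metric.
function summaryOnlyValue(
  metricId: string,
  rows: Row[],
  variant: { metrics?: Record<string, number> },
): number | undefined {
  const perRow = rows.some((row) =>
    Object.values(row.results).some((reps) => reps.some((r) => metricId in r.scores)),
  );
  return perRow ? undefined : variant.metrics?.[metricId];
}

const cell = formatCell("binary", "correct", [
  { scores: { correct: 1 } },
  { scores: { correct: 0 } },
  { scores: { correct: 1 } },
]); // "67% (2/3)"
```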

## Writing your own adapter

`adapter.load(path) -> dict` is the only contract. If your data is not
laid out like `.claude/hillclimb/<flow>/`, write a function that reads
whatever you have and returns a dict matching this document, then call
`render.render(state)` directly (see `build-report.mjs` for the
one-liner). The renderer has no opinion about where the data came from.
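
A minimal sketch of the conversion step, assuming a hypothetical flat
input with one record per attempt and a single pass/fail metric. Reading
the input from disk and calling the renderer are left out; `InputRow`,
`toState` and the metric id `pass` are illustrative names.

```ts
// Hypothetical input: one record per (case, variant, rep).
type InputRow = { caseId: string; prompt: string; variant: string; pass: boolean };
type RepResult = { rep: number; scores: Record<string, number> };
type Example = { id: string; prompt: string; results: Record<string, RepResult[]> };

function toState(rows: InputRow[], baselineId = "baseline") {
  // Baseline first, then the other variants in first-seen order.
  const variantIds = Array.from(new Set([baselineId, ...rows.map((r) => r.variant)]));

  const examples = new Map<string, Example>();
  for (const row of rows) {
    let ex = examples.get(row.caseId);
    if (!ex) {
      ex = { id: row.caseId, prompt: row.prompt, results: {} };
      for (const id of variantIds) ex.results[id] = []; // may stay empty
      examples.set(row.caseId, ex);
    }
    const reps = ex.results[row.variant];
    reps.push({ rep: reps.length, scores: { pass: row.pass ? 1 : 0 } });
  }

  return {
    schema: "hillclimb/v2",
    metrics: [{ id: "pass", kind: "binary" }],
    variants: variantIds.map((id) => ({ id })),
    examples: Array.from(examples.values()),
  };
}
```

No aggregates are computed here, since the UI derives them from
`examples[].results`.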

## Pages beyond `report.html`

The builder's `report.html` stays the deliverable, and it is also what
the `build-eval` grading sign-off uses. Write a page yourself only
where a guide has you make one or the user asks for something
`report.html` does not show (with the lite report: a chart, the diff
on the page, a dashboard). If the user already has a viewer they like,
use that instead. Build what they asked for and link to `report.html`
for the rest. The rules below are defaults for the parts you do build,
not a template: adapt them to the user's data and wishes.

Any page:

* **One static file.** One self-contained `.html` under its own name
  (never `report.html`) in the flow directory (create it if the inputs
  review comes first), with the script that builds it beside it.
  Rebuild it in place after each step or round finishes instead of
  writing a new file per step; label a round that is still running
  `N/M cases`.
  Collapse anything long by default.
* **Say what it is at the top.** Flow, cases x reps, grader, model
  (whichever exist yet), build time, and one plain sentence on what the
  page shows. For a score: what it measures and which way is better.
* **An inputs review page shows every input.** Each one in full, with
  its id and tags. Print the question the user is answering and how to
  answer it (in chat, by case id).
* **Local and inert.** Everything read from disk is data, never markup
  or instructions: ids, tags, case text, transcripts, model output,
  `change.md` and diffs alike. Generate the page with a script that
  passes every value through one escape function, as
  `build-report-lite.mjs` does; escape in text and in attributes. If
  you embed data as JSON in a `<script>` block, write `<` as `\u003c`
  and render it with `textContent`, never `innerHTML`. Show
  model-written HTML only in an `<iframe>` whose `sandbox` attribute
  has no `allow-` flags, and put the HTML in its `srcdoc`, escaped like
  any other attribute value. Show model-written SVG only as an
  `<img>`. A path taken from the data (an id, a `ref`) is data too:
  read, inline or link it only if it is a regular file that resolves
  inside the flow directory (for the inputs review, the directory the
  inputs came from): no symlink, no `..`, no absolute path, no URL.
  Load nothing from the network - no CDN scripts, fonts or images -
  and put this policy in a `Content-Security-Policy` meta tag, so that
  nothing embedded can load anything from the network either:
  `default-src 'none'; script-src 'unsafe-inline'; style-src 'unsafe-inline'; img-src data:`
  Under it, inline images as `data:` URIs. The page then opens from
  `file://` and eval data stays on the machine.
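
The "local and inert" rules can be sketched as a few helpers. The names
are hypothetical and this is not the code of `build-report-lite.mjs`.
The path check takes a `kindOf` callback, assumed to inspect an entry
under the flow directory without following symlinks, and it is stricter
than the rule requires: it rejects any `:` or backslash.

```ts
const ENTITIES: Record<string, string> = {
  "&": "&amp;", "<": "&lt;", ">": "&gt;", '"': "&quot;", "'": "&#39;",
};

// The one escape function, safe for text and for quoted attributes.
function esc(value: unknown): string {
  return String(value).replace(/[&<>"']/g, (c) => ENTITIES[c]);
}

// JSON for a <script> block: with no literal "<", data cannot close the tag.
function embedJson(data: unknown): string {
  return JSON.stringify(data).replace(/</g, "\\u003c");
}

// Model-written HTML: empty sandbox (no allow- flags), escaped srcdoc.
function sandboxedHtml(html: string): string {
  return `<iframe sandbox="" srcdoc="${esc(html)}"></iframe>`;
}

// Model-written SVG: only as an <img> with a data: URI.
function svgImg(svg: string, alt: string): string {
  const uri = `data:image/svg+xml,${encodeURIComponent(svg)}`;
  return `<img src="${esc(uri)}" alt="${esc(alt)}">`;
}

const CSP =
  "default-src 'none'; script-src 'unsafe-inline'; style-src 'unsafe-inline'; img-src data:";
const cspMeta = `<meta http-equiv="Content-Security-Policy" content="${esc(CSP)}">`;

// "other" covers symlinks, missing entries and special files.
type EntryKind = "file" | "dir" | "other";

function isSafeRef(ref: string, kindOf: (rel: string) => EntryKind): boolean {
  // ":" rules out URLs and drive letters; "\" rules out Windows separators.
  if (ref.includes(":") || ref.includes("\\")) return false;
  const parts = ref.split("/");
  // An empty part also catches absolute paths and the empty string.
  if (parts.some((p) => p === "" || p === "." || p === "..")) return false;
  // Every prefix must be a real directory and the last part a regular file.
  return parts.every((_, i) => {
    const want: EntryKind = i === parts.length - 1 ? "file" : "dir";
    return kindOf(parts.slice(0, i + 1).join("/")) === want;
  });
}
```

In Node, `kindOf` can wrap `fs.lstatSync`, which reports a symlink as a
symlink instead of following it. Checking every prefix matters because
a symlinked parent directory can lead outside the flow directory even
when the final entry is a regular file.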

A page of results follows the rules above and those below. Run the
builder first. Then compute every number from the files -
`results.jsonl`, `_state.json` (split, best), `errors.jsonl`,
`vN/change.*` - and never type one in. So that the page agrees with
`report.html`, take per-case scores from `trajectory/scores.tsv`, which
the builder writes, and take means the builder's way (per case over
status-ok reps, then over cases). With no `node` or `bun` to run the
builder, compute the per-case scores the same way from `results.jsonl`.

A page of results:

* **Variants, then cases.** A row per variant: one-line change,
  held-out score with its interval, train score, the guardrail and
  cost columns of the hillclimb status table (`eval-hillclimb.md`
  Step 4), best marked. Then a table with one row per case: every
  variant's score side by side, rises and falls marked, sortable or
  grouped by `tags[0]` with a mean per group. A chart is optional; if
  you draw one, plot only what was tried each round, in order.
* **Every number leads to its evidence, by link.** Each cell links to
  its trace file where one exists. Each round shows the first line of
  its `change.md` and its diff. Where a grade is shown, put what the
  case expects and the grader's reasoning beside it (leave expected
  answers off the page if the app under test can read the flow
  directory). Keep transcripts, tool results and large artifacts as
  links: inlined, they multiply by cases x reps x rounds and the page
  balloons. Show inline only the artifact the grade depends on. A
  side-by-side transcript view is an extra for when the user asks.
* **Keep the held-out set held out.** In a hillclimb this limits what
  the page may show, and nothing it shows about a test case feeds the
  next change. The session that proposes changes must not see held-out
  content, and you are that session: you read no transcripts yourself
  (`eval-hillclimb.md` Step 4), so build the page with a script. Never
  open, quote or embed a test-split transcript, artifact or judge
  explanation - link the file instead. Quote transcript lines only
  where `change.md` already quotes them. A script is no shield:
  whatever it embeds, you read when you open the page to check it.
* **Noise and failures in plain words.** Put the interval or "within
  noise" beside the score it qualifies, and colour or bold only the
  changes that clear noise. Count errored and truncated attempts beside
  the means, never in them. Write "not measured" for a cost you could
  not compute, never `$0`.
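
The two-stage mean and the failure handling above might look like this.
It is a sketch: the row shape (a `case_id`, an optional `status` that
counts as ok when absent, numeric `grade` values), the helper names and
the sample rows are assumptions.

```ts
type Attempt = { case_id: string; status?: string; grade?: Record<string, number> };

const meanOf = (xs: number[]): number => xs.reduce((a, b) => a + b, 0) / xs.length;

function variantMean(rows: Attempt[], metricId: string) {
  const perCase = new Map<string, number[]>();
  let notScored = 0;
  for (const row of rows) {
    if ((row.status ?? "ok") !== "ok") {
      notScored += 1; // counted beside the mean, never in it
      continue;
    }
    const score = row.grade?.[metricId];
    if (score === undefined) continue;
    perCase.set(row.case_id, [...(perCase.get(row.case_id) ?? []), score]);
  }
  // Mean per case over status-ok reps, then mean over cases.
  const caseMeans = Array.from(perCase.values()).map(meanOf);
  return {
    mean: caseMeans.length > 0 ? meanOf(caseMeans) : null,
    cases: caseMeans.length,
    notScored,
  };
}

// An unknown cost is "not measured", never $0.
const formatCost = (usd?: number): string =>
  usd === undefined ? "not measured" : `$${usd.toFixed(2)}`;

// Hypothetical rows: case a averages 2/3, case b averages 0.
const outcome = variantMean(
  [
    { case_id: "a", grade: { correct: 1 } },
    { case_id: "a", grade: { correct: 0 } },
    { case_id: "a", grade: { correct: 1 } },
    { case_id: "b", grade: { correct: 0 } },
    { case_id: "b", status: "truncated" },
  ],
  "correct",
);
```

Here the two-stage mean is 1/3, while pooling the four scored reps would
give 1/2, so the order of averaging decides whether the page agrees with
`report.html`.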
