# Claude Models on Google Cloud (Anthropic managed)

**Anthropic-operated** Claude API, reached through a Google Cloud project - Google credentials, Google Cloud IAM access control, and Google Cloud Marketplace billing. Request bodies, streaming, responses, and the `anthropic-version` / `anthropic-beta` headers are the same as on the Claude API, and so are model IDs (`claude-opus-5-6`, `claude-sonnet-5-6`) - **no prefix and no `@` date separator**. The URL is different: see Required configuration. For per-feature availability, see `shared/platform-availability.md`.

> **Not the same as Google Vertex AI.** Google operates Vertex AI, and the docs now call Claude there "Claude Models on Google Cloud (Google managed)", part of Google Cloud's Agent Platform. It has its own endpoints, request format, and feature set, and its client is `AnthropicVertex`.

---

## Which one is the user on?

| What to check | This platform | Vertex AI |
|---|---|---|
| SDK client in the code | Name contains `GoogleCloud` (`googlecloud` in Go) | Name contains `Vertex` (`vertex` in Go) |
| Host in request URLs | `claude.googleapis.com` | A host containing `aiplatform`, such as `aiplatform.googleapis.com` |
| IAM roles | `roles/claude.admin`, `roles/claude.user`, `roles/claude.viewer` | Google's own roles for Vertex AI |

"Claude Models on Google Cloud" without the parenthetical covers both offerings. If the user says only that, or plain "Google Cloud", and none of the checks in the table settles it, ask which one they use.
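
The checks in the table amount to substring matches. A minimal sketch, assuming you have the user's code, URLs, or IAM bindings as text; `detect_platform` and its return values are hypothetical names, not part of any SDK:

```python
# Markers taken from the table: client names, host, and IAM role prefix.
ANTHROPIC_MANAGED = ("GoogleCloud", "googlecloud", "claude.googleapis.com", "roles/claude.")
VERTEX = ("Vertex", "vertex", "aiplatform")


def detect_platform(text: str) -> str:
    """Hypothetical helper: guess the offering from code, URLs, or IAM roles."""
    managed = any(marker in text for marker in ANTHROPIC_MANAGED)
    vertex = any(marker in text for marker in VERTEX)
    if managed and not vertex:
        return "anthropic-managed"
    if vertex and not managed:
        return "vertex"
    # No evidence, or evidence for both (e.g. a half-finished migration).
    return "ask"
```

Substring matching can misfire on unrelated names, so treat the result as a hint rather than proof.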

---

## Client & install

First-time setup (a Marketplace subscription, two services to enable, and an Anthropic organization) is covered on the docs page listed in `shared/live-sources.md`. These clients are in beta; use the latest release of each SDK. The newest major versions send API version `2026-10-21`, which rejects some requests that older code sends: see `shared/api-version-migration.md`.

| Language | Install | Client |
|---|---|---|
| Python | `pip install -U "anthropic[google_cloud]"` | `from anthropic import AnthropicGoogleCloud` -> `AnthropicGoogleCloud()` |
| TypeScript | `npm install @anthropic-ai/google-cloud-sdk` | `import { AnthropicGoogleCloud } from "@anthropic-ai/google-cloud-sdk"` -> `new AnthropicGoogleCloud()` |
| Go | `go get github.com/anthropics/anthropic-sdk-go/v2`; in a project still on the bare module path, `go get github.com/anthropics/anthropic-sdk-go` (v1.83.0 or later). Use one path for every import: mixing them doesn't compile | `import "github.com/anthropics/anthropic-sdk-go/v2/googlecloud"` (on the bare path, `import "github.com/anthropics/anthropic-sdk-go/googlecloud"`) -> `googlecloud.NewClient(ctx, googlecloud.ClientConfig{})` (returns `*googlecloud.Client` and an error) |
| C# | `dotnet add package Anthropic.GoogleCloud` | `using Anthropic.GoogleCloud;` -> `new AnthropicGoogleCloudClient()` |
| Java | `com.anthropic:anthropic-java` plus `com.anthropic:anthropic-java-google-cloud`, both at the same latest version | `AnthropicOkHttpClient.builder().backend(GoogleCloudBackend.fromEnv()).build()` (from `com.anthropic.googlecloud.backends`) |
| PHP | `composer require anthropic-ai/sdk google/auth` | `use Anthropic\GoogleCloud\Client;` -> `new Client()` |
| Ruby | `gem install anthropic googleauth` | `Anthropic::GoogleCloudClient.new` |
| Rust | `cargo add anthropic --features google-cloud` | `anthropic::platforms::google_cloud::Client::from_env()?` |
| `ant` CLI | See `ant` CLI below | No client to construct |

After construction, use the client as you would an `Anthropic()` client - `client.messages.create(...)`, `client.beta.sessions.*`, etc. Feature limits are in `shared/platform-availability.md`.
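
A minimal Python sketch, assuming the project and workspace env vars are set and Application Default Credentials are available; `make_client`, `ask`, and the `max_tokens` value are illustrative choices:

```python
def make_client():
    """Hypothetical helper: build the client from env vars and Google credentials."""
    # Imported here so the module loads even where the SDK isn't installed.
    from anthropic import AnthropicGoogleCloud

    return AnthropicGoogleCloud()


def ask(client, prompt: str) -> str:
    """Hypothetical helper: send one message and join the text blocks of the reply."""
    message = client.messages.create(
        model="claude-sonnet-5-6",  # Claude API model ID: no prefix, no "@"
        max_tokens=1024,  # illustrative limit
        messages=[{"role": "user", "content": prompt}],
    )
    return "".join(block.text for block in message.content if block.type == "text")
```

Call it as `print(ask(make_client(), "Hello"))`. Only `make_client` is specific to this platform; `ask` should work unchanged with an `Anthropic()` client.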

---

## Required configuration

| Value | Env var | Notes |
|---|---|---|
| Project ID | `ANTHROPIC_GOOGLE_CLOUD_PROJECT`, then `GOOGLE_CLOUD_PROJECT` | If neither is set, the client uses the project that Application Default Credentials reports, when the credential type carries one. |
| Workspace ID | `ANTHROPIC_GOOGLE_CLOUD_WORKSPACE_ID` | Starts with `wrkspc_`. Required unless you set the base URL (`ANTHROPIC_GOOGLE_CLOUD_BASE_URL`): without either, the client raises an error. Organization-level routes (paths starting with `/v1/organizations/`) and user profile routes (`/v1/user_profiles`) don't need it. Find it in the Claude Console under Settings > Workspaces; a developer without Console access must ask someone who has it. |
| Location | `ANTHROPIC_GOOGLE_CLOUD_LOCATION` | Defaults to `global`. Leave it there. |

A value passed to the constructor wins over the environment:

| Language | Project ID | Workspace ID | Set on |
|---|---|---|---|
| Python, Ruby | `project` | `workspace_id` | Constructor |
| TypeScript, PHP | `project` | `workspaceId` | Constructor |
| Go | `Project` | `WorkspaceID` | Constructor |
| Java | `.project()` | `.workspaceId()` | `GoogleCloudBackend.builder().fromEnv()` |
| C# | `Project` | `WorkspaceId` | `GoogleCloudClientOptions` |
| Rust | `.project()` | `.workspace_id()` | `google_cloud::ClientBuilder::from_env()` |
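
The lookup order can be modeled as a small function, which helps when working out which value a client will pick up. This is a sketch of the rules in this section, not the SDK's code; `resolve_config`, its parameters, and the `ValueError` it raises are the sketch's own:

```python
def resolve_config(path, env, project=None, workspace_id=None, adc_project=None):
    """Hypothetical model of the lookup order for a request to `path`."""
    # Constructor value, then the two env vars, then the project from
    # Application Default Credentials (None if the credential carries none).
    project = (
        project
        or env.get("ANTHROPIC_GOOGLE_CLOUD_PROJECT")
        or env.get("GOOGLE_CLOUD_PROJECT")
        or adc_project
    )
    workspace_id = workspace_id or env.get("ANTHROPIC_GOOGLE_CLOUD_WORKSPACE_ID")

    # Organization-level, compliance and user profile routes don't need a workspace ID.
    exempt = path.startswith(("/v1/organizations/", "/v1/compliance/", "/v1/user_profiles"))
    has_base_url = bool(env.get("ANTHROPIC_GOOGLE_CLOUD_BASE_URL"))
    if not (workspace_id or has_base_url or exempt):
        raise ValueError("workspace ID or base URL required")

    location = env.get("ANTHROPIC_GOOGLE_CLOUD_LOCATION", "global")
    return {"project": project, "workspace_id": workspace_id, "location": location}
```

For example, `resolve_config("/v1/messages", os.environ)` shows what the current shell would supply.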

**Never write the endpoint by hand in SDK code** - the client builds it from these values. For raw HTTP, take the URL from the docs page in `shared/live-sources.md`, send `Authorization: Bearer <Google access token>`, and send neither `x-api-key` nor `anthropic-workspace-id` (the workspace ID is in the URL).
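
A minimal raw HTTP sketch using only the standard library. `build_request` is a hypothetical helper, `url` must be copied from the docs page, and defaulting `anthropic-version` to the version the newest SDKs send is an assumption:

```python
import json
import urllib.request


def build_request(url, access_token, body, api_version="2026-10-21"):
    """Hypothetical helper: POST request with the headers this platform expects."""
    headers = {
        "Authorization": f"Bearer {access_token}",  # Google access token
        "anthropic-version": api_version,  # assumption: adjust to the version you target
        "content-type": "application/json",
        # No x-api-key and no anthropic-workspace-id: the workspace ID is in the URL.
    }
    return urllib.request.Request(
        url, data=json.dumps(body).encode("utf-8"), headers=headers, method="POST"
    )
```

Send it with `urllib.request.urlopen(build_request(...))`. For local testing, `gcloud auth application-default print-access-token` prints a token.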

## `ant` CLI

Use the latest `ant` (1.43.0 or later; for `ant apply`, the version in `shared/anthropic-cli.md`): versions before 1.39.0 ignore these settings and may send requests to the Claude API. Set the project and workspace ID as above, or pass `--google-cloud-project` and `--google-cloud-workspace-id`, and sign in with `gcloud auth application-default login`; `ant auth login` doesn't apply. Setting the project, workspace ID, or location, by env var or flag, makes `ant` use this platform; `GOOGLE_CLOUD_PROJECT` alone doesn't.

- Unset `ANTHROPIC_API_KEY`, `ANTHROPIC_AUTH_TOKEN`, `ANTHROPIC_PROFILE`, and Anthropic's Workload Identity Federation env vars (`ANTHROPIC_FEDERATION_RULE_ID`, `ANTHROPIC_ORGANIZATION_ID`, `ANTHROPIC_SERVICE_ACCOUNT_ID`, `ANTHROPIC_IDENTITY_TOKEN`, `ANTHROPIC_IDENTITY_TOKEN_FILE`), and leave out `--profile`, `--api-key-stdin`, and `--auth-token-stdin`, since each outranks these settings.
- Unset `ANTHROPIC_WORKSPACE_ID` and leave out `--workspace-id`, which send a header this platform refuses.
- Then confirm with `ant auth status` that `Google Cloud` is the active credential.
- `--base-url` and `ANTHROPIC_BASE_URL` aren't used. `--google-cloud-base-url` or `ANTHROPIC_GOOGLE_CLOUD_BASE_URL` overrides the URL and receives the Google token, so unset a leftover one.
- `ant beta:worker` isn't supported.
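
When a script drives `ant`, it can clear these variables for the child process instead of the whole shell. A minimal sketch, assuming `ant` is on `PATH` and no base URL override is intended; `ant_env` and `ant_auth_status` are hypothetical names:

```python
import os
import subprocess

CONFLICTING_VARS = {
    # Each of these outranks the Google Cloud settings.
    "ANTHROPIC_API_KEY",
    "ANTHROPIC_AUTH_TOKEN",
    "ANTHROPIC_PROFILE",
    "ANTHROPIC_FEDERATION_RULE_ID",
    "ANTHROPIC_ORGANIZATION_ID",
    "ANTHROPIC_SERVICE_ACCOUNT_ID",
    "ANTHROPIC_IDENTITY_TOKEN",
    "ANTHROPIC_IDENTITY_TOKEN_FILE",
    # Sends a header this platform refuses.
    "ANTHROPIC_WORKSPACE_ID",
    # Assumption: any value here is a leftover; it would receive the Google token.
    "ANTHROPIC_GOOGLE_CLOUD_BASE_URL",
}


def ant_env(env, project, workspace_id):
    """Hypothetical helper: copy of `env` that points `ant` at this platform."""
    clean = {k: v for k, v in env.items() if k not in CONFLICTING_VARS}
    clean["ANTHROPIC_GOOGLE_CLOUD_PROJECT"] = project
    clean["ANTHROPIC_GOOGLE_CLOUD_WORKSPACE_ID"] = workspace_id
    return clean


def ant_auth_status(project, workspace_id):
    """Hypothetical helper: run `ant auth status` in the cleaned environment."""
    env = ant_env(os.environ, project, workspace_id)
    subprocess.run(["ant", "auth", "status"], env=env, check=True)
```

The output of `ant_auth_status` should list `Google Cloud` as the active credential.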

## Authentication

The SDK clients get a Google access token from Application Default Credentials: `gcloud auth application-default login` for local development, the attached service account on Google Cloud, or `GOOGLE_APPLICATION_CREDENTIALS` for a key file. Google's Workload Identity Federation and service account impersonation also work through Application Default Credentials. The identity making calls needs `roles/claude.user` on the project.
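
To check what Application Default Credentials resolve to before involving the SDK, you can ask Google's `google-auth` library directly. A minimal sketch, assuming `google-auth` and `requests` are installed and that the `cloud-platform` scope is appropriate; `adc_token` is a hypothetical name:

```python
def adc_token():
    """Hypothetical helper: return (access token, project ID or None) from ADC."""
    # Imported here so the module loads even where google-auth isn't installed.
    import google.auth
    from google.auth.transport.requests import Request

    # Assumption: the broad cloud-platform scope; the SDK may request another.
    credentials, project = google.auth.default(
        scopes=["https://www.googleapis.com/auth/cloud-platform"]
    )
    credentials.refresh(Request())  # fetches a short-lived access token
    return credentials.token, project
```

If this fails, the problem is in the Google credentials, not the Claude client. A token alone doesn't prove the identity holds `roles/claude.user`.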

**There are no API keys here.** The SDK clients ignore `ANTHROPIC_API_KEY`, `ANTHROPIC_AUTH_TOKEN`, and `ANTHROPIC_BASE_URL`, and the Claude Console can't create keys for this organization.

---

## What to tell users

- Treat it as the Claude API: sections of this skill about the Claude API apply, except where this file or `shared/platform-availability.md` says otherwise. Do **not** apply Vertex AI's feature limits or use `AnthropicVertex`.
- Setup creates a new Anthropic organization, separate from any the company already has. Workspaces and Console settings don't carry over, and files, skills, batches, and Managed Agents resources stay in the old organization. A Zero Data Retention arrangement doesn't carry over either, and a beta limited to selected organizations needs the same access on the new one.
- Managed Agents works here through the client above. Access is checked when a session or deployment is created, not while it runs, so revoking an identity's access stops neither a running session nor a deployment. To stop a running session, send it a `user.interrupt` event by itself; once it's `idle`, you can archive or delete it. To stop a deployment, pause or archive it: scheduled runs don't re-check its creator's access. MCP tunnels aren't available. For self-hosted workers, which you write yourself here, see `shared/managed-agents-self-hosted-sandboxes.md` -> What changes vs `cloud`; that file's steps for environment keys and the pre-built workers don't apply here.
- Most of the Admin API is not offered here (`shared/admin-api.md` -> Platform Restrictions). Of the predefined roles, only `roles/claude.admin` can open the Claude Console, which is reached from the Google Cloud console. When a task can be done either in the Console or through the API or `ant`, use the API or `ant`.
- This skill has no per-token prices for this platform, and whether the first-party prices in SKILL.md apply is unknown. US-only inference (`inference_geo: "us"`) has the same 1.1x multiplier as on the Claude API.
- A **403** can come from Google: check that `claude.googleapis.com` is enabled on the project and that the caller has `roles/claude.user` or `roles/claude.admin` (organization-level routes need `roles/claude.admin`). If both are fine, see `shared/error-codes.md` -> 403 Forbidden. A 404 `not_found_error` for a model means the organization doesn't have access to it, so use another model.
- Moving from Vertex AI: do the first-time setup and grant `roles/claude.user`, then swap the client, set the project and workspace ID, and replace the `@` before the date in older model IDs with a hyphen. Vertex AI's regional and multi-region endpoints have no equivalent here (the location stays `global`), so check data-location requirements first. For US-only inference, set `inference_geo: "us"` on each request.
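
The request-level part of a move from Vertex AI can be sketched as follows. `to_claude_api_model_id`, `message_body`, and the `max_tokens` value are hypothetical, and an eight-digit date suffix is assumed:

```python
import re


def to_claude_api_model_id(model_id: str) -> str:
    """Hypothetical helper: replace the "@" before a trailing date with a hyphen."""
    # Assumption: the date is eight digits; IDs without one pass through unchanged.
    return re.sub(r"@(\d{8})$", r"-\1", model_id)


def message_body(model_id: str, prompt: str, us_only: bool = False) -> dict:
    """Hypothetical helper: Messages request body for this platform."""
    body = {
        "model": to_claude_api_model_id(model_id),
        "max_tokens": 1024,  # illustrative limit
        "messages": [{"role": "user", "content": prompt}],
    }
    if us_only:
        # Set per request, since the location stays "global".
        body["inference_geo"] = "us"
    return body
```

The rewrite only swaps the separator; it doesn't check that the organization has access to the resulting model.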
