# Latency Optimization - Cutting Time per Completed Task

> **If you arrived via `/claude-api latency-optimize`:** this is the right file. Anything the user wrote after the subcommand is their request - a path, a change they want to try, a target, a question - so start from it rather than asking again; a plain-words request that led here is read the same way. Act on the request instead of summarizing this guide back to them. The goal is a shorter wait the user can trust, or a straight answer to what they asked, not a document about latency.

The six ground rules below are fixed, because they protect the result. Everything else - which changes to look at, how deep to go, how often to check in, what form the answer takes, when to stop - is the user's call. One question answered, one idea tried, a list of options, a link to the right page, an unattended search: each is an intended use of this guide. Take the answer from what they asked; where they didn't say, do the sensible thing, say what you assumed, and carry on. Fit the work to how their project already tests and measures things.

**Ground rules.** They hold however the user wants to work.

1. **No change is called a win until the project's eval shows quality held and a measurement shows the wait fell, on this workload.** That includes caching, streaming and limits, because every workload differs. "Adds no cost" is about dollars, not about answers: no change is free, safe or unable to change answers until the eval says so. Without an eval, changes are proposals and timings are labeled "quality not checked".
2. **Compare within one run.** Time the current setup beside the change, on the same tasks, from the same client - never against an earlier number, because latency varies with traffic load and time of day.
3. **Say "can't tell" when the difference is inside the noise**, and "no changes recommended" when that is the finding. Both are results.
4. **A request for changes is already a yes to edit; spending and committing each need a yes of their own.** "Make it faster", an idea to try or "find what you can" lets you edit the working tree without asking again: uncommitted, one change at a time or each as its own patch, so each can be reverted alone. A bare subcommand, a question, a request for links or "change nothing" is not that yes: describe the diff and offer it. With the user away, leave the application's files as they were: make and time each change in a copy of the project in a temporary directory this session can already write to, not on a new branch, and bring every change back as a patch file, timing code included. Keep settings that are only being measured in a test runner or behind a flag, and don't commit or switch branches without asking. An edit is a proposal until it is measured. Nothing billed runs without a yes; a budget they named covers every run inside it and nothing beyond it. A yes to a sibling guide only starts that guide: its sign-offs and billed runs still need their own yes.
5. **Facts that can change come from a page fetched in this session** - availability, parameters, headers, limits, prices - not from this guide or from memory. Each lever names its row in `shared/live-sources.md`, and a fetched page wins over this guide.
6. **Seconds, quality and cost are reported together.** Where a result depends on paying more, show beside it what the changes that add no cost give on their own.
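
Rule 4's unattended case can be sketched as below: the edit happens in a throwaway copy, the current setup is copied beside it so both are timed in one run (rule 2), and only a patch comes back. This is a minimal sketch, not a required tool: `try_in_copy`, `edit` and `measure` are hypothetical names, and it assumes a single text file that ends in a newline.

```python
import difflib
import shutil
import tempfile
from pathlib import Path


def try_in_copy(project, rel_path, edit, measure):
    """Hypothetical helper: return (patch text, measure's result); `project` is never written to."""
    skip = shutil.ignore_patterns(".git")  # no branches or commits are involved
    with tempfile.TemporaryDirectory() as tmp:
        current, changed = Path(tmp) / "current", Path(tmp) / "changed"
        shutil.copytree(project, current, ignore=skip)
        shutil.copytree(project, changed, ignore=skip)

        before = (current / rel_path).read_text()
        after = edit(before)  # assumption: edit maps the file's old text to its new text
        (changed / rel_path).write_text(after)

        # Assumption: measure times both copies together and returns the numbers.
        result = measure(current, changed)

    # Assumption: the file ends in a newline, so the diff lines join cleanly.
    patch = "".join(difflib.unified_diff(
        before.splitlines(keepends=True),
        after.splitlines(keepends=True),
        fromfile=f"a/{rel_path}",
        tofile=f"b/{rel_path}",
    ))
    return patch, result
```

One call per change gives one patch per change, so each can be applied or dropped alone. If `measure` calls the API, it is a billed run and needs a yes; a budget the user named covers every run inside it and nothing beyond it.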

> **Talking to the user.** This guide is your execution plan, not a script to narrate. Keep user-facing messages short and outcome-focused: what you looked at or measured, the wait before and after in seconds, what it cost in quality or dollars, what you'd try next, a path or link to open. Don't walk the user through which step you're on, which files you're writing, or internal bookkeeping unless they ask. Follow the ground rules, don't recite them. Say what a number means for the people waiting ("the slowest 1 in 10 replies take 14 s"), and use an abbreviation such as TTFT or p90 only if the user used it first, or beside its plain meaning as in the restrictions questions. One concise update per change measured is enough; when the work produces a report file, put tables and detail there, not in the chat.
>
> When you need a decision - the cost limit, which result to apply - use the `AskUserQuestion` tool rather than free-text prose. Batch the decisions you need into one call: the restrictions questions in a first reply, otherwise usually a single question. Give each two to four concrete options, with your recommendation listed first and labelled "(Recommended)" (the restrictions questions use "(Default)"). Don't add your own "Other" option; the tool appends a free-text one automatically. Write what you found first, in the reply, then make the call. If `AskUserQuestion` isn't available (headless runs), fall back to one short question at a time; if the user said not to wait, state your assumption and carry on.

**Where this workflow sits**: `cost-optimize` (`shared/cost-optimization.md`) is the sibling for spend; when both matter, carry both columns in every table. "Start from what the user asked" says when to hand over to `build-eval`, `prompt-audit`, `hillclimb` or `preserved-thinking-migration`.

**Files beside this one.** Three reference files and a script sit beside this guide. Read one when you need it, not before.

| You need | Read |
|---|---|
| What a lever is, when it suits, what it risks, which docs page to fetch | `shared/latency-optimization/levers.md`, at that lever's heading |
| Once something is going to be timed: what to log, percentiles, comparing two versions, the probe | `shared/latency-optimization/measuring.md` |
| One request shape timed without running the app | `shared/latency-optimization/latency_probe.py` (how to run it: `shared/latency-optimization/measuring.md`, "The probe - timing one request shape") |
| Many changes weighed against each other on an eval | `shared/latency-optimization/search.md` |

---

## What a wait is made of

Latency is judged per completed task, on the wait the application's users actually feel. Four measures name where a wait comes from:

- **Time to first token (TTFT)** - how long after a request is sent the response starts, even when the first token is thinking. It is a floor that depends on the model, plus the time to read whatever part of the prompt isn't cached.
- **Time to first visible output** - how long before the first output a person or the application can use arrives: the first text, or the start of a tool call. When the model thinks first, it comes only once that thinking is done, whatever the display setting, so it can be many seconds later than TTFT.
- **Time to finish** (some call it TTLT) - how long until the response is complete. For an agent, the wait that matters is the whole task: every call in the loop, plus everything between them.
- **Output speed**, in tokens per second (OTPS) - how fast the response arrives between the first token and the last, thinking included.
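
The four measures can all be read off one streamed call. A minimal sketch, assuming the client has recorded when each chunk arrived (seconds since the request was sent) and tagged it as thinking, text or the start of a tool call. The `Chunk` shape, its `kind` labels and the numbers are illustrative assumptions, not an SDK's event format or real timings.

```python
from dataclasses import dataclass


@dataclass
class Chunk:  # hypothetical record of one streamed chunk
    t: float   # seconds since the request was sent
    kind: str  # assumed labels: "thinking", "text" or "tool_call"


def measures(chunks, finished_at, output_tokens):
    """Return the four measures for one call; chunks are in arrival order."""
    first, last = chunks[0].t, chunks[-1].t
    # Thinking starts the response but isn't usable output, so skip it here.
    visible = next((c.t for c in chunks if c.kind != "thinking"), None)
    span = last - first
    return {
        "ttft": first,
        "first_visible": visible,
        "finish": finished_at,
        # output_tokens includes thinking; undefined for a single-chunk reply.
        "otps": output_tokens / span if span > 0 else None,
    }


# Invented timings: the model thinks for six seconds before any text.
call = [Chunk(0.5, "thinking"), Chunk(6.5, "text"), Chunk(10.5, "text")]
print(measures(call, finished_at=10.5, output_tokens=800))
# {'ttft': 0.5, 'first_visible': 6.5, 'finish': 10.5, 'otps': 80.0}
```

In this made-up call the response starts at half a second, but the person watching sees nothing usable for six and a half.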

**"TTFT" is used both ways.** Here it means the first token of any kind; many people use it for the first output after thinking, which this guide calls time to first visible output. When a user says it, see from their code or logs which of the two they time.

A task's wall-clock time decomposes, approximately, as

> **task time = calls × time to first token + output tokens ÷ output speed + everything else**

where output tokens is the total across all the task's calls, and everything else is what happens outside the model: tool execution, the network, queues, a compaction, a rate-limit retry, the application's own processing. So there are five ways to shorten a task: **fewer calls**, **a shorter time to first token**, **fewer output tokens** (thinking included, whether or not it is displayed), **faster output**, or **less time outside the model**. The equation is a first-order estimate: it suggests which changes to try first, not which will win. A prefetch that delays the first token, or a smaller model that finishes later, shows up only in measurement.
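
A worked instance shows how the equation ranks changes. The numbers below are invented for illustration and `terms` is a hypothetical helper; on a real workload the inputs come from timing, and the outputs are estimates, not seconds to promise.

```python
def terms(calls, ttft_s, output_tokens, tokens_per_s, other_s):
    """Hypothetical helper: split estimated task time into the equation's three terms."""
    return {
        "first tokens": calls * ttft_s,
        "output": output_tokens / tokens_per_s,
        "everything else": other_s,
    }


# Invented profile: 6 calls, 1.5 s each to start, 2,400 tokens at 60 tokens/s, 11 s of tools.
today = dict(calls=6, ttft_s=1.5, output_tokens=2400, tokens_per_s=60, other_s=11)
split = terms(**today)
print(max(split, key=split.get), sum(split.values()))  # output 60.0

# Assumption: each change moves only its own input, which measurement may contradict.
print(sum(terms(**{**today, "calls": 3}).values()))             # 55.5
print(sum(terms(**{**today, "output_tokens": 1200}).values()))  # 40.0
```

Here halving the calls saves little and halving the output saves a third, so output tokens would be tried first.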

**No lever here is free** (ground rule 1): caching's gain in seconds can be too small to see, a display setting can delay the first text, and a loop change can move seconds either way. Where the project has no eval, `/claude-api build-eval` builds one.

## Start from what the user asked

Take everything the request and the repository already say before asking anything. **From the request:** what is in scope, any change or target they named, how involved they want to be, anything they ruled out. **From the code:** where the Claude API is called; who or what waits on it; the model and settings in use; whether it streams and caches; the platform, since the available levers differ by platform; whether there is an eval or test suite; whether calls are already timed. Where the project runs on a framework such as the Agent SDK or Managed Agents, the framework sets many of these levers, so say which ones the code controls. State only the assumptions your answer depends on, and do it in passing: they don't get a block of their own, and the user isn't asked to confirm them.

**The shape of a good first reply:** what you found, or the answer to what they asked, in their words; then what you are doing next, or would do, and what it costs; then, last, what only they can decide. At most about 300 words; a list of options is a line each. Promise no seconds before something is timed.

**Read first, ask last.** Reading code and logs, fetching pages and working out where the time goes cost the user nothing and need no yes: do them before asking anything. In a terminal, a turn that ends on a question stops everything until they reply, so a default helps only if you act on it. Writing in their repository (timing code, candidate diffs) is only for users who asked for changes: ground rule 4 says who that is.

Users arrive anywhere between "I know exactly what I want to try" and "find whatever you can". Pick the lightest response that serves the request. These are starting points, not modes to announce, and people move between them mid-conversation: follow them.

| The user... | Do this |
|---|---|
| typed the bare subcommand | Don't open with questions. Do the reading and the profile first: read the code that calls the API and any timing logs, work out what people wait for and where the time goes, and come back with what you found and the two or three changes that fit, with what each risks and what measuring them would take. Describe the changes; don't make them yet (ground rule 4). Close by saying, in one plain sentence, that timing them spends real API money, with the expected cost, and asking for approval. If no code calls the Claude API, say so and ask which code they mean. |
| said "make it faster", in whatever words | The same, except that they asked for changes: make them, as ground rule 4 says, rather than asking whether to. A change that costs money is proposed with its price, not written in, until the user has chosen a cost limit that covers it. |
| named a change or an idea ("try caching and a smaller model") | That is the scope. Read those entries in `shared/latency-optimization/levers.md`, fetch their pages, say in a sentence or two whether each fits this code and what it can break, and go to "Try one change". Use the metric, percentile and numbers they gave. Mention another lever only where the time is somewhere their idea can't reach, or where their idea costs money and changes that add no cost move the same term: once, after theirs. |
| asked a question ("is fast mode worth it for us?", "we already stream and cache, what's left?") | Answer it for this code: the lever's entry, its fetched page, and what the code or logs show. The first sentence says whether it's likely worth measuring here, and why - not a verdict on something unmeasured. Put cost beside gain. After the answer, in a sentence, name at most two other changes. If the lever costs money, name ones that add no cost and move the same term (for fast mode, fewer output tokens), so that the paid one isn't the only answer; if the time is mostly somewhere their question doesn't reach, name ones that reach it. For "what's left?", the other changes are the answer: list those that fit, a line each, ending with any paid lever that fits, marked as costing more. Don't re-teach what they already do, but check from the code or logs that it works (cache reads above zero, say) before looking past it. Change nothing, and start no workflow. Close with one offer to measure it, with a price; the cost-limit question follows only if they take that offer. |
| wants documentation or options only ("just list the levers", "links are all I need") | Give exactly that: the options that fit their workload, usually a handful, a line each with what it risks, from "Workload shape -> lever"; or the links from `shared/live-sources.md` for the levers that fit, the **Reduce Latency** row first, with a few words each, leaving out any whose page doesn't load. No assumptions block, no questions, no edits, no runs, no plan, no closing offer. Then stop. |
| said to go on without them ("find what you can, I'm out for two hours, keep it under fifty dollars") | Ask nothing: nobody is there. A budget they named is consent up to that budget, and a time they named is a limit too. Say briefly what you'll do, which credential variable and base URL the runs use, and what they'll find. Assumptions go in the report; changes follow ground rule 4. **With an eval**, run the measured search, cut to fit (`shared/latency-optimization/search.md`, "Price it, and hold back the final re-run"): a small budget buys directions with rough sizes, so say so. **With a budget and no eval**, spend it timing the changes most likely to matter, plus the cheapest quality check the project allows (old and new outputs side by side on a sample of real inputs); label every result "quality not checked", and report directions, not wins. **With no budget**, do everything unbilled and leave the paid part as one step ready to approve. A budget for measuring is not a cost limit per task: unless they named one or said speed at any price, the limit is no extra cost ("What to ask, and when" says what that lets in; for a search, `shared/latency-optimization/search.md`, "Agree the plan"). |
| gave a target ("p90 under 10 s") | Take the metric and percentile from their words, check that the data can show that percentile (`shared/latency-optimization/measuring.md`, "Percentiles and how many tasks they need"), and start from the changes that move it. Say plainly whether each result meets it; when one does, whether to go further is their call. |
| has no eval | Say so once, plainly, and offer `/claude-api build-eval` once; on a yes, read `shared/evals/build-eval.md` and carry on with it in this session. The profile, the options and proposed diffs don't need one. List first the options least likely to change the answers (none is safe unchecked), and mark the ones that most need a quality check. Ground rule 1 holds: nothing is called a win, and no seconds are quoted as a gain unless measured. If they can't build one now, suggest the cheapest check they would accept (old and new outputs side by side, say) and respect the answer. Whether to ship an unchecked change is their decision: make the diff if they ask, and the "quality not checked" label travels with the diff, the report and any commit message. |
| runs traffic nobody waits on | Say so, and point to `cost-optimize` and the **Batch Processing** row. |
| asks whether the prompt itself can be shorter or cleaner | Answer for this code first: what the prompt holds, what could go, and which part of the wait a shorter prompt moves (the Input tokens entry in `shared/latency-optimization/levers.md`). Where the prompt text itself is the lever, run the `prompt-audit` subcommand (`shared/prompt-audit.md`) on that prompt as part of this answer: its pattern tables and keep list are the reference for instructions that are dated, repeated or contradict each other. Read only and ask nothing: none of its billed checks, and not its full report or diff. Fold its findings into the answer briefly - where, which pattern, what you'd do - and describe each edit like any other change here: a proposal until ground rule 1 is met. |
| has settled the model and effort and wants to work on prompt wording | Answer for this code first: where wording can shorten the wait, and where it can't (the Output tokens entry in `shared/latency-optimization/levers.md`). Then offer `/claude-api hillclimb` (goal "Cut latency") once: it tries wordings against the project's eval. On a yes, read `shared/evals/eval-hillclimb.md` and carry on with it in this session. With no runnable eval, the "has no eval" row comes first. |
| says caching isn't working, or suspects the code changes earlier turns | Read the loop and say what you find: whether a cache breakpoint is set, and whether anything edits, trims or reorders earlier messages, `system` or `tools` between calls. If nothing does, say so. If something does, say where, and offer `/claude-api preserved-thinking-migration` once. On a yes, read `shared/preserved-thinking-migration.md` and carry on with it in this session. |
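
The last row's check can also be run on two consecutive request bodies, where the project logs them. A minimal sketch, assuming bodies shaped as dicts with `tools`, `system` and `messages`, and breakpoints marked by a `cache_control` key (confirm the key against the fetched page, per ground rule 5). The function names are hypothetical.

```python
import json


def has_breakpoint(node):
    """True if a cache_control key (assumed marker) appears anywhere in the body."""
    if isinstance(node, dict):
        return "cache_control" in node or any(has_breakpoint(v) for v in node.values())
    if isinstance(node, list):
        return any(has_breakpoint(v) for v in node)
    return False


def fingerprint(node):
    """Serialize without the markers, so moving a breakpoint isn't flagged as an edit."""
    def strip(n):
        if isinstance(n, dict):
            return {k: strip(v) for k, v in n.items() if k != "cache_control"}
        if isinstance(n, list):
            return [strip(v) for v in n]
        return n
    return json.dumps(strip(node))  # keeps key order, so a reordering counts as a change


def first_rewrite(prev, curr):
    """Hypothetical check: name the first earlier part that changed, or return None."""
    for field in ("tools", "system"):
        if fingerprint(prev.get(field)) != fingerprint(curr.get(field)):
            return field
    old, new = prev["messages"], curr["messages"]
    if len(new) < len(old):
        return "messages trimmed"
    for i, (a, b) in enumerate(zip(old, new)):
        if fingerprint(a) != fingerprint(b):
            return f"messages[{i}]"
    return None  # the new call only appends
```

A hit says where to look in the loop, not that the cache missed: a message whose content switches from a string to a list of blocks is flagged too, so confirm against the logged cache reads.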

## What to ask, and when

**Up front: restrictions, and little else.** Beyond the restrictions questions, a first reply carries at most one decision (count each thing the user has to decide, not each numbered item), and only one that the request and the repository leave open. It goes last, after what you found, and no reading, fetching or profiling waits on it: state the default and start. Money is the exception: the default for a spend is always "nothing billed". An offer to measure is a plain sentence. Occasionally the one open decision is which workload they mean.

**Ask about restrictions once, as multiple choice.** After the findings in the first reply, make one `AskUserQuestion` call with up to four questions. A request to approve a spend comes after the answers, priced on them, and ends the turn: printed ahead of the call, it never gets a reply.

Use these questions and options as written, with the first option labelled "(Default)":

- **Can cost per task go up?**
  - *No extra cost*: Total cost per task stays at or below today's. Paid options count only if savings elsewhere cover them.
  - *Up to double today's cost*: Total cost per task stays within twice today's.
  - *No cost limit*: Latency is the priority, whatever it costs per task.
- **How much can quality drop?** (With no eval, skip this question and say instead: "No eval, so quality can't be checked. I'll label results 'quality not checked'.")
  - *No drop*: Tests every change that fits. Only keeps those that score at least as well as today on your eval, allowing for normal run-to-run noise.
  - *Allow a quality drop*: Also keeps faster changes that score lower, as a smaller model or lower effort might. Reports each one's score and time beside today's. You pick what to apply.
- **Which latency metric matters most?** (Put the one that fits this application first. *Time to first output* is this guide's time to first visible output.)
  - *Time to last token, TTLT*: How long until the full task is finished, including every model call and tool run.
  - *Time to first output, TTFT*: How long until the first text or tool call appears, after any thinking. Best when someone watches it stream.
- **Which requests?**
  - *Typical, p50*: The middle request: half are faster, half slower.
  - *Slow, p90*: The slowest 1 in 10.
  - *Slowest, p99*: The slowest 1 in 100. Needs many tasks to measure reliably.

Leave out any question the request already answers, and any the code settles beyond doubt. A user can state a numeric target or anything off limits in the free-text answer. Don't ask if the user wants documentation only or has gone away. If they asked a question, including "what can I do?", answer it first and in full, and ask only once they want something measured or changed; where the tool isn't available, state the defaults and carry on.

**What "no extra cost" means.** The limit applies to total cost per task, not to each change. A paid lever may be tried under it when it is paired with savings that could bring the total back to today's cost or lower, such as a smaller model or fewer output tokens. Try only the most promising pairings, inside the approved testing budget. A pairing counts only if its measured total stays within the limit and quality holds. Otherwise, describe the lever with its price.
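
The test a pairing has to pass can be written down directly. A minimal sketch, assuming the default quality bar (no worse than today, within the noise); `pairing_counts` is a hypothetical name and the costs and scores are invented.

```python
# The three cost answers as a multiple of today's cost per task; None means no limit.
LIMITS = {"no extra cost": 1.0, "up to double": 2.0, "no cost limit": None}


def pairing_counts(limit, today_cost, measured_cost, today_score, score, noise):
    """Hypothetical check: the measured total per task fits the limit and quality held."""
    multiple = LIMITS[limit]
    cost_ok = multiple is None or measured_cost <= multiple * today_cost
    quality_ok = score >= today_score - noise  # assumption: higher score is better
    return cost_ok and quality_ok


# Invented numbers: today costs $0.040 per task and scores 0.82, with noise of 0.02.
print(pairing_counts("no extra cost", 0.040, 0.070, 0.82, 0.82, 0.02))  # False: paid lever alone
print(pairing_counts("no extra cost", 0.040, 0.038, 0.82, 0.81, 0.02))  # True: paired with savings
```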

**When limits conflict.** If little can be gained within the user's limits, or a target can't be met within them, say so plainly and show what relaxing each limit would buy, measured where the budget allowed it and otherwise labeled an estimate. Never relax a limit on your own: that is the user's call.

**When an answer doesn't fit the data.** Use the user's choice, and say plainly what can and can't be shown: a p99 from a few dozen tasks is only a hint, and first-output timing means little until the app streams.
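
Counting the tasks that lie beyond a percentile shows why. This sketch assumes the nearest-rank definition, which may differ from the one the project's own tooling uses; `percentile` is a hypothetical helper and the durations are invented.

```python
import math


def percentile(seconds, p):
    """Nearest-rank percentile (an assumed definition) and how many tasks rank beyond it."""
    ordered = sorted(seconds)
    rank = max(1, math.ceil(p * len(ordered) / 100))
    return ordered[rank - 1], len(ordered) - rank


durations = list(range(1, 41))  # invented: 40 tasks taking 1 s to 40 s
for p in (50, 90, 99):
    value, beyond = percentile(durations, p)
    print(f"p{p} = {value} s, {beyond} tasks beyond it")
# p50 = 20 s, 20 tasks beyond it
# p90 = 36 s, 4 tasks beyond it
# p99 = 40 s, 0 tasks beyond it
```

With 40 tasks, the p99 is just the single slowest task, so one unlucky request sets it.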

**Defaults, stated as assumptions.** The wait that usually matters, by kind of application:

| Kind of application | The wait that usually matters |
|---|---|
| A chat or agent whose user wants the finished result | The whole task's time |
| A voice turn, or a chat that streams | Time to first visible output (for voice, the first text: a tool call isn't speech) |
| A machine caller with a deadline | The whole call at a high percentile, against the deadline |
| A job with a finish time | The whole job's wall-clock time at production's concurrency |

The other defaults: the typical wait (the median) and no target, unless they spoke of slow outliers, a deadline or a target.

The two tables below list moments, not a questionnaire: most conversations reach two or three of them.

**Ask, because it needs their yes:**

| When | Ask | If unanswered |
|---|---|---|
| Before the first billed run | Timing changes spends real API money: state the expected cost (from the logs' or the code's token counts and the fetched **Pricing** row; "estimated" is an acceptable first answer) and get the user's approval before running it. Offer this in one plain sentence at the end of the reply, not as a menu or a clickable question. If they approve, recommend the cheapest run that can answer the question and state in one line what will run, how many requests, roughly how long, and the credential variable and base URL it will use, checked against the application's own config or code, since the shell may hold Claude Code's own. A user who already named a budget gets only that line. For several runs, get one budget approved, not a yes per run. An unattended user gets the same details in the plan you state before they leave, and if the code doesn't settle which credential and base URL the application uses, that run doesn't happen. If the user declines the spend, carry on with estimates. | Nothing billed |
| When a lever that costs money is about to be measured (fast mode, pre-warming, a longer cache duration, keep-alives, hedged requests, concurrent subagents, a larger model or a higher effort level) | The cost question above, if it is still unanswered, with today's cost per task and what the lever would add, from its fetched page. If the cost limit is already set, ask nothing more: say whether the lever fits, with its price. | No extra cost. Paid levers are not dropped: they are still described with their price, labeled "above your cost limit" (where the limit is this default and not one the user chose, the label says so) |
| At the end, with the numbers | Which result to apply | Nothing applied |
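
The expected cost of a billed run is token counts times prices times requests. A minimal sketch: `estimate_cost` is a hypothetical helper, the token counts are invented, and the prices are placeholders, not real rates; the real ones come from the fetched **Pricing** row.

```python
def estimate_cost(tasks, calls_per_task, runs, tokens_per_call, usd_per_million):
    """Hypothetical helper: return (requests, estimated dollars) for a timing run."""
    requests = tasks * calls_per_task * runs
    # Each kind of token has its own price, so price them separately.
    per_call = sum(n * usd_per_million[kind] for kind, n in tokens_per_call.items())
    return requests, requests * per_call / 1_000_000


tokens = {"input": 2_000, "cache_read": 10_000, "output": 500}  # invented averages
prices = {"input": 1.0, "cache_read": 0.1, "output": 5.0}       # placeholders only

# Three runs: the current setup twice (to see the noise) and the change once.
requests, usd = estimate_cost(50, 4, 3, tokens, prices)
print(f"{requests} requests, estimated ${usd:.2f}")  # 600 requests, estimated $3.30
```

This prices every run as if it used today's tokens and leaves out cache writes; add them as another kind, and price the changed run separately when the lever has its own rate.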

**State as an assumption and carry on; ask only if the code makes it doubtful:**

| What | Assume |
|---|---|
| Anything that looks owned or pinned (a prompt someone owns, a model pinned by contract) | Left as it is, and named with the first change you propose |
| The quality bar, when a change that can alter answers is about to be judged | The answer to the quality question; unanswered, its default: no worse than today, within the noise. Where a drop is allowed, the floor is a number the user gave, else the eval's passing score |
| The worst acceptable value of a second wait they watch (the first visible output, say, while the whole task is being shortened), when a candidate moves it the wrong way | No worse than today |
| How often to check in, when the work will run longer than one round | Until done |

**Fetching.** Fetch a lever's row in `shared/live-sources.md` before stating its availability, a parameter, a limit or a price, and the **Pricing** row before any dollar figure. Fetch the pages you need in one batch, alongside reading the code, not one at a time. A bare list of options states none of these, so it needs no fetch; a list of links checks only that each page loads. If a fetch fails, say so. Where the lever's entry names another file of this skill for those facts (`shared/prompt-caching.md`, say), use it and label its facts "cached, not verified". Otherwise state no figures: size the change as largest / medium / small. When the user is exploring, asks what's left, or wants a search, also scan for levers newer than this guide (`shared/latency-optimization/levers.md`, "Levers this file doesn't name").

## Find where the time goes

Three sources, cheapest first:

- **The application's own timing logs, unbilled**: per-call timestamps and `usage` objects, rolled up per task. If the repository shows none, say in one line that the user can share logs for real numbers, as an aside rather than a question, and don't wait for it; timing code you add goes in the eval's runner, or behind a flag where the app has no logging of its own. How to read them: `shared/latency-optimization/measuring.md`, "Reading a profile through the equation".
- **The code, unbilled too**, and the only source for the structural facts no log shows. Read the request-building code and the agent loop for what each call sends and whether it is cached, how many calls a task makes and what happens between them, what the model writes (thinking included), and what the user sees meanwhile. The left column of "Workload shape -> lever" is the checklist.
- **A timed baseline run, billed**, so it waits for a yes.
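
Rolling per-call logs up per task might look like this. It is a sketch under assumptions: the row fields (`task`, `sent`, `first_token`, `done`) are hypothetical, the timestamps are invented, and a task's calls are taken to run one after another. Time before the first request and after the last response isn't in such rows, so it is missed.

```python
from collections import defaultdict


def roll_up(rows):
    """Hypothetical roll-up: split each task's wall-clock time into the equation's terms."""
    by_task = defaultdict(list)
    for row in rows:
        by_task[row["task"]].append(row)

    profile = {}
    for task, calls in by_task.items():
        wall = max(c["done"] for c in calls) - min(c["sent"] for c in calls)
        first_tokens = sum(c["first_token"] - c["sent"] for c in calls)
        output = sum(c["done"] - c["first_token"] for c in calls)
        profile[task] = {
            "calls": len(calls),
            "wall": wall,
            "first tokens": first_tokens,
            "output": output,
            # Assumption: calls don't overlap, so the remainder is time outside the model.
            "everything else": wall - first_tokens - output,
        }
    return profile


log = [  # invented timestamps, in seconds
    {"task": "a", "sent": 0.0, "first_token": 1.0, "done": 4.0},
    {"task": "a", "sent": 11.0, "first_token": 12.0, "done": 14.0},
]
print(roll_up(log)["a"])
# {'calls': 2, 'wall': 14.0, 'first tokens': 2.0, 'output': 5.0, 'everything else': 7.0}
```

In this made-up task, half the wait falls between the two calls, so a faster model would miss the largest term.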

**Offer streaming where it fits.** If the code doesn't stream and someone watches the response arrive, offer streaming among the changes you propose, saying that it shortens the wait people feel more than the total time. Don't raise it for a caller nobody watches.

**Keep different kinds of traffic apart.** Where the code has more than one, such as an interactive path and a nightly job, profile, rank and report each separately: one blended number misleads. With one kind, say nothing about this.
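
A small example with invented durations shows how: the blended median below describes neither kind of traffic.

```python
from statistics import median

# Invented task times, in seconds, for two hypothetical kinds of traffic.
traffic = {
    "interactive": [2, 2, 3, 3, 4],
    "nightly": [40, 45, 50, 55, 60, 65],
}

per_kind = {kind: median(times) for kind, times in traffic.items()}
blended = median(t for times in traffic.values() for t in times)

print(per_kind)  # {'interactive': 3, 'nightly': 52.5}
print(blended)   # 40
```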

**Name the largest term of the equation, with the evidence.** An estimate must not look like a measurement: seconds come only from timing; otherwise size a change as largest / medium / small (`shared/latency-optimization/measuring.md`, "Sizing a change before measuring it").

**Where the complaint is slow outliers, first find out why the slow tasks are slow**: the typical wait and the slow tail respond to different levers (`shared/latency-optimization/measuring.md`, "Match the change to the percentile").

## Workload shape -> lever

Most levers won't earn a place on a given workload: a short list with reasons beats a complete one, and the user's own interest is reason enough to put a lever on it or leave one off. A paid lever that fits keeps its line, marked as costing more, with its price wherever prices are being stated (from the fetched **Pricing** row): hiding it is as wrong as pushing it. Each name in parentheses begins a heading in `shared/latency-optimization/levers.md`.

| Where the wait is | Reach for | Skip it or watch out when |
|---|---|---|
| A long prompt read again on every call | Prompt caching, static content first (Prompt caching); then trim or defer what the task doesn't use (Input tokens) | On a short prompt the gain in seconds can be too small to see, even where the cost saving is large; anything dynamic above the breakpoint reads cold |
| The first request after a quiet spell | Pre-warming, a longer cache duration, keep-alives (Prompt caching) | All three are billed; steady traffic or a short prefix gains nothing |
| Many model calls in one loop | Prefetch what the application already knows, return more per call, move steps to code, programmatic tool calling (Agent-loop efficiency) | A prefetch can delay the first visible output; bigger pages add input tokens |
| A long, growing conversation uploaded again on every call | Message threads, on top of caching (Message threads) | One-call tasks; code that rewrites history; a workload that needs context editing or compaction |
| Time between calls: slow tools | Run independent read-only calls concurrently, start them as they finish streaming, cache repeats, add timeouts (Agent-loop efficiency); for a custom tool that takes minutes, async tools (`shared/async-tools.md`) | Tools with side effects or an order (with async tools, read "Handle tool output safely" in that file); near-instant tools |
| Independent subtasks run one after another | Subagents side by side, each with its own model and effort (Agent-loop efficiency) | Each reads its own context, so cost can rise; requests sent together don't share a cache |
| Long visible output | An output shape, structured outputs, no commentary between tool calls (Output tokens); then faster output, which costs more (Fast mode) or changes the model (Model selection) | A shape can cut content the task needs; in an agent, shorter replies change what happens next |
| Thinking is most of the output | Lower effort, per message where turns differ (Effort); no thinking at all, as the steepest trade (Thinking off) | A direct capability trade; check both the typical wait and the slow tail |
| Silence before the first visible output | Streaming, the thinking display, a status line or a spoken holding phrase (What the user sees while waiting); no thinking up front (Thinking off) | They change how long the wait feels more than how long it is; a display setting can delay the first text |
| A model larger than the task needs | Model and effort, swept together on the eval (Model selection, Effort) | A faster model isn't automatically a faster task; moving is a migration |
| A few tasks far slower than the rest | Find out why first ("Find where the time goes"): limits and signals for long work, hedged requests for variance, retry settings, rate-limit headroom and compaction off the user's path for stalls (Limits, retries and hedges) | A stop that fires costs an answer; a hedge adds a second attempt's cost for each task that reaches the deadline |
| A job that must finish sooner | Independent tasks run concurrently, several items per request (Agent-loop efficiency) | Rate limits become the bound; packing changes what the model reads |
| Nobody is waiting | Not this workflow: `cost-optimize` and the **Batch Processing** row | |
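
The "slow tools" row, sketched with `asyncio`: independent read-only calls run together under a timeout, and a batch with any side effect keeps its order. `run_tools`, the tool table and the error shape are hypothetical, and it assumes the application knows which of its tools only read.

```python
import asyncio


async def run_tools(calls, tools, read_only, timeout_s=10.0):
    """Hypothetical runner: calls is a list of (name, kwargs); results keep that order."""

    async def guarded(name, kwargs):
        try:
            return await asyncio.wait_for(tools[name](**kwargs), timeout_s)
        except asyncio.TimeoutError:
            # Assumed error shape: report the timeout instead of stalling the loop.
            return {"error": f"{name} timed out after {timeout_s} s"}

    if all(name in read_only for name, _ in calls):
        # gather runs the calls concurrently and returns results in input order.
        return await asyncio.gather(*(guarded(n, kw) for n, kw in calls))

    # Any side effect: run in order, and don't cancel a write halfway through.
    return [await tools[name](**kwargs) for name, kwargs in calls]


async def lookup(key):  # stand-in for a slow read-only tool
    await asyncio.sleep(0.05)
    return key.upper()


batch = [("lookup", {"key": "a"}), ("lookup", {"key": "b"})]
print(asyncio.run(run_tools(batch, {"lookup": lookup}, {"lookup"})))  # ['A', 'B']
```

A timeout that fires changes what the model reads next, so this change still meets the eval before it is called a win.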

## Try one change

- **Read its entry and fetch its page** (ground rule 5).
- **Pick the cheapest route that can see it**: the whole eval for anything that changes what the model sees or writes across a task; one request shape, with the probe, for caching, a shorter prompt or a per-call setting; the logs for changes that act on the shape of traffic; a count on recorded runs for a limit (`shared/latency-optimization/measuring.md`, "The cheapest route that can see a change"). A timing says nothing about quality, so a change timed on one request still meets the eval before it is called a win.
- **Run the current setup and the changed one in the same run**, on the same tasks, interleaved, from a client that sees what production sees, with the cache warm (`shared/latency-optimization/measuring.md`, "Comparing two versions").
- **Enough repeats to see the noise.** On the eval, run the current setup twice: the gap between its two runs is the noise. A difference inside it is "can't tell", which isn't "no change". Where the budget can't hold that on the whole eval, use a slice of it, and call the result a direction, not a number.
- **Report before and after, as ground rule 6 says**, with how many tasks and runs stand behind them. One run is only indicative; say so.
- **Several changes:** each alone against the current setup, then the ones that helped together, since effects don't simply add. If many levers compete, or model and effort are in play, offer `shared/latency-optimization/search.md`.
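
The interleaving and the noise check can be sketched together. Assumptions: `time_task(setup, task)` is a hypothetical function that runs one task and returns its seconds, the cache is already warm, and the median is the wait being judged (swap in the user's percentile otherwise).

```python
import random
from statistics import median


def interleave(tasks, time_task, seed=0):
    """Time the current setup twice and the change once on every task, in shuffled order."""
    rng = random.Random(seed)
    arms = {"current_1": "current", "current_2": "current", "changed": "changed"}
    seconds = {arm: [] for arm in arms}
    for task in tasks:
        order = list(arms)
        rng.shuffle(order)  # no arm always runs first
        for arm in order:
            seconds[arm].append(time_task(arms[arm], task))  # hypothetical timer
    return seconds


def verdict(current_1, current_2, changed):
    """Compare the change with the current setup, using the gap between its two runs as noise."""
    noise = abs(median(current_1) - median(current_2))
    delta = median(changed) - median(current_1 + current_2)
    if abs(delta) <= noise:
        return "can't tell"
    return "faster" if delta < 0 else "slower"


# Invented seconds: the two current runs differ by 1 s at the median.
print(verdict([10, 11, 12], [11, 12, 13], [8, 9, 10]))    # faster
print(verdict([10, 11, 12], [11, 12, 13], [10, 11, 12]))  # can't tell
```

"Faster" here is a timing result only; it becomes a win once the eval shows quality held (ground rule 1).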

## What to hand back

Match the form to the request: a paragraph for a question, links for links, a short before-and-after for one change, a report file for anything with tables.

**Whenever a lever that costs money was measured, lead with two results side by side**: the best at no more than today's cost, and the best within the user's cost limit. The first shows what the changes give with no money added; the gap between the two is what the extra dollars buy. Each shows seconds, quality, cost per task and how many runs stand behind it. Under each, show what every kept change contributes: where each change was measured alone, its own measured ratio, labeled so; after a search, how the result moves when that change alone is removed. No billed run is made just to fill in the report. Where one configuration is both, say so; where a target was given, say whether each result meets it. Recommend one and say what would change the choice; the user decides.
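
Picking the two results is the same filter applied with two cost ceilings. A minimal sketch: `Result` and `best_within` are hypothetical, the configurations and numbers are invented, and today's setup is kept in the list so there is always something to report.

```python
from dataclasses import dataclass


@dataclass
class Result:  # hypothetical record of one measured configuration
    name: str
    seconds: float
    cost: float         # dollars per task
    quality_held: bool  # from the eval


def best_within(results, max_cost=None):
    """Fastest result whose quality held and whose cost fits; None means no limit."""
    fits = [r for r in results
            if r.quality_held and (max_cost is None or r.cost <= max_cost)]
    return min(fits, key=lambda r: r.seconds, default=None)


measured = [  # invented numbers
    Result("today", 30.0, 0.040, True),
    Result("shorter output", 22.0, 0.034, True),
    Result("shorter output + paid lever", 15.0, 0.065, True),
    Result("smaller model", 12.0, 0.020, False),
]
today_cost = measured[0].cost
print(best_within(measured, today_cost).name)      # shorter output
print(best_within(measured, 2 * today_cost).name)  # shorter output + paid lever
```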

**Report skeleton** (section order - keep the rest flexible):

- **Today's speed** - from logs, or "not measured yet"; a timed run measures it beside each change
- **Results**
- **What was assumed** - scope, the wait and percentile, quality bar, cost limit, platform, where and when the baseline was measured, pages opened and when
- **Where the time goes**
- **What was tried** - the options looked at, and what happened with each
- **What's left, and the next step**

**Changes come as one diff per change**, so each change's effect can be told apart, each tagged *measured* (timed, and checked on the eval) / *proposed* / *quality not checked* (timed at most), and committed only on the user's word.

## Failure modes to avoid

These are the ways latency work tends to go wrong. You have latitude in how you run the process above; you do not have latitude to fall into these.

- **Interrogating.** Asking what the request or the code already answers, asking everything up front, or packing several decisions into one numbered item.
- **Offering a default, then waiting for an answer.** If a default is good enough to offer, act on it: no reading, fetching or profiling waits on a reply. Only a spend waits.
- **Running the whole procedure at someone who asked one question or brought one idea**, or steering them off it. Answer the question; try their idea first, and if the time is somewhere it can't reach, show that with a number.
- **Narrating the machinery.** Step names, file names, or this guide's working words in the chat.
- **Calling a change free or safe.** "Adds no cost" is about dollars, not about answers (ground rule 1). Say "least likely to change the answers", and what would check it.
- **Leading with the paid lever.** A faster, dearer configuration reported without the no-extra-cost result beside it hides what the other changes did.
- **Hiding what wasn't tried**, or padding the list with what doesn't matter. Report the handful of things that bear on the decision, and say what is untested.

## Sources and live references

Each lever's page is the `shared/live-sources.md` row named in its entry in `shared/latency-optimization/levers.md`.

The published cookbook: [Latency optimization on the Claude API](https://platform.claude.com/cookbook/latency-optimization-latency-optimization).
