# The Measured Search - Many Changes Weighed on an Eval

> **The measured search for `shared/latency-optimization.md`.** It assumes three things: the project has an eval that covers this workload, the user wants many changes weighed against each other, and they have approved a budget or are about to ("Agree the plan"). Without all three, go back to the guide's "Try one change". The guide's ground rules and its "Talking to the user" note apply here unchanged.

---

## The search in brief

A full cross of every lever with every other is unaffordable on any real eval, so the search goes in stages. Per workload, in this order:

1. Agree the plan: the levers in, the levers out and why, the budget, the cost limit.
2. Run the baseline, write down the five decision rules, and price the plan with the final re-run held back.
3. Measure caching, then sweep model x effort x thinking together: each combination of the three is a **configuration**.
4. Measure every other change once, then try **combinations** of them (sets switched on together) on the best configurations.
5. Choose two results: the best at no more than today's cost, and the best within the cost limit.
6. Remove each kept change once, which gives each change's share.
7. Re-run both results in a fresh pass. Those are the numbers reported, and the user decides.

A **pass** (a "run" in the guide's other files) runs a set of configurations over the same tasks, interleaved, and always includes the baseline (the current setup). A **full pass** covers the whole eval, less any tasks set aside. Every pass follows `shared/latency-optimization/measuring.md`, "Comparing two versions".
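
A minimal sketch of how a pass could be scheduled, so that every configuration sees each task at about the same time as the baseline does. The function names are hypothetical, and shuffling the order per task is an assumption; `measuring.md` has the last word on how to interleave.

```python
import random


def build_pass(configs, baseline, tasks, seed=0):
    """Return (task, configuration) pairs for one interleaved pass (hypothetical helper)."""
    # The baseline is always in the pass, and only once.
    members = [baseline] + [c for c in configs if c != baseline]
    rng = random.Random(seed)
    schedule = []
    for task in tasks:
        order = members[:]
        rng.shuffle(order)  # assumption: a fresh random order for each task
        schedule.extend((task, config) for config in order)
    return schedule


def full_pass_tasks(eval_tasks, set_aside):
    """The whole eval, less any tasks set aside for the final re-run."""
    held = set(set_aside)
    return [task for task in eval_tasks if task not in held]
```

Looping over tasks on the outside keeps a slow stretch on the API from landing on one configuration alone.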

## Agree the plan

**A user who named a budget and said not to wait has agreed the plan: write it at the top of the report and start.** Otherwise show it in about a screenful: what will run, in what order, how long, the price as a range, and what they will have at the end.

**What is in:** every lever that fits this workload's shape (`shared/latency-optimization.md`, "Workload shape -> lever"), anything the user named, and anything newer than this guide (`shared/latency-optimization/levers.md`, "Levers this file doesn't name").

**What is out**, a line each, with the reason beside the lever. Confirm "not available" on the lever's fetched page, never on the cached `shared/platform-availability.md` alone, since a skip is the one decision the eval never gets to correct.

**Two decisions go with the plan**, in one `AskUserQuestion` call, unless the request or an earlier answer has settled them:

- **The budget for measuring**, in dollars and time: the whole plan, or a smaller one with what it leaves out.
- **The cost limit per task**, because the plan puts paid levers on the table; the cost question is in `shared/latency-optimization.md`, "What to ask, and when". A budget for measuring is not a cost limit per task.
  - Unless the user named a limit or said speed at any price, paid levers are priced and described ("not tried: above your cost limit"), not measured. The exception is a pairing that could stay within the limit (see "What \"no extra cost\" means" in that file).
  - A larger model or a higher effort level counts as paid too, but its cost per task is known only once it has run, so the sweep gives it the quick first pass and judges it on the cost measured there.

**Go back to the user only if the plan outgrows what was approved**, and bring what fits and what would be left out. With nobody there, cut to fit and say so in the report.

## Write the rules down first

Write the decision rules and the plan in the report file before the first comparison, and each stage's results before reading the next stage's, so that no rule is chosen after seeing its result. A rule changed later carries its reason beside it.

**The baseline run comes first and carries no candidate**: the current setup alone, run twice side by side over the same tasks. The gap between the two is the noise, in seconds and in quality, so the rules are written with their numbers filled in. It also feeds the prices and the eval check, which comes before every search (`shared/latency-optimization/measuring.md`, "Checking the eval first").
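
One way to turn the two baseline runs into noise figures, as a sketch. It assumes each run is a list of per-task records with hypothetical keys `seconds`, `quality` and `cost`, and it uses a nearest-rank percentile, which is a choice made here for brevity. Cost is included because the cost rule reads a cost per task against the noise.

```python
import math
from statistics import mean


def percentile(values, p):
    """Nearest-rank percentile for p in (0, 100] (assumed definition)."""
    ordered = sorted(values)
    rank = max(1, math.ceil(p * len(ordered) / 100))
    return ordered[rank - 1]


def noise(run_a, run_b, p):
    """Gap between two runs of the same setup over the same tasks."""
    def column(run, key):
        return [task[key] for task in run]

    return {
        # Seconds are compared at the chosen percentile.
        "seconds": abs(percentile(column(run_a, "seconds"), p)
                       - percentile(column(run_b, "seconds"), p)),
        # Quality and cost are compared as means over tasks (assumption).
        "quality": abs(mean(column(run_a, "quality")) - mean(column(run_b, "quality"))),
        "cost": abs(mean(column(run_a, "cost")) - mean(column(run_b, "cost"))),
    }
```

Two runs give a single gap per measure, so treat each figure as a rough size.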

1. **The wait and the percentile**, with any limit on a second wait the user watches, held to the same test as the quality bar. Where there is a target, what "meets the target" means: for example, the point estimate is under it in every pass.
2. **What clears the quality bar, with its number.** The bar is the one the user chose or the default (`shared/latency-optimization.md`, "What to ask, and when"); it decides what is kept, never what is tested. The test: for example, the lower end of the interval over tasks is at or above the bar. **It cuts both ways**: a point estimate within the noise of the bar gets another pass before it is called either way, and one still inside the noise after that is reported as undecided.
3. **The cost limit per task**, applied to whole configurations. A cost per task within the noise of the limit counts as within it; "no more than today's cost" is read the same way.
4. **What counts as a difference in seconds**: the test chosen under `shared/latency-optimization/measuring.md`, "Comparing two versions". For the quick first pass, also its subset of tasks and the margin under the quality bar that drops a configuration: for example, the quality noise plus a few points.
5. **How a tie is settled.** Configurations that rule 4's test can't separate are tied; choose by higher quality, then lower cost, then fewer changes from the baseline.

Settle these along with the rules:

- **Tasks set aside for the final re-run**, only if both sets keep enough tasks for the chosen percentile (`shared/latency-optimization/measuring.md`, "Percentiles and how many tasks they need"). Otherwise the final re-run is a fresh pass over the same tasks, and the report says so.
- **Total concurrency**, fixed for the whole search. Where concurrency or items per request is the lever, time the whole job at production's concurrency instead.
- **A baseline that fails the bar.** The first job is then to find a configuration that clears it, which serves as the baseline from that point on.
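
Rules 2, 3 and 5 can be written down as code as well as prose, which makes them harder to bend after a result comes in. A minimal sketch, assuming rule 2's example test (the lower end of the interval at or above the bar); the class, field and function names are hypothetical.

```python
from dataclasses import dataclass


@dataclass(frozen=True)  # frozen: a changed rule means a new object, with its reason logged
class Rules:
    quality_bar: float
    quality_noise: float
    cost_limit: float
    cost_noise: float


def quality_verdict(rules, point, lower, extra_pass_done):
    """Rule 2: a point estimate within the noise of the bar is not called either way."""
    if abs(point - rules.quality_bar) <= rules.quality_noise:
        return "undecided" if extra_pass_done else "another pass"
    # Assumed test: the lower end of the interval over tasks must reach the bar.
    return "clears" if lower >= rules.quality_bar else "fails"


def within_cost(rules, cost_per_task):
    """Rule 3: a cost within the noise of the limit counts as within it."""
    return cost_per_task <= rules.cost_limit + rules.cost_noise


def break_tie(tied):
    """Rule 5: higher quality, then lower cost, then fewer changes from the baseline."""
    return min(tied, key=lambda c: (-c["quality"], c["cost"], c["changes"]))
```

The noise check comes first in `quality_verdict`, so a result just above the bar and one just below it are treated alike.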

## Price it, and hold back the final re-run

Fetch the **Models Overview** row and the **Pricing** row first. Before anything has run, price from the token counts in the logs or the code, and say the range is an estimate. After the baseline run, price the baseline from its measured cost per request. Price each other configuration from an acceptance check: about twenty requests spread over the task types, read only for whether the API accepts them, their tokens and their seconds. Say which limit binds, dollars or minutes, and re-price from what each stage actually cost.
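
A sketch of pricing one configuration's stage from those twenty or so requests. The range (mean plus or minus two standard errors) and the assumption that minutes scale inversely with concurrency are choices made here, and the function names are hypothetical.

```python
from math import sqrt
from statistics import mean, stdev


def price_stage(costs, seconds, requests, concurrency):
    """Return (low dollars, high dollars, minutes) for `requests` more requests."""
    # Assumed range: two standard errors either side of the mean cost per request.
    margin = 2 * stdev(costs) / sqrt(len(costs))
    low = max(0.0, mean(costs) - margin) * requests
    high = (mean(costs) + margin) * requests
    # Assumption: the fixed concurrency is fully used and nothing is rate limited.
    minutes = mean(seconds) * requests / concurrency / 60
    return low, high, minutes


def binding_limit(high, minutes, budget_dollars, budget_minutes):
    """The limit that binds is the one the stage uses the larger share of."""
    return "dollars" if high / budget_dollars >= minutes / budget_minutes else "minutes"
```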

**Hold back enough for the final re-run, and cut the plan before cutting that.** What is held back covers the re-run's one fresh full pass, plus two rounds of "Remove each kept change once".

**If what remains can't hold the whole plan, spend it in this order and stop where it runs out**:

1. the single-request, log and count routes, caching first;
2. the quick first pass over the model configurations;
3. the first full pass of those still in;
4. their later passes;
5. the changes measured alone on the eval, by expected saving;
6. the combinations.
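
The hold-back and the spending order can be sketched together. The stage labels, the function name and the idea of one price per stage are assumptions for illustration; in practice a stage may be partly funded.

```python
# Hypothetical labels for the stages, in spending order.
ORDER = [
    "cheap routes",
    "quick first pass",
    "first full pass",
    "later passes",
    "changes alone",
    "combinations",
]


def plan_spend(budget, final_pass, removal_round, prices):
    """Return (funded stages, stages left out), or None if the re-run is out of reach."""
    # One fresh full pass plus two rounds of removals come off the top.
    remaining = budget - (final_pass + 2 * removal_round)
    if remaining < 0:
        return None
    funded, left_out = [], []
    for stage in ORDER:
        # Once one stage doesn't fit, every later stage is left out too.
        if left_out or prices[stage] > remaining:
            left_out.append(stage)
        else:
            funded.append(stage)
            remaining -= prices[stage]
    return funded, left_out
```

A cheap late stage is not funded ahead of an unaffordable earlier one.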

**Fitting a small budget.** Start with whatever makes later runs cheaper (caching, where input tokens dominate the cost of a run). To save more, shrink the slice of tasks; the side-by-side baseline is never dropped. When the budget can't reach a final re-run, say so at the start and report directions with rough sizes: which are solid, which are hints, and what it would cost to settle each.

## Model, effort and thinking together

**Settle caching first**: time one representative request shape, cold against cached, repeatedly. Once kept, caching joins the baseline. It still has to meet the eval: where this search turned it on, the first pass carries one extra baseline without it.
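
A minimal sketch of the cold-against-cached timing. `send` is a hypothetical callable that makes the project's request with the given prefix and returns when the chosen wait ends. It assumes the cache matches on an exact prefix and that `prefix` is the first cached content in the request, so a unique string in front forces a miss.

```python
import statistics
import time
import uuid


def time_call(send, prefix, clock):
    """Seconds for one call to the hypothetical `send`."""
    start = clock()
    send(prefix)
    return clock() - start


def cold_vs_cached(send, prefix, repeats=10, clock=time.perf_counter):
    """Return (median cold seconds, median cached seconds)."""
    send(prefix)  # untimed warm-up, so the first cached call can hit
    cold, cached = [], []
    for _ in range(repeats):
        # Assumption: a unique leading string makes the prefix new to the cache.
        cold.append(time_call(send, f"[{uuid.uuid4().hex}]\n{prefix}", clock))
        cached.append(time_call(send, prefix, clock))
    return statistics.median(cold), statistics.median(cached)
```

Alternating the two kinds of call spreads any drift in API speed over both. Check the response's usage fields to confirm that the calls counted as cached did read from the cache.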

Model, effort and thinking are one space: a larger model at lower effort can beat a smaller one at higher effort on both seconds and quality, or the reverse.

1. **Lay out the configurations.** Every model in the fetched lineup's current generation that the account can call (older models only if the project runs one now or the user asks) x every effort level that model accepts x the thinking settings it accepts (on, off, up-front thinking off). Read these from the **Models Overview** row, the **Effort Parameter** row and the **Thinking** row, for models above the current one as well as below it. Where the task runs subagents, their model and effort are a separate axis, searched the same way, and the cost limit applies to the whole configuration. Every other lever stays at its baseline setting.
2. **Fast mode is a fourth axis where the cost limit admits it, where the user asked what it buys, or where it is paired with savings that could keep total cost per task within the limit, such as a smaller model.** Where no such pairing is promising, the options table lists it as "not tried: above your cost limit", with its price from the **Fast Mode** row.
3. **Run a quick first pass on rule 4's subset**: stratified, large enough for the chosen percentile, with the hardest tasks kept. If the pass can't hold every configuration, put off those with the highest cost and seconds per task as measured, never as judged from list price. Keep each model's default-settings configuration in, so that no model is left out whole.
4. **Drop only clear losers**: under the bar by more than rule 4's margin, or slower than another by more than the noise with no better quality and no lower cost. One that measures above the cost limit by more than the noise is marked "above your cost limit" and gets no full pass.
5. **Give the rest the full eval**, then carry forward the best configuration within the cost limit, the best at no more than today's cost where that is a different one, and every configuration tied with either.
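
Steps 1 and 4 can be sketched as follows. The model names and accepted settings are placeholders, not a real lineup, and the sketch lists thinking settings per effort level, since a model can reject a thinking setting at some effort levels; the fetched rows say which. All names are hypothetical.

```python
from dataclasses import dataclass


def lay_out(lineup):
    """Step 1: each model x the effort levels and thinking settings it accepts."""
    return [
        (model, effort, thinking)
        for model, accepts in lineup.items()
        # Each effort level carries the thinking settings the model accepts at that level.
        for effort, settings in accepts.items()
        for thinking in settings
    ]


@dataclass(frozen=True)
class Measured:
    name: str
    seconds: float
    quality: float
    cost: float


def triage(results, bar, margin, limit, seconds_noise, cost_noise):
    """Step 4: drop only clear losers after the quick first pass."""
    verdicts = {}
    for r in results:
        # Slower than another by more than the noise, no better quality, no lower cost.
        beaten = any(
            r.seconds - other.seconds > seconds_noise
            and r.quality <= other.quality
            and r.cost >= other.cost
            for other in results
            if other is not r
        )
        if r.quality < bar - margin:
            verdicts[r.name] = "dropped: under the bar"
        elif beaten:
            verdicts[r.name] = "dropped: slower, no better, no cheaper"
        elif r.cost > limit + cost_noise:
            verdicts[r.name] = "above your cost limit"
        else:
            verdicts[r.name] = "full eval"
    return verdicts


# Placeholder lineup, not real model names or settings.
lineup = {
    "model-a": {"low": ["on", "off"], "high": ["on"]},
    "model-b": {"low": ["off"]},
}
configs = lay_out(lineup)  # 2 + 1 + 1 = 4 configurations
```

A slower configuration survives triage if it is either better or cheaper, since it may still win one of the two results.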

## Every other change once

Every other lever in the plan gets one measurement, in the profile's order, against the baseline and not against the changes kept so far, so that the order doesn't decide the verdicts. Use the cheapest route that can see it (`shared/latency-optimization/measuring.md`, "The cheapest route that can see a change"). A change timed on one request or sized from logs has shown seconds only, and still meets the eval once, in a combination or in "Remove each kept change once". Give each a status and a one-line reason:

- **kept**: it did its job on this workload. For most changes that is a shorter wait on the chosen metric; for a limit, it is that quality held, reported with how many tasks the limit ended and the new worst case. Note whether it costs quality or money: a change that does is a trade.
- **can't tell**: quality within the noise of the bar, or seconds within the noise. It stays in play where the point estimate is favorable.
- **dropped**: it fails the bar or the limit on the second wait by more than the noise, or it made what it targets measurably worse.
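
For a change meant to shorten the wait (not a limit), the three statuses might be assigned like this. The names are hypothetical, one noise figure is assumed to serve both waits, and "favorable" is read here as faster and at or above the bar.

```python
def status(seconds_change, quality, bar, seconds_noise, quality_noise, second_wait_over=0.0):
    """seconds_change is the change minus the baseline, so negative means faster."""
    if quality < bar - quality_noise:
        return "dropped"  # fails the bar by more than the noise
    if second_wait_over > seconds_noise:
        return "dropped"  # over the limit on the second wait (same noise assumed)
    if seconds_change > seconds_noise:
        return "dropped"  # made its target measurably worse
    if abs(quality - bar) <= quality_noise or abs(seconds_change) <= seconds_noise:
        return "can't tell"
    return "kept"


def still_in_play(seconds_change, quality, bar):
    """Assumed reading of a favorable point estimate for a "can't tell"."""
    return seconds_change < 0 and quality >= bar
```

The "dropped" tests run first, so a clear failure on one measure is not hidden by a result inside the noise on another.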

## Combinations on the best configurations

A change measured on one model is only an estimate on another, so:

- **The combinations**: every change off; every kept change that isn't a trade on; and that set plus, in turn, each trade and each "can't tell" still in play. Changes sized from the logs aren't crossed.
- **Changes that can't run together** go in alternative combinations, never in one.
  - What a message thread excludes: `shared/latency-optimization/levers.md`, "Message threads - stop re-sending the conversation".
- **Each runs on each configuration carried forward**, with the results in one table. Per-message effort is reset to each configuration's own accepted levels.
- **When the budget can't hold them all**, cut changes first, keeping those with the largest measured effects and any that moved the second wait; then configurations, keeping the best for each of the two results.
- **A combination counts on a configuration only once that exact pairing has been measured.**
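
A sketch of building the list of combinations. It assumes conflicts come as pairs, and it resolves them by keeping the largest conflict-free subsets, which is one reading of "alternative combinations". The function and change names are hypothetical.

```python
def alternatives(changes, conflicts):
    """Largest subsets of `changes` (a frozenset) that hold no conflicting pair."""
    for a, b in conflicts:
        if a in changes and b in changes:
            found = (alternatives(changes - {a}, conflicts)
                     | alternatives(changes - {b}, conflicts))
            # Keep only subsets that no other subset strictly contains.
            return {s for s in found if not any(s < t for t in found)}
    return {changes}


def combinations(kept_free, extras, conflicts):
    """All off; the kept non-trades; that set plus each extra in turn."""
    base = frozenset(kept_free)
    combos = {frozenset()} | alternatives(base, conflicts)
    for extra in extras:  # each trade and each "can't tell" still in play
        combos |= alternatives(base | {extra}, conflicts)
    return sorted(combos, key=lambda s: (len(s), sorted(s)))


# Placeholder changes: "c" is a trade that can't run together with "b".
plan = combinations({"a", "b"}, ["c"], [("b", "c")])
```

Here `plan` holds three sets: every change off, `a` with `b`, and `a` with `c`. The list grows by about one entry per extra, far slower than a full cross would.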

## Choose: two results

**Eligible**: a configuration, with the combination it carries, that clears the bar by rule 2, holds any limit on the second wait, and sits within the cost limit.

**Two results, side by side.** Take the fastest eligible configuration on the chosen wait twice: among those that cost no more per task than the baseline, and among all that are eligible. The first shows what the changes give with no money added, and the gap between the two is what the extra dollars buy. Where one configuration is both, as it is whenever the cost limit is no higher than today's cost, say so. Rule 5 settles ties, and each result lists its tied set. Where a target was given, say whether each result meets it.
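
The choice of the two results, as a minimal sketch. It stands in for rule 4's test with a plain threshold on seconds, assumes the baseline is among the eligible entries (so the no-extra-cost group is never empty), and uses hypothetical names.

```python
from dataclasses import dataclass


@dataclass(frozen=True)
class Entry:
    name: str
    seconds: float
    quality: float
    cost: float
    changes: int  # number of changes from the baseline


def fastest(candidates, seconds_noise):
    """Return (pick, tied set): the fastest and its ties, settled by rule 5."""
    best = min(c.seconds for c in candidates)
    # Assumption: a simple threshold stands in for rule 4's test.
    tied = [c for c in candidates if c.seconds - best <= seconds_noise]
    pick = min(tied, key=lambda c: (-c.quality, c.cost, c.changes))
    return pick, tied


def two_results(eligible, baseline_cost, cost_noise, seconds_noise):
    """Fastest at no more than today's cost, and fastest among all eligible."""
    free = [c for c in eligible if c.cost <= baseline_cost + cost_noise]
    return fastest(free, seconds_noise), fastest(eligible, seconds_noise)
```

The pick need not have the lowest point estimate: among tied entries, rule 5 decides.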

**Recommend one, and say what would change the choice.** The user decides, and may choose another configuration.

## Remove each kept change once

In the same passes as each result, remove each kept change once, caching included. A sweep setting the result changed (model, effort, thinking, fast mode) counts as a kept change: set it back to the baseline's. **A kept change's share is how the result's seconds, quality and cost per task move when it alone is removed.** Changes interact, so the shares needn't add up to the whole gain. A kept change whose removal changes nothing measurable on what it targets comes out, since fewer changes is better.
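
A sketch of the removal step, with a made-up timing function to show why shares needn't add up. The setting names and all the numbers are invented for illustration. `off` holds each setting's value before the search, so caching is removed even after it has joined the baseline.

```python
def removal_variants(result, off):
    """One variant per kept change, with only that setting put back."""
    return {key: {**result, key: off[key]} for key in result if result[key] != off[key]}


def shares(result, off, measure):
    """How the measure moves when each kept change alone is removed."""
    with_all = measure(result)
    return {key: measure(variant) - with_all
            for key, variant in removal_variants(result, off).items()}


def toy_seconds(settings):
    """Made-up timings: each change halves an 8-second wait."""
    return 8.0 * (0.5 if settings["caching"] else 1) * (0.5 if settings["short_output"] else 1)


off = {"model": "model-a", "caching": False, "short_output": False}
result = {"model": "model-a", "caching": True, "short_output": True}
each = shares(result, off, toy_seconds)        # 2.0 seconds for each of the two changes
gain = toy_seconds(off) - toy_seconds(result)  # 6.0 seconds in all
```

In this toy case the shares sum to 4 seconds against a whole gain of 6, because each change is measured with the other still on.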

In those passes, also add once each change left out of the combinations and each one that hasn't yet met the eval. An addition that helps goes in, and the check repeats once on the new result.

## Final re-run, then hand over

Re-run each result, up to two of its ties and the baseline in a fresh full pass, on the tasks set aside where there are any, and report those numbers.

**Each result and the baseline need three full passes, the final re-run included.** A pass under "Remove each kept change once" counts for every configuration it runs. Other configurations can stay at one pass, marked indicative; a result short of three passes is reported as provisional.

**If a result fails the bar or the limit on the second wait in the final re-run**, take the next in the tied set, or else the next eligible configuration, and re-run that one.
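
The pass-count labels and the fallback order can be sketched briefly. `holds` is a hypothetical callable that re-runs a configuration and reports whether it clears the bar and the limit on the second wait.

```python
def pass_label(full_passes, is_result):
    """How a configuration's numbers are marked in the report."""
    if full_passes >= 3:
        return None  # neither provisional nor indicative
    return "provisional" if is_result else "indicative"


def confirm(pick, tied, ranked_eligible, holds):
    """Try the pick, then its ties, then the remaining eligible configurations."""
    tried = []
    for config in [pick, *tied, *ranked_eligible]:
        if config in tried:
            continue  # skip one already re-run
        tried.append(config)
        if holds(config):
            return config, tried
    return None, tried
```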

**Hand over** the two results, their ties and the baseline, side by side: seconds at the chosen percentile, the second wait if there is one, quality, cost per task and the number of full passes. Under each result, list every kept change's share. Where the search ended before a change was removed, give that change's own measured ratio instead, labeled so; nothing more is billed just to fill in the report.

During the search, settings stay in the test runner or behind a flag. The chosen result's changes then follow the guide's ground rule 4: uncommitted edits, one change at a time, or a patch file each where the user is away, committed only on the user's word. Offer to commit the report and the timing code, with "don't commit" as an option. After cutover, check the production timing logs at the chosen percentile.

## When it ends

- **The plan is done**: every lever in it has a measurement, and the sweep and the combinations have run.
- **The target is met.** With the user there, say so and ask whether to go on, with "stop here" recommended. Unattended, stop searching.
- **The budget or the time is down to what was held back.**
- **The user says stop.** Nothing more is billed: report what stands.

In the first three cases the closing stages still run, from "Choose: two results" to the final re-run. However it ends, the report lists the levers not tried, the configurations not run and the combinations not crossed, each with its expected size and the cost to test it. When the baseline is both results, the finding is "no changes recommended".

## The options table and the longer report

**The options table** has one row per lever looked at: `Option | What it moves | Status | Result: seconds, quality, cost | Note`.

- **Status** is one of four: kept / dropped / can't tell / not tried. "Not tried" carries its reason: doesn't apply here, not available, already in the baseline, not asked for, small expected gain, above your cost limit (with the price; where the limit is the default and not one the user named, say that no extra cost was agreed), out of budget, needs an eval.
- **Result** is the ratio to the same pass's baseline with its interval, then quality and cost per task. **Note** says which route measured it, and what a trade gives up.
- **The guide's tags on diffs follow from the status**: kept, dropped and can't tell are *measured* once the change has met the eval and *quality not checked* until then; not tried is *proposed*.
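
A small sketch of producing a row and a diff tag from these conventions. The function names and the exact formatting of the result cell are assumptions; the column order and the tag mapping follow the text above.

```python
STATUSES = {"kept", "dropped", "can't tell", "not tried"}


def diff_tag(status, met_eval):
    """The tag on a diff follows from the status and whether the eval has seen it."""
    if status == "not tried":
        return "proposed"
    return "measured" if met_eval else "quality not checked"


def option_row(option, moves, status, result=None, note="", reason=None):
    """One markdown row; `result` is (ratio, low, high, quality, cost per task)."""
    if status not in STATUSES:
        raise ValueError(f"unknown status: {status}")
    if status == "not tried":
        if not reason:
            raise ValueError('"not tried" must carry its reason')
        return f"| {option} | {moves} | not tried: {reason} | | {note} |"
    ratio, low, high, quality, cost = result
    # Assumed format: ratio to the same pass's baseline, interval, quality, cost.
    cell = f"{ratio:.2f}x [{low:.2f}, {high:.2f}], {quality}, ${cost:.3f}"
    return f"| {option} | {moves} | {status} | {cell} | {note} |"
```

Raising on a missing reason keeps an unexplained skip out of the report.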

**The report** follows the skeleton in `shared/latency-optimization.md`, "What to hand back", with a plot or table of every configuration under its results and the options table as what was tried. It adds two sections: **the rules written beforehand**, with the budget approved and what was spent; and **combinations by configurations**, with what the first pass dropped, on what number, and what was left out.
