# Live Documentation Sources

This file lists the URLs of the current docs on platform.claude.com and of the SDK repositories.

## How to fetch

- Prefer the Claude Platform docs MCP server. If its `search_docs` and `get_doc` tools are available in this session, use them; it also has `get_navigation` and `get_api_endpoint`. A tool belongs to this server only if the server's name contains `claude-platform`. In Claude Code the full tool name starts with `mcp__` followed by that server name, such as `mcp__claude-platform-docs__search_docs`. A `search_docs` tool from any other server does not count.
- If the docs MCP server's tools are not available, or a call to one of them fails, use a web fetch tool or `curl` (docs URLs ending in `.md` return Markdown). Try the fetch rather than assuming it's blocked.
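
The tool-name rule can be sketched as a small check. It assumes Claude Code names follow the pattern `mcp__<server>__<tool>`, which is inferred from the one example name above; `is_docs_server_tool` is a hypothetical helper, not part of any SDK.

```python
# The four tools listed for the Claude Platform docs MCP server.
DOCS_TOOLS = {"search_docs", "get_doc", "get_navigation", "get_api_endpoint"}


def is_docs_server_tool(full_name: str) -> bool:
    """Hypothetical helper: True if full_name is one of the docs server's tools."""
    prefix = "mcp__"
    if not full_name.startswith(prefix):
        return False
    # Assumption: the last "__" separates the server name from the tool name.
    server, sep, tool = full_name[len(prefix):].rpartition("__")
    return bool(sep) and "claude-platform" in server and tool in DOCS_TOOLS
```

The check looks for `claude-platform` in the server part only, so a `search_docs` tool from another server is rejected.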

## Claude API Documentation URLs

### Models & Pricing

| Topic | URL | What to look for |
| --- | --- | --- |
| Models Overview | `https://platform.claude.com/docs/en/about-claude/models/overview.md` | "Extract current model IDs, context windows, pricing, and comparative latency for all Claude models" |
| Migration Guide | `https://platform.claude.com/docs/en/about-claude/models/migration-guide.md` | "List the per-model migration guides, so the one for the target model can be fetched next" |
| What's New in Claude Fable 5.2 | `https://platform.claude.com/docs/en/models/fable-5-2/whats-new-fable-5-2.md` | "Extract capabilities, API changes, and availability for Claude Fable 5.2 and Claude Mythos 5.2" |
| Prompting Claude Fable 5.2 | `https://platform.claude.com/docs/en/build-with-claude/prompt-engineering/prompting-claude-fable-5-2.md` | "Extract prompt text and advice on effort, early stopping, approvals, code ownership, progress updates, subagents, built-up caution, instructions and harnesses written for earlier models, reports and refusals, and the order to apply that advice, for Claude Fable 5.2 and Claude Mythos 5.2" |
| Introducing Claude Fable 5 | `https://platform.claude.com/docs/en/about-claude/models/introducing-claude-fable-5.md` | "Extract capabilities, API changes, and availability stages for Claude Fable 5 and Claude Mythos 5" |
| Pricing | `https://platform.claude.com/docs/en/about-claude/pricing.md` | "Extract current pricing per million tokens for input and output" |
| Cost Optimization | `https://platform.claude.com/docs/en/about-claude/models/optimizing-for-cost-and-intelligence.md` | "Extract measured cost levers, cache and batch savings, effort and model cost-per-task comparisons, budget controls, multi-model guidance, and how to tell the model that time matters and show it the elapsed time" |
| Reduce Latency | `https://platform.claude.com/docs/en/test-and-evaluate/strengthen-guardrails/reduce-latency.md` | "Extract every way the page lists to reduce latency, and how it says to measure latency" |
| Release Notes | `https://platform.claude.com/docs/en/release-notes/overview.md` | "Extract recent entries that add or change a model, feature, parameter or default, with dates" |
| Features Overview | `https://platform.claude.com/docs/en/build-with-claude/overview.md` | "Extract the list of features with what each is for and where it is available" |

### Core Features

| Topic | URL | What to look for |
| --- | --- | --- |
| Extended Thinking | `https://platform.claude.com/docs/en/build-with-claude/extended-thinking.md` | "Extract extended thinking parameters, budget_tokens requirements, and usage examples" |
| Adaptive Thinking | `https://platform.claude.com/docs/en/build-with-claude/adaptive-thinking.md` | "Extract adaptive thinking setup, effort levels, and Claude Opus 5.6 usage examples" |
| Thinking | `https://platform.claude.com/docs/en/build-with-claude/thinking.md` | "Extract the thinking configuration per model, which models can run without thinking and how to check it through the Models API, the display options with their beta headers and streaming behavior, which models write progress updates, and how thinking relates to effort" |
| Effort Parameter | `https://platform.claude.com/docs/en/build-with-claude/effort.md` | "Extract effort levels, cost-quality tradeoffs, interaction with thinking, and the two ways to change effort mid-conversation" |
| Per-message Effort | `https://platform.claude.com/docs/en/build-with-claude/effort-per-message.md` | "Extract the per-message effort request shape (system message and beta header), where the message must go, when a change takes effect and how long it holds, its errors and restrictions, and the platforms and models that support it" |
| Tool Use | `https://platform.claude.com/docs/en/agents-and-tools/tool-use/overview.md` | "Extract tool definition schema, tool_choice options, and handling tool results" (async tools have their own pages in the same folder: `async-tools.md`, `make-tool-calls-async.md`, `async-tool-loop.md`, `handle-async-tool-output-safely.md`, `manage-async-tool-calls.md`, `async-tools-with-other-features.md`, `async-tool-errors.md`) |
| Streaming | `https://platform.claude.com/docs/en/build-with-claude/streaming.md` | "Extract streaming event types, SDK examples, and best practices" |
| Prompt Caching | `https://platform.claude.com/docs/en/build-with-claude/prompt-caching.md` | "Extract cache_control usage, cache durations, pre-warming and what it rejects, what invalidates the cache, concurrent-request timing, pricing benefits, and implementation examples" |
| Cache Diagnostics | `https://platform.claude.com/docs/en/build-with-claude/cache-diagnostics.md` | "Extract how to find out why a request missed the prompt cache, and any beta header it needs" |
| Preserved Thinking | `https://platform.claude.com/docs/en/build-with-claude/preserved-thinking/prefix-checks.md` | "Extract which edits to earlier turns are checked, on which models, what a failed check does on each, and how to handle both outcomes" |
| Fast Mode | `https://platform.claude.com/docs/en/build-with-claude/fast-mode.md` | "Extract supported models and which need a beta header, platform availability, access, pricing and which tokens it applies to, what it can't be combined with, rate limits, what fast mode speeds up (output tokens per second versus time to first token), caching interaction, and the fallback pattern" |
| Task Budgets | `https://platform.claude.com/docs/en/build-with-claude/task-budgets.md` | "Extract what a task budget counts, how the model sees and paces to it, supported models and beta header, and what happens when it runs out" |
| Mid-conversation System Messages | `https://platform.claude.com/docs/en/build-with-claude/mid-conversation-system-messages.md` | "Extract how to append a system message mid-conversation, which models accept it, turn-scoped messages and their beta header, and the effect on the prompt cache" |
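
The Tool Use row names the async tool pages by filename only. A minimal sketch of turning those filenames into full URLs, assuming "the same folder" means the folder that holds `overview.md`; the variable names are hypothetical.

```python
from urllib.parse import urljoin

TOOL_USE_OVERVIEW = (
    "https://platform.claude.com/docs/en/agents-and-tools/tool-use/overview.md"
)

# Filenames from the Tool Use row.
ASYNC_PAGES = [
    "async-tools.md",
    "make-tool-calls-async.md",
    "async-tool-loop.md",
    "handle-async-tool-output-safely.md",
    "manage-async-tool-calls.md",
    "async-tools-with-other-features.md",
    "async-tool-errors.md",
]

# Assumption: each page sits next to overview.md. urljoin replaces the last
# path segment of the base URL with the relative filename.
async_urls = [urljoin(TOOL_USE_OVERVIEW, page) for page in ASYNC_PAGES]
```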

### Media & Files

| Topic | URL | What to look for |
| --- | --- | --- |
| Vision | `https://platform.claude.com/docs/en/build-with-claude/vision.md` | "Extract supported image formats, size limits, resolution and token cost, and code examples" |
| PDF Support | `https://platform.claude.com/docs/en/build-with-claude/pdf-support.md` | "Extract PDF handling capabilities, limits, and examples" |

### API Operations

| Topic | URL | What to look for |
| --- | --- | --- |
| Create a Message | `https://platform.claude.com/docs/en/api/messages/create.md` | "Extract the response fields, the usage object including cache and thinking token counts, stop reasons, and the streaming event types" |
| Batch Processing | `https://platform.claude.com/docs/en/build-with-claude/batch-processing.md` | "Extract batch API endpoints, request format, and polling for results" |
| Files API | `https://platform.claude.com/docs/en/build-with-claude/files.md` | "Extract file upload, download, expiration (expires_in_seconds), referencing in messages, supported types, and the migration steps from files-api-2025-04-14" |
| Token Counting | `https://platform.claude.com/docs/en/build-with-claude/token-counting.md` | "Extract token counting API usage and examples" |
| Rate Limits | `https://platform.claude.com/docs/en/api/rate-limits.md` | "Extract current rate limits by tier and model" |
| Usage and Cost Analytics API | `https://platform.claude.com/docs/en/manage-claude/usage-cost-analytics-api.md` | "Extract the usage and cost endpoints, the beta header, credentials for each organization type and platform, dimensions and filters, date-range and time-bucket limits, data freshness, and the migration table from the legacy reports" |
| User Profiles | `https://platform.claude.com/docs/en/manage-claude/user-profiles.md` | "List the pages it links to, so the right one can be fetched next: `how-user-profiles-work` says who needs them, `attribute-requests` has each SDK's create and attribution code, `manage-profiles` the update and delete code, `platforms` the rules for each cloud platform, `check-eligibility` which customers are eligible for zero data retention" |
| API Versions | `https://platform.claude.com/docs/en/api/versioning.md` | "Extract each version's migration guide URL" |
| Errors | `https://platform.claude.com/docs/en/api/errors.md` | "Extract HTTP error codes, meanings, and retry guidance" |
| Amazon Bedrock | `https://platform.claude.com/docs/en/build-with-claude/claude-in-amazon-bedrock.md` | "Extract the AnthropicBedrockMantle client per language, `anthropic.`-prefixed model IDs, auth paths, feature availability, and regions" |
| Amazon Bedrock (`bedrock-runtime`) | `https://platform.claude.com/docs/en/build-with-claude/claude-on-amazon-bedrock-legacy.md` | "Extract the AnthropicBedrock client per language, the model IDs, the global and regional endpoints, and the features not supported" |
| Claude Platform on AWS | `https://platform.claude.com/docs/en/build-with-claude/claude-platform-on-aws.md` | "Extract the AnthropicAWS client per language, SigV4 auth, credential precedence, short-term API keys, workspace_id, and region requirements" |
| Claude Platform on AWS - IAM actions | `https://platform.claude.com/docs/en/api/claude-platform-on-aws-iam-actions.md` | "Extract the IAM action names, resource ARNs, and policy examples required for each API capability" |
| Claude Models on Google Cloud (Anthropic managed) | `https://platform.claude.com/docs/en/build-with-claude/claude-models-on-google-cloud/anthropic-managed.md` | "Extract the AnthropicGoogleCloud client per language, credentials, settings, and unsupported features" |

### OpenTelemetry

| Topic | URL | What to look for |
| --- | --- | --- |
| OpenTelemetry overview | `https://platform.claude.com/docs/en/manage-claude/opentelemetry.md` | "Extract SDK vs API tracing coverage, content modes and limits, example traces, and token counting rules" |
| SDK tracing | `https://platform.claude.com/docs/en/manage-claude/opentelemetry/sdk.md` | "Extract the install command for my language, tracer provider setup, SDK options and environment variables" |
| API tracing | `https://platform.claude.com/docs/en/manage-claude/opentelemetry/api.md` | "Extract how to add a destination through the Admin API or the Console, workspace selection, traceparent propagation, delivery rules, limits and delivery errors" |
| Telemetry destinations API reference | `https://platform.claude.com/docs/en/api/beta/organization/telemetry_destinations.md` | "Extract the create, list, update, delete and test requests for telemetry destinations and their workspaces, every request field, and the response fields including state and delivery_health" |
| Span reference | `https://platform.claude.com/docs/en/api/opentelemetry/spans.md` | "Extract span names, parents and children, and the attributes of the span I ask about" |

If fetching one of these pages fails, use `shared/opentelemetry.md` instead.

### Admin API (Organization Management)

| Topic | URL | What to look for |
| --- | --- | --- |
| Admin API Guide | `https://platform.claude.com/docs/en/manage-claude/admin-api.md` | "Extract Admin API authentication, SDK/CLI usage, and member/invite/key management" |
| Admin API Reference | `https://platform.claude.com/docs/en/api/admin.md` | "Extract endpoint parameters, responses, and pagination for the Admin API" |
| Workspaces | `https://platform.claude.com/docs/en/manage-claude/workspaces.md` | "Extract workspace create/list/archive and member management via API" |
| Rate Limits API | `https://platform.claude.com/docs/en/manage-claude/rate-limits-api.md` | "Extract org and workspace rate limit report endpoints and filters" |
| Workload Identity Federation (WIF) Admin | `https://platform.claude.com/docs/en/manage-claude/wif-admin-api.md` | "Extract service account, federation issuer, and federation rule management" |
| Usage & Cost Reports (legacy) | `https://platform.claude.com/docs/en/manage-claude/usage-cost-api.md` | "Extract the legacy usage_report and cost_report endpoints (curl-only, not in the SDKs) and which platforms offer them" |

### Tools

| Topic | URL | What to look for |
| --- | --- | --- |
| Code Execution | `https://platform.claude.com/docs/en/agents-and-tools/tool-use/code-execution-tool.md` | "Extract code execution tool setup, file upload, container reuse, and response handling" |
| Computer Use | `https://platform.claude.com/docs/en/agents-and-tools/tool-use/computer-use-tool.md` | "Extract the computer_toolset_20260801 setup (configs, member tools, batch actions, toolset_name on results), the API support section, and the migration steps from computer_20251124" |
| Bash Tool | `https://platform.claude.com/docs/en/agents-and-tools/tool-use/bash-tool.md` | "Extract bash tool schema, reference implementation, and security considerations" |
| Text Editor | `https://platform.claude.com/docs/en/agents-and-tools/tool-use/text-editor-tool.md` | "Extract text editor tool commands, schema, and reference implementation" |
| Memory Tool | `https://platform.claude.com/docs/en/agents-and-tools/tool-use/memory-tool.md` | "Extract memory tool commands, directory structure, and implementation patterns" |
| Tool Search | `https://platform.claude.com/docs/en/agents-and-tools/tool-use/tool-search-tool.md` | "Extract tool search setup, when to use, and cache interaction" |
| Parallel Tool Use | `https://platform.claude.com/docs/en/agents-and-tools/tool-use/parallel-tool-use.md` | "Extract execution semantics for several tool calls in one response, the result-formatting rules that keep parallel calls working, and how to disable them" |
| Programmatic Tool Calling | `https://platform.claude.com/docs/en/agents-and-tools/tool-use/programmatic-tool-calling.md` | "Extract programmatic tool calling setup, script execution model, tool invocation from code, and when it pays off" |
| Fine-grained Tool Streaming | `https://platform.claude.com/docs/en/agents-and-tools/tool-use/fine-grained-tool-streaming.md` | "Extract how to stream tool inputs as they are written, availability, and how to handle invalid or partial JSON" |
| Skills | `https://platform.claude.com/docs/en/agents-and-tools/agent-skills/overview.md` | "Extract skill folder structure, SKILL.md format, and loading behavior" |
| Skills Guide | `https://platform.claude.com/docs/en/build-with-claude/skills-guide.md` | "Extract the Skills API (/v1/skills) usage and the migration steps from skills-2025-10-02" |

### Advanced Features

| Topic | URL | What to look for |
| --- | --- | --- |
| Structured Outputs | `https://platform.claude.com/docs/en/build-with-claude/structured-outputs.md` | "Extract output_config.format usage, schema enforcement, and grammar compilation and caching" |
| Compaction | `https://platform.claude.com/docs/en/build-with-claude/compaction.md` | "Extract compaction setup, every way it can be triggered, trigger config, supported models and beta headers, and streaming with compaction" |
| Message Threads | `https://platform.claude.com/docs/en/build-with-claude/message-threads.md` | "Extract the thread field rules, replay and what ends a thread, how long a thread lasts, cache_control on a thread, effect on price and rate limits, the SDK helper for my language, unsupported features, availability, and data retention" |
| Context Editing | `https://platform.claude.com/docs/en/build-with-claude/context-editing.md` | "Extract context editing thresholds, what gets cleared, the minimum-to-clear setting, the effect on the prompt cache, and configuration" |
| Citations | `https://platform.claude.com/docs/en/build-with-claude/citations.md` | "Extract citation format and implementation" |
| Context Windows | `https://platform.claude.com/docs/en/build-with-claude/context-windows.md` | "Extract context window sizes and token management" |

### Managed Agents

Use these when a managed-agents binding, behavior, or wire-level detail isn't covered in the cached `shared/managed-agents-*.md` concept files or in `{lang}/managed-agents/README.md`.

| Topic | URL | What to look for |
| --- | --- | --- |
| Overview | `https://platform.claude.com/docs/en/managed-agents/overview.md` | "Extract the high-level architecture and how agents/sessions/environments/vaults fit together" |
| Quickstart | `https://platform.claude.com/docs/en/managed-agents/quickstart.md` | "Extract the minimal end-to-end agent -> environment -> session -> stream code path" |
| Agent Setup | `https://platform.claude.com/docs/en/managed-agents/agent-setup.md` | "Extract agent create/update/list-versions/archive lifecycle and parameters" |
| Define Outcomes | `https://platform.claude.com/docs/en/managed-agents/define-outcomes.md` | "Extract outcome definitions, evaluation hooks, and success criteria configuration" |
| Sessions | `https://platform.claude.com/docs/en/managed-agents/sessions.md` | "Extract session lifecycle, status transitions, idle/terminated semantics, and resume rules" |
| Environments | `https://platform.claude.com/docs/en/managed-agents/environments.md` | "Extract environment config (cloud/networking), management endpoints, and reuse model" |
| Self-Hosted Sandboxes | `https://platform.claude.com/docs/en/managed-agents/self-hosted-sandboxes.md` | "Extract config:{type:self_hosted}, ANTHROPIC_ENVIRONMENT_KEY, EnvironmentWorker.run/handle_item, environments.work.poller(drain), beta_agent_toolset, ant beta:worker poll/run, webhook-driven wake, memory stores (ANTHROPIC_WORK_SECRET, memory_sync_interval/memory_sync_deletions)" |
| Self-Hosted Sandboxes - Security | `https://platform.claude.com/docs/en/managed-agents/self-hosted-sandboxes-security.md` | "Extract what the customer owns (hardening, egress, key custody, trust boundaries) vs what Anthropic cannot do" |
| Events and Streaming | `https://platform.claude.com/docs/en/managed-agents/events-and-streaming.md` | "Extract event stream types, stream-first ordering, reconnect/dedupe, and steering patterns" |
| Tools | `https://platform.claude.com/docs/en/managed-agents/tools.md` | "Extract built-in toolset, custom tool definitions, and tool result wire format" |
| Files | `https://platform.claude.com/docs/en/managed-agents/files.md` | "Extract file upload, mount paths, session resources, and listing/downloading session outputs" |
| Web Search & Fetch Restrictions | `https://platform.claude.com/docs/en/managed-agents/tools-web-restrictions.md` | "Extract `allowed_domains` / `blocked_domains` rules and validation errors, how `allowed_hosts` and the organization's Console web settings apply in a session, and mid-session changes" |
| Permission Policies | `https://platform.claude.com/docs/en/managed-agents/permission-policies.md` | "Extract permission policy types (`always_allow` / `always_ask` / `auto`), the three `auto` outcomes, policies on custom tools, the `evaluated_permission` + `evaluation` event fields, and per-tool config" |
| Multi-Agent | `https://platform.claude.com/docs/en/managed-agents/multiagent-orchestration.md` | "Extract multi-agent composition patterns, sub-agent invocation, and result handoff" |
| Observability | `https://platform.claude.com/docs/en/managed-agents/observability.md` | "Extract logging, tracing, and usage telemetry exposed by managed agents" |
| Webhooks | `https://platform.claude.com/docs/en/managed-agents/webhooks.md` | "Extract webhook endpoint registration, HMAC signature verification, supported event types, and delivery semantics" |
| GitHub | `https://platform.claude.com/docs/en/managed-agents/github.md` | "Extract github_repository resource shape, multi-repo mounting, and token rotation" |
| MCP Connector | `https://platform.claude.com/docs/en/managed-agents/mcp-connector.md` | "Extract MCP server declaration on agents and vault-based credential injection at the session level" |
| Vaults | `https://platform.claude.com/docs/en/managed-agents/vaults.md` | "Extract vault create, credential add/rotate, OAuth refresh shape, and archive" |
| Skills | `https://platform.claude.com/docs/en/managed-agents/skills.md` | "Extract skill packaging and loading model for managed agents" |
| Memory | `https://platform.claude.com/docs/en/managed-agents/memory.md` | "Extract memory resource shape, scoping, and lifecycle" |
| Onboarding | `https://platform.claude.com/docs/en/managed-agents/onboarding.md` | "Extract first-run setup, prerequisites, and account/region requirements" |
| Cloud Containers | `https://platform.claude.com/docs/en/managed-agents/cloud-containers.md` | "Extract cloud container runtime, image config, and network/storage knobs" |
| Migration | `https://platform.claude.com/docs/en/managed-agents/migration.md` | "Extract migration paths from earlier APIs/preview shapes to GA managed agents" |

### Anthropic CLI

The `ant` CLI exposes every API resource as a subcommand. It is the recommended way to keep agents, environments, skills, memory stores, vaults and deployments as version-controlled files (`ant apply` - see `shared/anthropic-cli.md`).

| Topic | URL | What to look for |
| --- | --- | --- |
| Anthropic CLI | `https://platform.claude.com/docs/en/cli-sdks-libraries/cli/quickstart.md` | "Extract CLI install, authentication, command structure, and sending a first request" |
| `ant apply` | `https://platform.claude.com/docs/en/cli-sdks-libraries/cli/apply.md` | "Extract the file layout per resource kind, how a file's kind is inferred, path references between files, `claude-lock.json`, the flags (`--dry-run`, `--yes`, `--force`, `--prune`, `--upgrade`, `--lock-file`), and the CI setup" |
| `ant beta:sessions connect` | `https://platform.claude.com/docs/en/cli-sdks-libraries/cli/sessions-connect.md` | "Extract the interactive session viewer: keybindings, tool-call allow/deny prompt, `--web` local viewer and its URL/lifetime rules" |
| Authentication overview | `https://platform.claude.com/docs/en/manage-claude/authentication.md` | "Extract the credential options (API keys, interactive OAuth login, Workload Identity Federation) and when to use each" |
| WIF reference | `https://platform.claude.com/docs/en/manage-claude/wif-reference.md` | "Extract credential precedence order, the profile configuration file schema, and the configuration directory layout" |
| Terraform | `https://platform.claude.com/docs/en/cli-sdks-libraries/sdks/terraform.md` | "Extract installation, authentication, the credentials each kind of resource needs, how each resource behaves under Terraform, and importing existing resources, or the links to the pages that cover them" |

---

## Anthropic SDK Repositories

Fetch these when a binding (class, method, namespace, field) isn't covered in the cached `{lang}/` skill files or in the managed-agents docs above. The SDKs include beta managed-agents support for `/v1/agents`, `/v1/sessions`, `/v1/environments`, and related resources - search the repo for `BetaManagedAgents`, `beta.agents`, `beta.sessions`, or the equivalent namespace for that language.

| SDK | URL | What to look for |
| --- | --- | --- |
| Python | `https://github.com/anthropics/anthropic-sdk-python` | "Extract beta managed-agents namespaces, classes, and method signatures (`client.beta.agents`, `client.beta.sessions`)" |
| TypeScript | `https://github.com/anthropics/anthropic-sdk-typescript` | "Extract beta managed-agents namespaces, classes, and method signatures (`client.beta.agents`, `client.beta.sessions`)" |
| Java | `https://github.com/anthropics/anthropic-sdk-java` | "Extract beta managed-agents classes, builders, and method signatures (`client.beta().agents()`, `BetaManagedAgents*`)" |
| Go | `https://github.com/anthropics/anthropic-sdk-go` | "Extract beta managed-agents types and method signatures (`client.Beta.Agents`, `BetaManagedAgents*` event types)" |
| Ruby | `https://github.com/anthropics/anthropic-sdk-ruby` | "Extract beta managed-agents methods and parameter shapes (`client.beta.agents`, `client.beta.sessions`)" |
| C# | `https://github.com/anthropics/anthropic-sdk-csharp` | "Extract beta managed-agents classes and method signatures (NuGet package, `BetaManagedAgents*` types)" |
| PHP | `https://github.com/anthropics/anthropic-sdk-php` | "Extract beta managed-agents classes and method signatures (`$client->beta->agents`, `BetaManagedAgents*` params)" |
| Rust | `https://github.com/anthropics/anthropic-sdk-rust` | "Extract method signatures from `api.md` (`client.beta().agents()`, `BetaManagedAgents*` types)" |
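
One way to run that search is over a local clone of the repo. This is a sketch: `find_bindings` is a hypothetical helper, and the pattern assumes the namespace spellings in the table above (`beta.agents`, `beta().agents()`, `Beta.Agents`, `beta->agents`) cover the language at hand.

```python
import re
from pathlib import Path

# Matches BetaManagedAgents* names, and beta.agents / beta.sessions written with
# an optional "()" and either "." or "->". Case-insensitive so Go's
# Beta.Agents also matches. Assumption: these spellings are enough.
PATTERN = re.compile(
    r"BetaManagedAgents|beta(?:\(\))?(?:\.|->)(?:agents|sessions)",
    re.IGNORECASE,
)


def find_bindings(repo_dir: str) -> list[tuple[str, int, str]]:
    """Hypothetical helper: return (relative path, line number, line) per match."""
    root = Path(repo_dir)
    hits = []
    for path in sorted(root.rglob("*")):
        relative = path.relative_to(root)
        # Skip directories and git metadata.
        if not path.is_file() or ".git" in relative.parts:
            continue
        # Drop undecodable bytes so binary files don't stop the search.
        text = path.read_text(encoding="utf-8", errors="ignore")
        for number, line in enumerate(text.splitlines(), start=1):
            if PATTERN.search(line):
                hits.append((relative.as_posix(), number, line.strip()))
    return hits
```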

Each SDK repo also ships runnable programs under `examples/`. In every repo except Rust, these include the refusal-fallback / `fallbacks` examples (client-side middleware registration, fallback state, server-side `fallbacks` param). Fetch those for exact per-language syntax instead of translating another language's example.

### SDK major-version upgrade guides

These are the authoritative change lists for upgrading the SDK package itself across a major version. The bundled `{lang}/claude-api/sdk-upgrade.md` is the executable form; when the two disagree, the repository guide wins.

| SDK | URL | What to look for |
| --- | --- | --- |
| Python (0.x -> 1.x) | `https://github.com/anthropics/anthropic-sdk-python/blob/main/MIGRATION.md` | "Extract every breaking change with its before/after code, the new minimum Python version, and the upgrade command" |

---

## Fallback Strategy

If a fetch fails (network issues, URL changed):

1. Use cached content from the language-specific files (note the cache date)
2. Inform the user that the data may be outdated
3. Suggest they check platform.claude.com or the GitHub repos directly
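
These steps can be sketched as a fetch with a cached fallback. `load_doc`, its parameters, the 10-second timeout, and the notice wording are all hypothetical; the sketch assumes the caller knows the cached file's path and its cache date.

```python
import http.client
import urllib.request
from pathlib import Path
from typing import Optional


def load_doc(
    url: str, cached_file: str, cache_date: str, timeout: float = 10.0
) -> tuple[str, Optional[str]]:
    """Hypothetical helper: return (text, notice); notice is None for live text."""
    try:
        with urllib.request.urlopen(url, timeout=timeout) as response:
            return response.read().decode("utf-8"), None
    except (OSError, http.client.HTTPException):
        # OSError covers URLError, HTTPError (e.g. a 404 after a URL change),
        # and timeouts; HTTPException covers malformed or truncated responses.
        text = Path(cached_file).read_text(encoding="utf-8")  # step 1
        notice = (
            f"Using content cached on {cache_date}; it may be outdated. "  # step 2
            "Check platform.claude.com or the GitHub repos directly."  # step 3
        )
        return text, notice
```

Returning the notice alongside the text keeps the caller from passing cached content off as current.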
