# Managed Agents - Endpoint Reference

All endpoints require an `anthropic-version` header (for example `2026-10-21`) and an API key, sent in the `x-api-key` header or as `Authorization: Bearer <key>` (the SDK releases that send `2026-10-21` use Bearer). Managed Agents endpoints additionally require the `anthropic-beta` header.

> Most users should define agents and environments as version-controlled files synced with `ant apply` - see `shared/anthropic-cli.md`. The endpoints below are the underlying API that the CLI and SDKs drive.

## Beta Headers

```
anthropic-beta: managed-agents-2026-04-01
```

The SDK adds this header automatically for all `client.beta.{agents,environments,sessions,vaults,deployments,deployment_runs}.*` calls. Memory store endpoints (`client.beta.memory_stores.*`) use `agent-memory-2026-07-22` instead, which the SDK also sets; sending both headers on a memory store request returns a 400. The Files and Skills APIs are out of beta and need no beta header.
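
For raw HTTP calls the header choice is yours. A minimal sketch of the rules above, assuming `path` is one of the endpoints listed on this page; `request_headers` is a hypothetical helper, not an SDK function:

```python
MANAGED_AGENTS_BETA = "managed-agents-2026-04-01"
MEMORY_BETA = "agent-memory-2026-07-22"


def request_headers(path: str, api_key: str, version: str = "2026-10-21") -> dict:
    """Hypothetical helper: build headers for a raw call to `path`."""
    headers = {
        "anthropic-version": version,
        # `x-api-key: <key>` is the alternative to Bearer auth.
        "authorization": f"Bearer {api_key}",
    }
    if path.startswith("/v1/memory_stores"):
        # Memory stores take only their own beta; sending both returns a 400.
        headers["anthropic-beta"] = MEMORY_BETA
    elif not path.startswith(("/v1/files", "/v1/skills")):
        # Assumption: every other path passed in is a Managed Agents endpoint.
        headers["anthropic-beta"] = MANAGED_AGENTS_BETA
    return headers
```

The branches are mutually exclusive, so a request never carries both beta values.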

---

## SDK Method Reference

All resources are under the `beta` namespace. Python and TypeScript share identical method names.

| Resource | Python / TypeScript (`client.beta.*`) | Go (`client.Beta.*`) |
| --- | --- | --- |
| Agents | `agents.create` / `retrieve` / `update` / `list` / `archive` | `Agents.New` / `Get` / `Update` / `List` / `Archive` |
| Agent Versions | `agents.versions.list` | `Agents.Versions.List` |
| Environments | `environments.create` / `retrieve` / `update` / `list` / `delete` / `archive` | `Environments.New` / `Get` / `Update` / `List` / `Delete` / `Archive` |
| Environment Work (self-hosted) | `environments.work.poller` / `stats` / `stop` | See `shared/managed-agents-self-hosted-sandboxes.md` |
| Sessions | `sessions.create` / `retrieve` / `update` / `list` / `delete` / `archive` | `Sessions.New` / `Get` / `Update` / `List` / `Delete` / `Archive` |
| Session Events | `sessions.events.list` / `send` / `stream` | `Sessions.Events.List` / `Send` / `StreamEvents` |
| Session Threads | `sessions.threads.list` / `retrieve` / `archive`; `sessions.threads.events.list` / `stream` | `Sessions.Threads.List` / `Get` / `Archive`; `Sessions.Threads.Events.List` / `StreamEvents` |
| Session Resources | `sessions.resources.add` / `retrieve` / `update` / `list` / `delete` | `Sessions.Resources.Add` / `Get` / `Update` / `List` / `Delete` |
| Deployments | `deployments.create` / `update` / `pause` / `unpause` / `archive` / `run` | Not yet documented - fetch the SDK repo (`shared/live-sources.md`) |
| Deployment Runs | `deployment_runs.list` / `retrieve` (TS: `deploymentRuns.*`) | Not yet documented - fetch the SDK repo (`shared/live-sources.md`) |
| Vaults | `vaults.create` / `retrieve` / `update` / `list` / `delete` / `archive` | `Vaults.New` / `Get` / `Update` / `List` / `Delete` / `Archive` |
| Credentials | `vaults.credentials.create` / `retrieve` / `update` / `list` / `delete` / `archive` / `mcp_oauth_validate` | `Vaults.Credentials.New` / `Get` / `Update` / `List` / `Delete` / `Archive` / `McpOauthValidate` |
| Memory Stores | `memory_stores.create` / `retrieve` / `update` / `list` / `delete` / `archive` | `MemoryStores.New` / `Get` / `Update` / `List` / `Delete` / `Archive` |
| Memories | `memory_stores.memories.create` / `retrieve` / `update` / `list` / `delete` | `MemoryStores.Memories.New` / `Get` / `Update` / `List` / `Delete` |
| Memory Versions | `memory_stores.memory_versions.list` / `retrieve` / `redact` | `MemoryStores.MemoryVersions.List` / `Get` / `Redact` |

**Naming quirks to watch for:**
- Agents and Session Threads have **no delete** - only `archive`. Archiving an agent is **permanent**: it becomes read-only, new sessions cannot reference it, and there is no unarchive.
- Environments, Sessions, Vaults, Credentials, and Memory Stores have both `delete` and `archive`; Session Resources, Files, Skills, and Memories are `delete`-only; Memory Versions have neither - only `redact`.
- Session resources use `add` (not `create`).
- Go's event stream is `StreamEvents` (not `Stream`).
- The self-hosted worker class is `EnvironmentWorker` from `anthropic.lib.environments` / `@anthropic-ai/sdk/helpers/beta/environments` / `anthropic-sdk-go/v2/lib/environments`; `client.beta.environments.work.worker(...)` is a factory that returns the same class, alongside the `environments.work.poller/stats/stop` client methods.

**Agent shorthand:** `agent` on session create accepts three forms - a bare string (`agent="agent_abc123"`, latest version), a pinned reference `{type: "agent", id, version}`, or `{type: "agent_with_overrides", id, version?, model?, system?, tools?, mcp_servers?, skills?}` to override those fields for this session only (see `shared/managed-agents-core.md` -> Override agent configuration for a session).
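
A small sketch that picks among the three `agent` forms; `agent_ref` is a hypothetical helper, and the client-side check on field names is an added convenience rather than SDK behavior:

```python
from typing import Any, Optional, Union

# Fields the agent_with_overrides form can replace for one session.
OVERRIDABLE = {"model", "system", "tools", "mcp_servers", "skills"}


def agent_ref(
    agent_id: str, version: Optional[int] = None, **overrides: Any
) -> Union[str, dict]:
    """Hypothetical helper: build the `agent` value for session create."""
    unknown = set(overrides) - OVERRIDABLE
    if unknown:
        raise ValueError(f"not overridable: {sorted(unknown)}")
    if overrides:
        ref = {"type": "agent_with_overrides", "id": agent_id, **overrides}
        if version is not None:  # version is optional in this form
            ref["version"] = version
        return ref
    if version is not None:
        return {"type": "agent", "id": agent_id, "version": version}
    return agent_id  # bare string: latest version
```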

**Model shorthand:** `model` on agent create accepts either a bare string (`model="claude-opus-5-6"` - uses `standard` speed) or the full config object, which takes `speed`, `effort`, and `inference_geo` alongside `id`: `{id: "claude-opus-5-5", speed: "fast"}`, `{id: "claude-opus-5-6", effort: "high"}`, `{id: "claude-opus-5-6", inference_geo: "us"}`. See `shared/managed-agents-core.md` -> Effort on the agent model / Pinning inference geography.
- `effort` accepts a level string (`low`/`medium`/`high`/`xhigh`/`max`) or `{type: "<level>"}`. In a per-session `model` override it sets the session's effort level (the agent's own `effort` isn't carried over, and a `model` override without `effort` runs at that model's default effort level).
- `inference_geo` (`"us"` | `"global"`) pins the geography serving the agent's model requests, and is also applied in a per-session `model` override.
- `speed: "fast"` in Managed Agents works on Claude Opus 5.5 (Claude API and Claude Models on Google Cloud (Anthropic managed)) and Claude Opus 5 (Claude API only); for Messages API requests and other platforms, see SKILL.md -> Fast Mode. Opus 4.7 and Opus 4.8 fast mode have been removed; `speed: "fast"` on either returns an error.
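
The override rule is replace, not merge. A sketch of which `effort` and `inference_geo` a session ends up with; `effective_model` is a hypothetical helper, `None` stands in for "model default / no pin", and it assumes an override may also be a bare string:

```python
from typing import Optional, Union

EFFORT_LEVELS = ("low", "medium", "high", "xhigh", "max")
Model = Union[str, dict]


def effective_model(agent_model: Model, override: Optional[Model] = None) -> dict:
    """Hypothetical helper: model settings a session would run with."""
    # An override replaces the agent's effort and inference_geo outright.
    chosen = agent_model if override is None else override
    if isinstance(chosen, str):  # assumption: overrides accept bare strings too
        chosen = {"id": chosen}
    effort = chosen.get("effort")
    if isinstance(effort, dict):  # the {type: "<level>"} form
        effort = effort["type"]
    if effort is not None and effort not in EFFORT_LEVELS:
        raise ValueError(f"unknown effort level: {effort}")
    return {
        "id": chosen["id"],
        "effort": effort,  # None: the model's default effort
        "inference_geo": chosen.get("inference_geo"),  # None: no pin
    }
```

To keep an agent's `effort` or geography pin while overriding `model`, repeat those fields in the override.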

---

## Agents

**Step one of every flow.** Sessions require a pre-created agent.

| Method   | Path                                             | Operation        | Description                              |
| -------- | ------------------------------------------------ | ---------------- | ---------------------------------------- |
| `GET` | `/v1/agents` | ListAgents | List agents |
| `POST` | `/v1/agents` | CreateAgent | Create a saved agent configuration |
| `GET` | `/v1/agents/{agent_id}` | GetAgent | Get agent details |
| `POST` | `/v1/agents/{agent_id}` | UpdateAgent | Update agent configuration. `version` is **optional**: supply it (>= 1) for optimistic concurrency - a mismatch returns 409 - or omit it for an unconditional last-write-wins update. |
| `POST` | `/v1/agents/{agent_id}/archive` | ArchiveAgent | Archive an agent. Makes it **read-only**; existing sessions continue, new sessions cannot reference it. No unarchive - this is the terminal state. |
| `GET` | `/v1/agents/{agent_id}/versions` | ListAgentVersions | List agent versions |
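
A minimal sketch of optimistic concurrency on UpdateAgent: read, edit, send the `version` you read, and start over on a 409. `update_agent`, `get`, `post`, and `edit` are hypothetical stand-ins for your HTTP layer, and the sketch assumes the GetAgent response carries the current `version`:

```python
from typing import Callable, Tuple


def update_agent(
    get: Callable[[str], dict],
    post: Callable[[str, dict], Tuple[int, dict]],
    agent_id: str,
    edit: Callable[[dict], dict],
    attempts: int = 3,
) -> Tuple[int, dict]:
    """Hypothetical helper: read-modify-write an agent, retrying on 409."""
    path = f"/v1/agents/{agent_id}"
    for _ in range(attempts):
        agent = get(path)
        # Assumption: the response includes the agent's current `version`.
        body = {**edit(agent), "version": agent["version"]}
        status, payload = post(path, body)
        if status != 409:  # success, or an error that a retry won't fix
            return status, payload
        # 409: another writer won; re-read and apply the edit again.
    raise RuntimeError(f"{agent_id} kept changing after {attempts} attempts")
```

Because `edit` runs against a fresh read on each attempt, a concurrent change is built on rather than overwritten.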

## Sessions

| Method   | Path                                             | Operation        | Description                              |
| -------- | ------------------------------------------------ | ---------------- | ---------------------------------------- |
| `GET` | `/v1/sessions` | ListSessions | List sessions (paginated) |
| `POST` | `/v1/sessions` | CreateSession | Create a new session |
| `GET` | `/v1/sessions/{session_id}` | GetSession | Get session details |
| `POST` | `/v1/sessions/{session_id}` | UpdateSession | Update session `metadata`/`title`, `agent.tools`/`agent.mcp_servers` (session-local override; session must be `idle`), or `budget` - change the cap (higher or lower; the new value must exceed the consumed list cost) or remove it with `null`; removal is one-way, and a budget can never be added post-create. `vault_ids` is create-only (rejected on update). See `shared/managed-agents-core.md` -> Updating the agent configuration mid-session / Session budgets. |
| `DELETE` | `/v1/sessions/{session_id}` | DeleteSession | Delete a session |
| `POST` | `/v1/sessions/{session_id}/archive` | ArchiveSession | Archive a session |
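
The UpdateSession `budget` rules can be sketched as a client-side pre-check. `budget_update` is a hypothetical helper, and it assumes the update body uses the same `budget` shape as CreateSession, with amounts in cents:

```python
from typing import Optional


def budget_update(
    has_budget: bool, new_cap_cents: Optional[int], consumed_cents: int
) -> dict:
    """Hypothetical helper: build an UpdateSession body that touches `budget`."""
    if not has_budget:
        # Covers both "never had one" and "already removed" (removal is one-way).
        raise ValueError("a budget cannot be added after session create")
    if new_cap_cents is None:
        return {"budget": None}  # serialized as null: removes the cap
    if new_cap_cents <= consumed_cents:
        raise ValueError("the new cap must exceed the consumed list cost")
    # Assumption: same shape as the CreateSession `budget` field.
    return {
        "budget": {
            "type": "limit",
            "max_list_cost": {"amount": str(new_cap_cents), "currency": "USD"},
        }
    }
```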

## Events

| Method   | Path                                             | Operation        | Description                              |
| -------- | ------------------------------------------------ | ---------------- | ---------------------------------------- |
| `GET` | `/v1/sessions/{session_id}/events` | ListEvents | List events (polling, paginated) |
| `POST` | `/v1/sessions/{session_id}/events` | SendEvents | Send events (user message, tool result) |
| `GET` | `/v1/sessions/{session_id}/events/stream` | StreamEvents | Stream events via SSE. Optional `event_deltas[]=agent.message` / `agent.thinking` opts in to live-preview `event_start`/`event_delta` events - see `shared/managed-agents-events.md` § Live previews. |
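
The SDK `stream` method handles this for you; for raw HTTP, a rough sketch of building the stream path and reading SSE frames follows. `stream_path` and `iter_sse_data` are hypothetical helpers, and the sketch assumes each frame's `data` is one JSON event:

```python
import json
from typing import Iterable, Iterator, Sequence
from urllib.parse import urlencode


def stream_path(session_id: str, deltas: Sequence[str] = ()) -> str:
    """Hypothetical helper: StreamEvents path, optionally opting in to previews."""
    path = f"/v1/sessions/{session_id}/events/stream"
    if deltas:
        # One event_deltas[] pair per event type; brackets get percent-encoded.
        path += "?" + urlencode([("event_deltas[]", d) for d in deltas])
    return path


def iter_sse_data(lines: Iterable[str]) -> Iterator[dict]:
    """Hypothetical helper: yield the decoded `data` of each SSE frame."""
    data = []
    for raw in lines:
        line = raw.rstrip("\r\n")
        if line == "":  # a blank line ends the frame
            if data:
                # Assumption: the joined data lines form one JSON event.
                yield json.loads("\n".join(data))
                data = []
        elif line.startswith("data:"):
            value = line[len("data:"):]
            data.append(value[1:] if value.startswith(" ") else value)
        # Other fields (event:, id:) and comments are ignored in this sketch.
```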

## Session Threads

Per-subagent event streams in multiagent sessions. See `shared/managed-agents-multiagent.md`.

| Method   | Path                                             | Operation        | Description                              |
| -------- | ------------------------------------------------ | ---------------- | ---------------------------------------- |
| `GET` | `/v1/sessions/{session_id}/threads` | ListThreads | List threads (paginated) |
| `GET` | `/v1/sessions/{session_id}/threads/{thread_id}` | GetThread | Retrieve one thread (carries `agent` snapshot, `status`, `parent_thread_id`, `stats`, `usage`) |
| `POST` | `/v1/sessions/{session_id}/threads/{thread_id}/archive` | ArchiveThread | Archive a thread |
| `GET` | `/v1/sessions/{session_id}/threads/{thread_id}/events` | ListThreadEvents | List past events for one thread (paginated) |
| `GET` | `/v1/sessions/{session_id}/threads/{thread_id}/stream` | StreamThreadEvents | Stream one thread via SSE (SDK: `threads.events.stream`) |

## Session Resources

| Method   | Path                                                    | Operation        | Description                              |
| -------- | ------------------------------------------------------- | ---------------- | ---------------------------------------- |
| `GET` | `/v1/sessions/{session_id}/resources` | ListResources | List resources attached to session |
| `POST` | `/v1/sessions/{session_id}/resources` | AddResource | Attach `file` or `github_repository` resource (SDK method: `add`, not `create`). `memory_store` resources attach at session-create time only. Self-hosted environments accept **only** `memory_store` (at create); `file` / `github_repository` are rejected there. |
| `GET` | `/v1/sessions/{session_id}/resources/{resource_id}` | GetResource | Get a single resource |
| `POST` | `/v1/sessions/{session_id}/resources/{resource_id}` | UpdateResource | Update resource |
| `DELETE` | `/v1/sessions/{session_id}/resources/{resource_id}` | DeleteResource | Remove resource from session |

## Environments

| Method   | Path                                                             | Operation            | Description                         |
| -------- | ---------------------------------------------------------------- | -------------------- | ----------------------------------- |
| `POST`   | `/v1/environments`                                     | CreateEnvironment    | Create environment                  |
| `GET`    | `/v1/environments`                                     | ListEnvironments     | List environments                   |
| `GET`    | `/v1/environments/{environment_id}`                    | GetEnvironment       | Get environment details             |
| `POST`   | `/v1/environments/{environment_id}`                    | UpdateEnvironment    | Update environment                  |
| `DELETE` | `/v1/environments/{environment_id}`                    | DeleteEnvironment    | Delete environment. Returns 204. |
| `POST`   | `/v1/environments/{environment_id}/archive`            | ArchiveEnvironment   | Archive environment. Makes it **read-only**; existing sessions continue, new sessions cannot reference it. No unarchive - this is the terminal state. |
| `GET`    | `/v1/environments/{environment_id}/work/stats`         | WorkQueueStats       | Self-hosted work-queue depth/pending/workers. `x-api-key` auth. See `shared/managed-agents-self-hosted-sandboxes.md`. |
| `POST`   | `/v1/environments/{environment_id}/work/{work_id}/stop` | StopWork            | Self-hosted: stop a claimed work item. `x-api-key` auth. |

For `type: "self_hosted"`, `config` is the bare `{"type": "self_hosted"}` - `networking` and `packages` do not apply.

With `limited` networking, `allowed_hosts` also applies to `web_search` / `web_fetch`; `unrestricted` networking and self-hosted environments do not limit these tools. In both environment types you can turn them off (`enabled: false`) or restrict each one with `allowed_domains` / `blocked_domains` in the agent toolset; see `shared/managed-agents-tools.md`.
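
A sketch of the resulting `config` shapes. `environment_config` is a hypothetical helper, the host name is a placeholder, and nesting `allowed_hosts` inside `networking` is an assumption - check the SDK types for the full union:

```python
from typing import List, Optional


def environment_config(
    self_hosted: bool = False, allowed_hosts: Optional[List[str]] = None
) -> dict:
    """Hypothetical helper: build the `config` object for CreateEnvironment."""
    if self_hosted:
        if allowed_hosts is not None:
            raise ValueError("networking does not apply to self_hosted")
        return {"type": "self_hosted"}  # bare config
    if allowed_hosts is None:
        return {"type": "cloud", "networking": {"type": "unrestricted"}}
    # Assumption: allowed_hosts is a field of the `limited` networking variant.
    return {
        "type": "cloud",
        "networking": {"type": "limited", "allowed_hosts": allowed_hosts},
    }


config = environment_config(allowed_hosts=["example.com"])  # placeholder host
```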

## Deployments

Scheduled deployments (`depl_` IDs) run an agent on a recurring cron schedule - each firing creates a session. See `shared/managed-agents-scheduled-deployments.md` for the conceptual guide (cron/DST semantics, failure behavior, lifecycle).

| Method   | Path                                             | Operation        | Description                              |
| -------- | ------------------------------------------------ | ---------------- | ---------------------------------------- |
| `POST`   | `/v1/deployments`                                | CreateDeployment | Create a scheduled deployment            |
| `POST`   | `/v1/deployments/{deployment_id}`                | UpdateDeployment | Update deployment configuration (see `shared/managed-agents-scheduled-deployments.md`) |
| `POST`   | `/v1/deployments/{deployment_id}/pause`          | PauseDeployment  | Suppress scheduled triggers (reversible; manual runs still allowed) |
| `POST`   | `/v1/deployments/{deployment_id}/unpause`        | UnpauseDeployment | Resume from the next occurrence (no backfill) |
| `POST`   | `/v1/deployments/{deployment_id}/archive`        | ArchiveDeployment | **Terminal** - schedule stops, deployment becomes immutable |
| `POST`   | `/v1/deployments/{deployment_id}/run`            | RunDeployment    | Trigger a manual run immediately (`trigger_context.type: "manual"`); works while paused |

## Deployment Runs

Each trigger attempt (scheduled or manual) writes a `deployment_run` record (`drun_` IDs) carrying either the created `session_id` or an `error.type` (for example `environment_archived_error`, `agent_archived_error`, `vault_not_found_error`, `session_rate_limited_error`).

| Method   | Path                                             | Operation        | Description                              |
| -------- | ------------------------------------------------ | ---------------- | ---------------------------------------- |
| `GET`    | `/v1/deployment_runs?deployment_id=...`          | ListDeploymentRuns | List runs for a deployment (paginated; filter failures with `has_error=true`) |
| `GET`    | `/v1/deployment_runs/{deployment_run_id}`        | GetDeploymentRun   | Retrieve a single run by ID (a `deployment_run.*` webhook event carries this as `data.deployment_run_id`) |
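
A short sketch for triaging failed runs: request only failures, then group them by `error.type`. Both helpers are hypothetical, and the sketch assumes `error` is absent or `null` on runs that created a session:

```python
from collections import Counter
from typing import Iterable
from urllib.parse import urlencode


def failed_runs_path(deployment_id: str) -> str:
    """Hypothetical helper: ListDeploymentRuns path filtered to failures."""
    query = urlencode({"deployment_id": deployment_id, "has_error": "true"})
    return f"/v1/deployment_runs?{query}"


def count_errors(runs: Iterable[dict]) -> Counter:
    """Hypothetical helper: tally runs by `error.type`."""
    # Assumption: successful runs omit `error` or set it to null.
    return Counter(run["error"]["type"] for run in runs if run.get("error"))
```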

## Vaults

Vaults store credentials that Anthropic manages on your behalf - MCP credentials (OAuth with auto-refresh, or static bearer tokens) and `environment_variable` credentials substituted into outbound requests at egress. Attach them to sessions via `vault_ids`. See `shared/managed-agents-tools.md` § Vaults for the conceptual guide and credential shapes.

| Method   | Path                                             | Operation        | Description                              |
| -------- | ------------------------------------------------ | ---------------- | ---------------------------------------- |
| `POST`   | `/v1/vaults`                                     | CreateVault      | Create a vault                           |
| `GET`    | `/v1/vaults`                                     | ListVaults       | List vaults                              |
| `GET`    | `/v1/vaults/{vault_id}`                          | GetVault         | Get vault details                        |
| `POST`   | `/v1/vaults/{vault_id}`                          | UpdateVault      | Update vault                             |
| `DELETE` | `/v1/vaults/{vault_id}`                          | DeleteVault      | Delete vault                             |
| `POST`   | `/v1/vaults/{vault_id}/archive`                  | ArchiveVault     | Archive vault                            |

## Credentials

Credentials are individual secrets stored inside a vault.

| Method   | Path                                                              | Operation          | Description                  |
| -------- | ----------------------------------------------------------------- | ------------------ | ---------------------------- |
| `POST`   | `/v1/vaults/{vault_id}/credentials`                               | CreateCredential   | Create a credential          |
| `GET`    | `/v1/vaults/{vault_id}/credentials`                               | ListCredentials    | List credentials in vault    |
| `GET`    | `/v1/vaults/{vault_id}/credentials/{credential_id}`               | GetCredential      | Get credential metadata      |
| `POST`   | `/v1/vaults/{vault_id}/credentials/{credential_id}`               | UpdateCredential   | Update credential            |
| `DELETE` | `/v1/vaults/{vault_id}/credentials/{credential_id}`               | DeleteCredential   | Delete credential            |
| `POST`   | `/v1/vaults/{vault_id}/credentials/{credential_id}/archive`       | ArchiveCredential  | Archive credential           |
| `POST`   | `/v1/vaults/{vault_id}/credentials/{credential_id}/mcp_oauth_validate` | McpOauthValidate | Validate an MCP OAuth credential |

## Memory Stores

Workspace-scoped persistent memory that survives across sessions. Attach to a session via a `{"type": "memory_store", "memory_store_id": ...}` entry in `resources[]` (session-create time only). See `shared/managed-agents-memory.md` for the conceptual guide, the FUSE-mount agent interface, preconditions, and versioning.

| Method   | Path                                             | Operation          | Description                              |
| -------- | ------------------------------------------------ | ------------------ | ---------------------------------------- |
| `POST`   | `/v1/memory_stores`                              | CreateMemoryStore  | Create a store (`name`, `description`, `metadata`) |
| `GET`    | `/v1/memory_stores`                              | ListMemoryStores   | List stores (`include_archived`, `created_at_{gte,lte}`) |
| `GET`    | `/v1/memory_stores/{memory_store_id}`            | GetMemoryStore     | Get store details                        |
| `POST`   | `/v1/memory_stores/{memory_store_id}`            | UpdateMemoryStore  | Update store                             |
| `DELETE` | `/v1/memory_stores/{memory_store_id}`            | DeleteMemoryStore  | Delete store                             |
| `POST`   | `/v1/memory_stores/{memory_store_id}/archive`    | ArchiveMemoryStore | Archive store. An archived store can't be attached to new sessions or written to; API reads, deletes, and redaction still work. No unarchive. See `shared/managed-agents-memory.md`. |

## Memories

Individual text documents inside a store (<= 100KB each). `create` writes a new memory at a `path` and returns `409` (`memory_path_conflict_error`, with `conflicting_memory_id`) if the path is occupied; `update` targets a `mem_...` ID and changes the path, the content, or both. Only `update` accepts a `precondition` (`{"type": "content_sha256", "content_sha256": ...}`); a mismatch returns `409` (`memory_precondition_failed_error`). List endpoints accept `view: "basic"|"full"`, which controls whether `content` is populated (`retrieve` defaults to `full`).

| Method   | Path                                                              | Operation      | Description                              |
| -------- | ----------------------------------------------------------------- | -------------- | ---------------------------------------- |
| `GET`    | `/v1/memory_stores/{memory_store_id}/memories`                    | ListMemories   | Returns `Memory \| MemoryPrefix`; filter by `path_prefix`, `depth` |
| `POST`   | `/v1/memory_stores/{memory_store_id}/memories`                    | CreateMemory   | Create at `path` (SDK: `memories.create`); `409 memory_path_conflict_error` if occupied |
| `GET`    | `/v1/memory_stores/{memory_store_id}/memories/{memory_id}`        | GetMemory      | Read one memory (defaults to `view="full"`) |
| `POST`   | `/v1/memory_stores/{memory_store_id}/memories/{memory_id}`        | UpdateMemory   | Change `content`, `path`, or both by ID; optional `precondition` |
| `DELETE` | `/v1/memory_stores/{memory_store_id}/memories/{memory_id}`        | DeleteMemory   | Delete (optional `expected_content_sha256`) |
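
A minimal sketch of a guarded UpdateMemory body, so the write only lands if the memory still holds the content you last read. `guarded_update_body` is a hypothetical helper, and treating `content_sha256` as the hex SHA-256 of the UTF-8 content is an assumption; if the API response gives you the hash, prefer that value:

```python
import hashlib


def guarded_update_body(last_read: str, new_content: str) -> dict:
    """Hypothetical helper: UpdateMemory body with a content precondition."""
    # Assumption: content_sha256 is the hex digest of the UTF-8 bytes.
    digest = hashlib.sha256(last_read.encode("utf-8")).hexdigest()
    return {
        "content": new_content,
        "precondition": {"type": "content_sha256", "content_sha256": digest},
    }
```

On `409 memory_precondition_failed_error`, re-read the memory, merge, and build a new body from the fresh content.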

## Memory Versions

Immutable per-mutation snapshots (`memver_...`) - the audit and rollback surface. `operation` is one of `created` / `modified` / `deleted`.

| Method   | Path                                                                          | Operation             | Description                              |
| -------- | ----------------------------------------------------------------------------- | --------------------- | ---------------------------------------- |
| `GET`    | `/v1/memory_stores/{memory_store_id}/memory_versions`                         | ListMemoryVersions    | Newest-first; filter by `memory_id`, `operation`, `session_id`, `api_key_id`, `created_at_{gte,lte}` |
| `GET`    | `/v1/memory_stores/{memory_store_id}/memory_versions/{version_id}`            | GetMemoryVersion      | List fields + full `content`             |
| `POST`   | `/v1/memory_stores/{memory_store_id}/memory_versions/{version_id}/redact`     | RedactMemoryVersion   | Clear `content`/`content_sha256`/`content_size_bytes`/`path`; preserve actor + timestamps |

## Files

| Method   | Path                                             | Operation        | Description                              |
| -------- | ------------------------------------------------ | ---------------- | ---------------------------------------- |
| `POST`   | `/v1/files`                            | UploadFile       | Upload a file                            |
| `GET`    | `/v1/files`                            | ListFiles        | List files                               |
| `GET`    | `/v1/files/{file_id}`                  | GetFile          | Get file metadata (SDK method: `retrieve_metadata`) |
| `GET`    | `/v1/files/{file_id}/content`          | DownloadFile     | Download file content                    |
| `DELETE` | `/v1/files/{file_id}`                  | DeleteFile       | Delete a file                            |

## Skills

| Method   | Path                                                            | Operation          | Description                  |
| -------- | --------------------------------------------------------------- | ------------------ | ---------------------------- |
| `POST`   | `/v1/skills`                                          | CreateSkill        | Create a skill               |
| `GET`    | `/v1/skills`                                          | ListSkills         | List skills                  |
| `GET`    | `/v1/skills/{skill_id}`                               | GetSkill           | Get skill details            |
| `DELETE` | `/v1/skills/{skill_id}`                               | DeleteSkill        | Delete a skill               |
| `POST`   | `/v1/skills/{skill_id}/versions`                      | CreateVersion      | Create skill version         |
| `GET`    | `/v1/skills/{skill_id}/versions`                      | ListVersions       | List skill versions          |
| `GET`    | `/v1/skills/{skill_id}/versions/{version}`            | GetVersion         | Get skill version            |
| `DELETE` | `/v1/skills/{skill_id}/versions/{version}`            | DeleteVersion      | Delete skill version         |

---

## Request/Response Schema Quick Reference

### CreateAgent Request Body

**Always start here.** `model`, `system`, `tools`, `mcp_servers`, `skills` are top-level fields on this object.

```json
{
  "name": "string (required, 1-256 chars)",
  "model": "claude-opus-5-6 (required - bare string, or {id, speed?, effort?, inference_geo?} object)",
  "description": "string (optional, up to 2048 chars)",
  "system": "string (optional, up to 100,000 chars)",
  "tools": [
    {
      "type": "agent_toolset_20260401",
      "default_config": { "permission_policy": { "type": "auto" } },
      "configs": [
        { "name": "web_fetch", "enabled": false },
        { "name": "web_search", "enabled": false }
      ]
    }
  ],
  "skills": [
    { "type": "anthropic", "skill_id": "xlsx" },
    { "type": "custom", "skill_id": "skill_abc123", "version": "1" }
  ],
  "mcp_servers": [
    {
      "type": "url",
      "name": "github",
      "url": "https://api.githubcopilot.com/mcp/"
    }
  ],
  "multiagent": {
    "type": "multiagent_20261001",
    "subagents": {
      "type": "enabled",
      "predefined_agents": [
        "agent_abc123",
        { "type": "agent", "id": "agent_def456", "version": 4 },
        { "type": "self" }
      ]
    },
    "workflows": { "type": "enabled" }
  },
  "metadata": {
    "key": "value (max 16 pairs, keys <=64 chars, values <=512 chars)"
  }
}
```

> Limits: `tools` max 256, `skills` max 500, `mcp_servers` max 20 (unique names).
>
> **`multiagent`** is `{type:"multiagent_20261001", workflows?, subagents?, advisor?}` - see `shared/managed-agents-multiagent.md` (an existing agent can have the older `coordinator` type: § Declare the roster on the coordinator -> Moving off the `coordinator` type). Each member is `{type:"enabled"}` or `{type:"disabled"}`; `workflows` and `subagents` default to enabled, `advisor` to disabled (§ Dynamic workflows).
>
> Enabled `workflows` and `subagents` each take optional `predefined_agents` (up to 20 entries: string ID | `{type:"agent",id,version?}` | `{type:"self"}`) and `inline_agents` (`{type:"enabled"}` or `{type:"disabled"}`, default enabled; disabled with an empty list is a 400). Enabled `advisor` requires `model`.
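
The `multiagent` defaults and constraints can be sketched as a local lint. `check_multiagent` is a hypothetical helper, and it assumes the "empty list" rule refers to `predefined_agents`, with an omitted list counting as empty:

```python
from typing import List

ENABLED = {"type": "enabled"}
DISABLED = {"type": "disabled"}


def check_multiagent(block: dict) -> List[str]:
    """Hypothetical helper: list likely problems in a `multiagent` object."""
    problems = []
    if block.get("type") != "multiagent_20261001":
        problems.append("unexpected multiagent type")
    for name in ("workflows", "subagents"):
        member = block.get(name, ENABLED)  # both default to enabled
        if member["type"] != "enabled":
            continue
        roster = member.get("predefined_agents", [])
        if len(roster) > 20:
            problems.append(f"{name}: more than 20 predefined_agents")
        inline = member.get("inline_agents", ENABLED)
        # Assumption: the 400 applies when predefined_agents is empty or omitted.
        if inline["type"] == "disabled" and not roster:
            problems.append(f"{name}: inline_agents disabled with an empty list")
    advisor = block.get("advisor", DISABLED)  # defaults to disabled
    if advisor["type"] == "enabled" and "model" not in advisor:
        problems.append("advisor: model is required")
    return problems
```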

### CreateSession Request Body

```json
{
  "agent": "agent_abc123 (required - string shorthand for latest version, or {type: \"agent\", id, version} object)",
  "environment_id": "env_abc123 (required)",
  "async_tools": { "type": "enabled" },
  "title": "string (optional)",
  "resources": [
    {
      "type": "github_repository",
      "url": "https://github.com/owner/repo (required)",
      "authorization_token": "ghp_... (required)",
      "mount_path": "/workspace/repo (optional - defaults to /workspace/<repo-name>)",
      "checkout": { "type": "branch", "name": "main" }
    }
  ],
  "initial_events": [
    { "type": "user.message", "content": [{ "type": "text", "text": "Review the auth module." }] }
  ],
  "vault_ids": ["vlt_abc123 (optional - vault credentials: MCP auth + environment variables)"],
  "budget": {
    "type": "limit",
    "max_list_cost": { "amount": "2500", "currency": "USD" }
  },
  "metadata": {
    "key": "value"
  }
}
```

> The `agent` field accepts a string ID, `{type: "agent", id, version}`, or `{type: "agent_with_overrides", id, version?, ...}` for session-local overrides of `model`/`system`/`tools`/`mcp_servers`/`skills`. Outside the overrides form, those fields live on the agent, not here. An `effort` inside a `model` override is applied (the agent's own `effort` isn't carried over, and a `model` override without `effort` runs at that model's default effort level). An `inference_geo` inside a `model` override **is** applied (omitting it clears the agent's pin for this session).
>
> **`budget`** (optional) is a hard dollar cap on the session's list-priced spend; `amount` is an integer string in minor units (cents - `"2500"` = $25.00), `USD` only. It must be set at create time: session update can change or remove it later, but never add one. See `shared/managed-agents-core.md` -> Session budgets.
>
> **`initial_events`** (optional, max 50) sends events at creation and starts the agent loop in the same call. Only `user.message` and `user.define_outcome` are accepted - no `system.message`, and none of the tool-result kinds. Validation is all-or-nothing. See `shared/managed-agents-core.md` -> Seeding a session with `initial_events`.
>
> **`checkout`** accepts `{type: "branch", name: "..."}` or `{type: "commit", sha: "..."}`. Omit for the repo's default branch.
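
A sketch of two easy-to-miss details: converting dollars to the minor-unit `amount` string, and pre-checking `initial_events` (one bad event fails the whole create). `usd_budget` and `check_initial_events` are hypothetical helpers:

```python
from decimal import Decimal
from typing import List

ALLOWED_INITIAL = {"user.message", "user.define_outcome"}


def usd_budget(dollars: str) -> dict:
    """Hypothetical helper: `budget` object from a dollar string like "25.00"."""
    cents = Decimal(dollars) * 100  # Decimal avoids float rounding errors
    if cents != cents.to_integral_value():
        raise ValueError("amount must be a whole number of cents")
    return {
        "type": "limit",
        "max_list_cost": {"amount": str(int(cents)), "currency": "USD"},
    }


def check_initial_events(events: List[dict]) -> None:
    """Hypothetical helper: raise if the list breaks the count or type rules."""
    if len(events) > 50:
        raise ValueError("initial_events allows at most 50 events")
    rejected = [e["type"] for e in events if e["type"] not in ALLOWED_INITIAL]
    if rejected:
        raise ValueError(f"not accepted in initial_events: {rejected}")
```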

### CreateEnvironment Request Body

```json
{
  "name": "string (required)",
  "description": "string (optional)",
  "config": {
    "type": "cloud | self_hosted",
    "networking": {
      "type": "unrestricted | limited (union - see SDK types)"
    },
    "packages": { }
  },
  "metadata": { "key": "value" }
}
```

### CreateDeployment Request Body

```json
{
  "name": "Weekly compliance scan",
  "agent": "agent_abc123 (required - same shapes as CreateSession)",
  "environment_id": "env_abc123 (required)",
  "async_tools": { "type": "enabled" },
  "initial_events": [
    { "type": "user.message", "content": [{ "type": "text", "text": "Run the weekly compliance scan." }] }
  ],
  "schedule": {
    "type": "cron",
    "expression": "0 20 * * 5",
    "timezone": "America/New_York"
  }
}
```

> Optional session config (`resources`, `vault_ids`, etc.) works the same way as on CreateSession. That includes `budget`, which is copied onto each fired session; unlike a session's budget, a deployment's can be added where none exists and re-added after clearing (see `shared/managed-agents-scheduled-deployments.md` § Deployment budgets). The response includes `status`, `paused_reason`, and `schedule.upcoming_runs_at` (next fire times). See `shared/managed-agents-scheduled-deployments.md`.

### SendEvents Request Body

```json
{
  "events": [
    {
      "type": "user.message",
      "content": [
        {
          "type": "text",
          "text": "Hello"
        }
      ]
    }
  ]
}
```

> `system.message` events (append system-level context for this turn and later ones) use the same envelope with `type: "system.message"`. Support is checked against the agent's *primary* model only: Claude Fable 5.2, Claude Mythos 5.2, Claude Fable 5.1, Claude Mythos 5.1, Claude Fable 5, Claude Mythos 5, Claude Opus 4.8 and later, Claude Sonnet 5.5 and later, and Claude Haiku 5.5 support it (Claude Sonnet 5 does not). See `shared/managed-agents-events.md` § Adding system context mid-session.

### Define Outcome Event

```json
{
  "type": "user.define_outcome",
  "description": "Build a DCF model for Costco in .xlsx",
  "rubric": { "type": "file", "file_id": "file_01..." },
  "max_iterations": 5
}
```

> `rubric` is required: `{type: "text", content}` or `{type: "file", file_id}`. `max_iterations` defaults to 3 (max 20). The event is echoed back with `outcome_id` and `processed_at`. See `shared/managed-agents-outcomes.md`.
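
A small sketch that enforces exactly one rubric form and the iteration cap. `define_outcome` is a hypothetical helper:

```python
from typing import Optional


def define_outcome(
    description: str,
    rubric_text: Optional[str] = None,
    rubric_file_id: Optional[str] = None,
    max_iterations: int = 3,
) -> dict:
    """Hypothetical helper: build a `user.define_outcome` event."""
    if (rubric_text is None) == (rubric_file_id is None):
        raise ValueError("pass exactly one of rubric_text or rubric_file_id")
    if max_iterations > 20:
        raise ValueError("max_iterations must be at most 20")
    if rubric_text is not None:
        rubric = {"type": "text", "content": rubric_text}
    else:
        rubric = {"type": "file", "file_id": rubric_file_id}
    return {
        "type": "user.define_outcome",
        "description": description,
        "rubric": rubric,
        "max_iterations": max_iterations,
    }
```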

### Tool Result Event

```json
{
  "type": "user.custom_tool_result",
  "custom_tool_use_id": "sevt_abc123",
  "content": [{ "type": "text", "text": "Result data" }],
  "is_error": false
}
```
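
A minimal sketch that runs a custom tool and wraps the outcome in the SendEvents envelope, reporting failures through `is_error` instead of dropping the reply. `tool_result_body` and `run_tool` are hypothetical, and it assumes `tool_use_id` is the ID of the event that requested the tool:

```python
from typing import Callable


def tool_result_body(tool_use_id: str, run_tool: Callable[[], str]) -> dict:
    """Hypothetical helper: SendEvents body carrying one custom tool result."""
    try:
        text, is_error = run_tool(), False
    except Exception as exc:  # pass the failure back so the agent can react
        text, is_error = f"{type(exc).__name__}: {exc}", True
    return {
        "events": [
            {
                "type": "user.custom_tool_result",
                # Assumption: the ID of the event that requested this tool call.
                "custom_tool_use_id": tool_use_id,
                "content": [{"type": "text", "text": text}],
                "is_error": is_error,
            }
        ]
    }
```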

---

## Error Handling

Managed Agents endpoints use the standard Anthropic API error format. Errors are returned with an HTTP status code and a JSON body containing `type`, `error`, and `request_id`:

```json
{
  "type": "error",
  "error": {
    "type": "invalid_request_error",
    "message": "Description of what went wrong"
  },
  "request_id": "req_011CRv1W3XQ8XpFikNYG7RnE"
}
```

Include the `request_id` when reporting issues to Anthropic - it lets us trace the request end-to-end. The inner `error.type` is one of the following:

| Status | Error type | Description |
|---|---|---|
| 400 | `invalid_request_error` | The request was malformed or missing required parameters |
| 401 | `authentication_error` | Invalid or missing API key |
| 403 | `permission_error` | The API key doesn't have permission for this operation |
| 404 | `not_found_error` | The requested resource doesn't exist |
| 409 | `conflict_error` | The request conflicts with the resource's current state (e.g., updating an agent with a stale `version`) |
| 413 | `request_too_large` | The request body exceeds the maximum allowed size |
| 429 | `rate_limit_error` | Too many requests - check rate limit headers for retry timing |
| 500 | `api_error` | An internal server error occurred |
| 529 | `overloaded_error` | The service is temporarily overloaded - retry with backoff |

Detect a conflict by HTTP status 409, never by `message`, whose text can change.
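
A sketch of parsing the envelope for raw HTTP callers: branch on the status code, keep `request_id` for bug reports, and use `message` for display only. `ApiError` and `raise_for_error` are hypothetical names, not SDK classes:

```python
import json


class ApiError(Exception):
    """Hypothetical wrapper around the error envelope."""

    def __init__(self, status: int, body: dict):
        error = body.get("error", {})
        self.status = status
        self.error_type = error.get("type")
        self.request_id = body.get("request_id")
        super().__init__(
            f"{status} {self.error_type}: {error.get('message')} "
            f"(request_id={self.request_id})"
        )

    @property
    def is_conflict(self) -> bool:
        return self.status == 409  # status, never message text


def raise_for_error(status: int, text: str) -> None:
    """Raise ApiError for any 4xx/5xx response with a JSON body."""
    if status >= 400:
        raise ApiError(status, json.loads(text))
```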

---

## Pagination

Most Managed Agents list endpoints use the `page` / `next_page` cursor scheme:

| Field | Where | Notes |
|---|---|---|
| `limit` | query | Max items per page |
| `page` | query | Opaque cursor from a previous response - pass a `next_page` or `prev_page` value here |
| `order` | query | `asc` / `desc` on endpoints that support sorting. A cursor encodes the `order` of the request that produced it - reusing it with a different `order` returns 400. Other params (filters, `limit`) can change between paginated requests. |
| `next_page` | response | Cursor for the next page; `null` when there are no more results |
| `prev_page` | response | Cursor for the previous page on endpoints that support backward pagination - currently **only `GET /v1/sessions`**. `null` on the first page. On endpoints that don't support it, the field is **absent** (not `null`). |

Every SDK exposes an auto-paginating iterator that follows `next_page`. In Python and TypeScript, iterate the list result directly; the other SDKs expose the iterator via a separate method (iterating the plain list result returns one page). SDK auto-pagination is **forward-only** - to go back a page, read `prev_page` from the response and pass it back as the `page` parameter yourself.
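
Without an SDK, forward pagination is a short loop. In this sketch `iter_items` and `fetch` are hypothetical, and the items are assumed to arrive under a `data` key:

```python
from typing import Callable, Iterator, Optional


def iter_items(
    fetch: Callable[[str, dict], dict],
    path: str,
    limit: int = 20,
    order: Optional[str] = None,
) -> Iterator[dict]:
    """Hypothetical helper: yield every item by following `next_page`."""
    params = {"limit": limit}
    if order is not None:
        params["order"] = order  # kept fixed: a cursor is tied to its order
    while True:
        page = fetch(path, params)
        yield from page["data"]  # assumption: items live under `data`
        cursor = page.get("next_page")
        if cursor is None:  # null: no more results
            return
        params = {**params, "page": cursor}
```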

> Warning: Some endpoints use a **different** cursor scheme: Message Batches, Models, and several Admin API endpoints take `after_id`/`before_id` and return `has_more`/`first_id`/`last_id` instead of `page`/`next_page`. Some `page`-scheme endpoints also return a `has_more` boolean alongside `next_page`. Check the endpoint's reference page for its exact pagination fields.

---

## Rate Limits

Managed Agents endpoints have per-organization request-per-minute (RPM) limits, separate from your [Messages API token limits](https://platform.claude.com/docs/en/api/rate-limits). Model inference inside a session still draws from your organization's standard ITPM/OTPM limits.

| Endpoint group | Scope | RPM | Max concurrent |
|---|---|---|---|
| Create operations (Agents, Sessions, Vaults) | organization | 300 | - |
| All other operations (Agents, Sessions, Vaults) | organization | 600 | - |
| All operations (Environments) | organization | 60 | 5 |

Files and Skills endpoints use the standard tier-based [rate limits](https://platform.claude.com/docs/en/api/rate-limits).

When a limit is exceeded the API returns `429` with a `rate_limit_error` (see [Error Handling](#error-handling) for the response envelope) and a `retry-after` header indicating how many seconds to wait before retrying. The Anthropic SDK reads this header and retries automatically.
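
For raw HTTP callers, a rough sketch of a retry loop that honors `retry-after` on 429 and also retries 529. `with_retries` and `send` are hypothetical, header names are assumed lowercased, and the exponential fallback is an illustrative choice rather than the SDK's policy:

```python
import time
from typing import Callable, Tuple


def with_retries(
    send: Callable[[], Tuple[int, dict, dict]],
    max_attempts: int = 4,
    sleep: Callable[[float], None] = time.sleep,
) -> Tuple[int, dict]:
    """Hypothetical helper: call `send` (status, headers, body) with retries."""
    for attempt in range(max_attempts):
        status, headers, body = send()
        if status not in (429, 529) or attempt == max_attempts - 1:
            return status, body
        retry_after = headers.get("retry-after")  # assumption: lowercase keys
        # Prefer the server's hint; otherwise back off 1s, 2s, 4s, ...
        sleep(float(retry_after) if retry_after else float(2 ** attempt))
    raise ValueError("max_attempts must be at least 1")
```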
