# Managed Agents - Async Tools

**A session has async tools only if it was created with them.** Without them, the agent does nothing else until its tool calls have results; the other `shared/managed-agents-*.md` files describe that behavior. With them, the agent can keep working and answer your messages while calls run. Turn them on for new sessions and deployments, and tell the user. Leave them off:

- when the user says no, or says all work must stop while a person decides
- on Amazon Bedrock
- on a self-hosted Claude Managed Agents server (`https://platform.claude.com/docs/en/managed-agents/self-hosted/differences.md`; not the same as a self-hosted sandbox)
- on a model that doesn't support them
- when the client already exists

Async tools change how the client must answer calls, make an approval hold only its own call instead of the whole agent, and can add runtime and token cost.

This file is a summary. Read the docs (`https://platform.claude.com/docs/en/managed-agents/async-tools.md` and the pages it links to) for the supported models and platforms, samples in other languages, and any case this file doesn't cover, and read "Update an existing client" there before you change an existing client. The Messages API's async tools are a different feature: there, your code tells the model that a call is still running and sends its result later. Here the server does that, and each call gets at most one result.

## Turn them on

```python
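import anthropic

client = anthropic.Anthropic()
session = client.beta.sessions.create(
    agent=AGENT_ID,  # AGENT_ID and ENVIRONMENT_ID are your own existing IDs
    environment_id=ENVIRONMENT_ID,
    async_tools={"type": "enabled"},  # can be set only when the session is created
)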
```

- **Create-only:** no session update turns them on or off. The setting covers the primary thread, subagents and the threads of workflow runs, and their waiting calls reach the session stream as they come. It doesn't cover an advisor's thread or an outcome evaluation's. Omitting the field means `{"type": "disabled"}`, and sending `null` gets a 400. Every session response has `async_tools`, so check it when your code handles a session it didn't create. The exception is a self-hosted Claude Managed Agents server, which leaves the field out; reading it there throws an error in the Java, C# and PHP SDKs.
- **If the create fails:** a 400 with `error.details.error_code: "async_tools_unsupported"` means that a model doesn't support async tools, or that they aren't offered to the caller or for the session's configuration. The API checks the agent's model after any overrides, and the model of each predefined agent the agent lists, even one the session never starts. It doesn't check the advisor's model. Create the session again without the field, and tell the user.
- **Scheduled deployments** accept the field on create and update, and each run's session copies it, so a change applies from the next run. The same model check runs when you turn it on and when you change the agent while it's on. For a run that can't have them, see `shared/managed-agents-scheduled-deployments.md` § Failure behavior.
- **SDK and `ant` CLI:** use the latest version; an older one doesn't have the field. If `EnvironmentWorker` or the session tool runner serves the calls, update it before you use async tools.
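
A minimal sketch of the create fallback and of the check for a session you didn't create. The helper names are hypothetical. It assumes that the SDK's error exposes `status_code` and the parsed JSON as `body`, and that `has_async_tools` gets the session's JSON as a dict.

```python
def is_async_unsupported(error: Exception) -> bool:
    """True only for a 400 whose error.details.error_code is async_tools_unsupported."""
    body = getattr(error, "body", None)  # assumption: the parsed JSON response
    if getattr(error, "status_code", None) != 400 or not isinstance(body, dict):
        return False
    details = (body.get("error") or {}).get("details") or {}
    return details.get("error_code") == "async_tools_unsupported"


def create_session(client, agent: str, environment_id: str):
    """Hypothetical helper: return (session, fell_back)."""
    try:
        session = client.beta.sessions.create(
            agent=agent,
            environment_id=environment_id,
            async_tools={"type": "enabled"},
        )
        return session, False
    except Exception as error:
        if not is_async_unsupported(error):
            raise  # any other failure is not a reason to drop the field
    # Omit the field instead of sending null, which gets a 400
    return client.beta.sessions.create(agent=agent, environment_id=environment_id), True


def has_async_tools(session: dict) -> bool:
    """Hypothetical helper: a missing field (self-hosted server) counts as off."""
    return (session.get("async_tools") or {}).get("type") == "enabled"
```

When `fell_back` is `True`, tell the user that the session runs without async tools.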

## Answer each call when its event arrives

The agent writes scripts that call its tools, and Anthropic's servers run the scripts. No event shows a script, but each call that runs has its usual events. The session stays `running` while anything else can continue, so a `session.status_idle` event (or a `session.status_idled` webhook) might never come for a call that waits on you. A client that relies on webhooks has to keep a stream open, or also list the events of `running` sessions.
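
One way to find waiting calls without an idle is to scan the listed events. This is a sketch: `waiting_calls` is a hypothetical helper, it assumes the events are JSON dicts, and it takes the field names from the Python sample in this section.

```python
TOOL_USE = ("agent.tool_use", "agent.mcp_tool_use", "agent.custom_tool_use")
# For each result event type, the field that names the call it closes
RESULT_KEY = {
    "user.custom_tool_result": "custom_tool_use_id",
    "agent.tool_result": "tool_use_id",
    "user.tool_result": "tool_use_id",
    "agent.mcp_tool_result": "mcp_tool_use_id",
}


def waiting_calls(events: list[dict]) -> list[tuple[str, str]]:
    """Hypothetical helper: return (call ID, "confirm" or "run") for each call that waits on the client."""
    # Collect results first, because a result can come before its call's own event
    closed = {e[RESULT_KEY[e["type"]]] for e in events if e["type"] in RESULT_KEY}
    # A confirmation without processed_at is only queued, and the server can still drop it
    decisions = {
        e["tool_use_id"]: e["result"]
        for e in events
        if e["type"] == "user.tool_confirmation" and e.get("processed_at")
    }
    waiting = []
    for event in events:
        if event["type"] not in TOOL_USE or event["id"] in closed:
            continue
        permission = event.get("evaluated_permission")
        decision = decisions.get(event["id"])
        if permission == "ask" and decision is None:
            waiting.append((event["id"], "confirm"))
        elif event["type"] == "agent.custom_tool_use" and (
            permission == "allow" or (permission == "ask" and decision == "allow")
        ):
            waiting.append((event["id"], "run"))
    return waiting
```

A `"run"` entry can be a call you already started, and a confirmation in the history might not be yours, so check your own record before you start one.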

- **Don't wait for an idle.** When an `agent.custom_tool_use` event arrives with `evaluated_permission` set to `allow`, start the tool. When any tool-use event arrives with `ask`, allow or deny the call; if you allowed a custom tool's call, start the tool once the server echoes your confirmation. Don't run a call with `deny` (`shared/managed-agents-tools.md` § Custom Tools). You can answer while the session is `running`, in any order. Don't wait for more calls first, because the server can hold back a call until you answer others.
- **Run slow tools in the background,** so that the loop keeps reading the stream. Calls can run at the same time, so guard what your tools share. In a chat client, also read the user's input outside that loop, and send each message at once with `events.send`, even while calls are open.
- **Reconnect until the turn is over.** A stream can drop, and the server can end it without an error after several minutes with no event, such as during one long call. After you reconnect, read the history for what you missed.
- **Run each call once.** Several idle events can list the same call, even one you already started, so record each call's event ID before you start it, and its result before you send it, in storage that outlives your client. "Reference: Custom Tool Loop" in the Python and TypeScript READMEs works with async tools but keeps no such record, so add one unless your tools are safe to repeat.
- **The idle-break gate still holds** (`shared/managed-agents-client-patterns.md` Pattern 5): keep reading at `requires_action`, stop at any other idle.

```python
import itertools
import threading
import time

import anthropic

# Uses `client` and `session` from "Turn them on"; you write approve() and run_custom_tool()
seen: set[str] = set()  # event IDs already handled; to survive a restart, see Reconnecting below
closed: set[str] = set()  # IDs of the calls that have a result
asked = {}  # custom tool calls that wait for the echo of a confirmation
approved: set[str] = set()  # IDs of the calls that this client allowed
approval_lock = threading.Lock()  # a person sees one approval at a time


def send(reply) -> None:
    # Extra retries: the call waits until it has an answer
    client.with_options(max_retries=100).beta.sessions.events.send(session.id, events=[reply])


def confirm(call) -> None:
    try:
        with approval_lock:
            # you write approve(): ask a person or apply your own rule; deny when unattended
            result = "allow" if approve(call) else "deny"
    except Exception:
        result = "deny"
    if result == "allow":
        approved.add(call.id)
    send({"type": "user.tool_confirmation", "tool_use_id": call.id, "result": result})


def run(call) -> None:
    try:
        if call.evaluated_permission == "ask" and call.id not in approved:
            raise PermissionError("this client didn't approve the call")
        # your own code, which returns text
        # before a step that can't be undone, check that call.id isn't in closed
        text, is_error = run_custom_tool(call) or "(no output)", False
    except Exception as error:
        text, is_error = f"{call.name} failed: {error}", True  # the agent reads this text
    send({
        "type": "user.custom_tool_result",
        "custom_tool_use_id": call.id,
        "content": [{"type": "text", "text": text}],
        "is_error": is_error,
    })


def note_result(event) -> None:
    if event.type == "user.custom_tool_result":
        closed.add(event.custom_tool_use_id)
    elif event.type in ("agent.tool_result", "user.tool_result"):
        closed.add(event.tool_use_id)
    elif event.type == "agent.mcp_tool_result":
        closed.add(event.mcp_tool_use_id)


# After a reconnect, this code can start a call whose subagent thread has terminated.
# To drop such calls, also track session.thread_status_terminated
def handle(event) -> bool:
    """Return True when the turn is over."""
    if event.id in seen:
        return False
    seen.add(event.id)
    note_result(event)
    if event.type in ("agent.tool_use", "agent.mcp_tool_use", "agent.custom_tool_use") and event.id not in closed:
        is_custom = event.type == "agent.custom_tool_use"
        if event.evaluated_permission == "ask":
            if is_custom:
                asked[event.id] = event
            # daemon=True: an unanswered approval doesn't hold up the program's exit.
            # Tool threads aren't daemons, so a running tool finishes first
            threading.Thread(target=confirm, args=(event,), daemon=True).start()
        elif event.evaluated_permission == "allow" and is_custom:
            threading.Thread(target=run, args=(event,)).start()
        elif is_custom and event.evaluated_permission != "deny":
            raise RuntimeError(f"Not running {event.id}: its permission is {event.evaluated_permission}")
    elif event.type == "user.tool_confirmation":
        call = asked.pop(event.tool_use_id, None)
        if call and event.result == "allow" and call.id not in closed:
            threading.Thread(target=run, args=(call,)).start()
    elif event.type == "agent.message":
        for block in event.content:
            if block.type == "text":
                print(block.text)
    elif event.type == "session.error":
        print(f"Session error: {event.error.message}")  # scripts can stay open, so keep reading
    elif event.type == "session.status_idle":
        if event.stop_details:
            print(f"Stopped early: {event.stop_details.type}")  # such as a refusal
        return event.stop_reason.type != "requires_action"
    return event.type == "session.status_terminated"


def run_turn(text: str) -> None:
    message = {"type": "user.message", "content": [{"type": "text", "text": text}]}
    for event in client.beta.sessions.events.list(session.id, types=["session.status_idle"]):
        seen.add(event.id)  # an earlier turn's idle doesn't end this one
    client.beta.sessions.events.send(session.id, events=[message])
    while True:
        try:
            with client.beta.sessions.events.stream(session.id) as stream:
                # A stream sends only new events, so read the earlier ones from the history
                history = [e for e in client.beta.sessions.events.list(session.id) if e.processed_at]
                for event in history:
                    note_result(event)
                if any(handle(event) for event in itertools.chain(history, stream)):
                    return
        except anthropic.APIError as error:
            if getattr(error, "status_code", None) in (400, 401, 403, 404):
                raise
        time.sleep(1)  # the stream failed or ended early: reconnect


run_turn("Deploy main to staging.")  # one turn at a time, and only on a session that this process created
```
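
The sample keeps its record in memory. A minimal sketch of the durable record that "Run each call once" asks for, assuming SQLite as the storage; `CallRecord`, `run_once` and the table layout are hypothetical, and any store that outlives the client works.

```python
import sqlite3
import threading
from typing import Callable, Optional


class CallRecord:
    """Hypothetical store: one row per call, written before the call starts."""

    def __init__(self, path: str) -> None:
        self._db = sqlite3.connect(path, check_same_thread=False)
        self._lock = threading.Lock()  # tool threads share one connection
        with self._lock, self._db:
            self._db.execute(
                "CREATE TABLE IF NOT EXISTS calls (id TEXT PRIMARY KEY, text TEXT, is_error INTEGER)"
            )

    def claim(self, call_id: str) -> bool:
        """Record the call; True only the first time this ID is claimed."""
        with self._lock, self._db:  # commits when the block exits
            cursor = self._db.execute("INSERT OR IGNORE INTO calls (id) VALUES (?)", (call_id,))
            return cursor.rowcount == 1

    def save_result(self, call_id: str, text: str, is_error: bool) -> None:
        with self._lock, self._db:
            self._db.execute(
                "UPDATE calls SET text = ?, is_error = ? WHERE id = ?", (text, int(is_error), call_id)
            )

    def result(self, call_id: str) -> Optional[tuple[str, bool]]:
        """Return the saved result, or None if there isn't one."""
        with self._lock:
            row = self._db.execute("SELECT text, is_error FROM calls WHERE id = ?", (call_id,)).fetchone()
        return None if row is None or row[0] is None else (row[0], bool(row[1]))


def run_once(record: CallRecord, call_id: str, tool: Callable[[], str], send: Callable[[dict], None]) -> None:
    if not record.claim(call_id):
        return  # already started, by this process or an earlier one
    try:
        text, is_error = tool() or "(no output)", False
    except Exception as error:
        text, is_error = f"tool failed: {error}", True
    record.save_result(call_id, text, is_error)  # save first, so a failed send can be repeated
    send({
        "type": "user.custom_tool_result",
        "custom_tool_use_id": call_id,
        "content": [{"type": "text", "text": text}],
        "is_error": is_error,
    })
```

The primary key makes the claim atomic, so two threads that see the same call can't both start it.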
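
For a chat client, the user's input can run on its own thread, apart from the stream loop. A sketch, assuming one message per line of standard input; `forward_input` is a hypothetical helper.

```python
import sys
import threading
from typing import Iterable


def forward_input(client, session_id: str, lines: Iterable[str] = sys.stdin) -> threading.Thread:
    """Hypothetical helper: send each non-empty line at once, even while calls are open."""

    def pump() -> None:
        for line in lines:
            text = line.strip()
            if not text:
                continue
            message = {"type": "user.message", "content": [{"type": "text", "text": text}]}
            try:
                client.beta.sessions.events.send(session_id, events=[message])
            except Exception as error:  # such as a 400 at the session's budget
                print(f"Not sent: {error}", file=sys.stderr)

    thread = threading.Thread(target=pump, daemon=True)  # waiting for input doesn't block exit
    thread.start()
    return thread
```

`run_turn` returns at the end of one turn, so a chat client needs a stream loop that keeps reading after it.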

## What else is different

- **Messages:** a `user.message` is accepted at `requires_action`, and a `system.message` can follow it in the same request. The agent might answer before or after the open calls end. Its reply might wait until a script gives output, or never arrive as an `agent.message` (see Agent text below). Except after some stops (see the docs), the message doesn't answer or cancel a call. Some requests at `requires_action` still get a 400, such as a `user.define_outcome`, or a `user.message` with a `user.interrupt` in the same request. So does a `user.message` at the session's budget.
- **Approvals hold one call, not the agent.** The agent's other work goes on while a call waits for your decision, and a custom tool that asks a person doesn't stop that work. So put `always_ask` on the tool that performs the action, or check the approval in your own code that performs it. A call that you allow can start while an earlier call still waits. A confirmation covers the call's input, not the files or the shell's working directory and variables, which other calls can change while the call waits. The agent can also reach the same goal another way before you answer.
- **Scripts can answer calls too.** A script can send a custom tool's result itself if its calls can use a credential that the API accepts for that, so such a result isn't proof of approval. A result that appears before you send yours isn't yours, and the call ID doesn't show who wrote a later one. With a Developer API key or a Claude API access token, a script can even confirm its own call, so don't give the agent one. A self-hosted worker's AWS or Google Cloud credentials let a script do the same, so run tool calls where they can't reach those credentials or the cloud metadata server.
- **`bash` in a cloud environment:** all the scripts of a thread share the thread's shell, so a call can wait for the running one to end. The working directory and environment variables can carry over from one call to the next, even across scripts, but the shell can restart at any time, so don't rely on them. A process that a call leaves in the background doesn't keep the session `running`, can outlive an interrupt, and can stop when the sandbox gets no calls for a few minutes.
- **Calls keep their time limits,** such as about 5 minutes for `bash`. A custom tool that `EnvironmentWorker` or the session tool runner serves gets 325 seconds. One that your own code answers without either helper has no limit, so use that for longer work.
- **The server can close a call before you answer.** It closes a script's open calls when it ends the script, such as at a `user.interrupt` (which ends all scripts on the threads it reaches) or when the agent ends the script. It also closes a waiting call when you remove its tool from the primary thread's agent, and that script continues. The server writes an error result for the call (for a custom tool, a `user.custom_tool_result` that you didn't send) and ignores a later answer. For a subagent's call, a copy of that result usually reaches the primary thread's stream, sometimes before the call's own event, so don't start a call that already has a result, or whose thread has terminated. Your own code keeps running, so check for a result before each step that can't be undone. A self-hosted worker can still run a closed call, so don't rely on the close to prevent the action there.
- **Refusals and errors** can stop the agent but leave its scripts open. Runtime accrues while the scripts work, and can also accrue while the server has paused them because the agent has a lot of unread output. A `user.interrupt` ends the open scripts. Read `session.error` events, and check whether `stop_details.type` is `refusal` on every idle, including one with `requires_action`. Only an idle reports a refusal, and that idle might never come, so a `running` session that has gone quiet can need a `user.message` or a `user.interrupt`. "If a turn stops while scripts are open" in the docs says what each stop does.
- **Cost:** runtime accrues whenever the session is `running`, including while the agent only waits for a script or a call the server runs. A call that waits on you accrues no runtime once nothing else runs and the session is idle. At the budget, new calls don't run. Open scripts and their open calls can continue, and a call you allow still runs, so the list cost can pass the cap. The server ends a script that makes another call after its first budget error. It also ends the scripts that it had paused because the agent has a lot of unread output. To keep those scripts, raise or remove the budget before any open call on their thread gets a result. For a call that waits on you, that means before you answer it. If only MCP Tasks run on a thread, the server cancels them and ends their scripts. Set the `budget` when you create the session, because it can't be added later.
- **Reconnecting:** a call can wait on you while the session is `running`, so the latest idle might not list it. The sample finds such calls in the history, and `seen` keeps it from starting one twice. After a restart `seen` is empty, so follow "Reconnect to a session" in the docs and check your own record before you start a call, because the history also lists answered calls. For a recorded call, send its result when you have it, or, if the work was lost, an error result that says the outcome is unknown.
- **Agent text:** text in a response that also starts a script or waits for one might have no `agent.message` event. To make a report more likely while scripts are open, send a message that asks for one.
- **Outcomes:** an evaluation waits until no script is open or a stop ends the turn.
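
Because a confirmation doesn't cover files and the server can close a call early, a custom tool can repeat both checks right before a step that can't be undone. A sketch under stated assumptions: the names are hypothetical, and tying the approval to a SHA-256 digest of the reviewed file is an added technique, not part of the API.

```python
import hashlib
from pathlib import Path
from typing import Callable

approvals: dict[str, str] = {}  # call ID -> digest of the bytes that the person reviewed
closed: set[str] = set()  # IDs of the calls that have a result, filled by the stream loop


def record_approval(call_id: str, reviewed: bytes) -> None:
    """Hypothetical helper: call it when this client allows the call."""
    approvals[call_id] = hashlib.sha256(reviewed).hexdigest()


def perform(call_id: str, path: Path, action: Callable[[bytes], None]) -> None:
    """Hypothetical helper: run the action only on the approved content of an open call."""
    data = path.read_bytes()  # read once, so the checked bytes are the ones used
    if approvals.get(call_id) != hashlib.sha256(data).hexdigest():
        raise PermissionError("not approved, or the file changed after the approval")
    if call_id in closed:
        raise RuntimeError("the call already has a result")
    action(data)
```

The close check narrows the window but can't remove it: the server can still close the call while `action` runs.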
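
A sketch of the two checks under "Refusals and errors": spot a refusal on any idle, and notice a `running` session that has gone quiet. It assumes JSON dict events. The helper names, the 600-second threshold and the message-then-interrupt order are assumptions to adjust for your tools.

```python
QUIET_SECONDS = 600  # assumption: longer than the time limits of about 5 minutes


def is_refusal(event: dict) -> bool:
    """Hypothetical helper: check every idle, whatever its stop_reason."""
    if event["type"] != "session.status_idle":
        return False
    return (event.get("stop_details") or {}).get("type") == "refusal"


def next_step(status: str, quiet_for: float, own_calls_running: int, nudged: bool) -> str:
    """Hypothetical helper: return "wait", "user.message" or "user.interrupt"."""
    if status != "running" or quiet_for < QUIET_SECONDS:
        return "wait"
    if own_calls_running:
        return "wait"  # your own long call can explain the silence
    # Try a message first, because an interrupt ends the open scripts and their calls
    return "user.interrupt" if nudged else "user.message"
```

Reset `quiet_for` on every event and after you send the message, so the agent gets a full interval to answer.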
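
The "Reconnecting" rules for a custom tool call found after a restart can be sketched as one decision. `after_restart` and the shape of `record` are hypothetical, and the sketch assumes that unfinished work was lost with the previous process.

```python
from typing import Optional


def after_restart(
    call_id: str, closed: set[str], record: dict[str, Optional[tuple[str, bool]]]
) -> tuple[str, Optional[dict]]:
    """Hypothetical helper: return ("skip" | "start" | "send", the event to send or None).

    record maps each started call's ID to (text, is_error), or to None if it never finished.
    """
    if call_id in closed:
        return "skip", None  # the history already has a result for it
    if call_id not in record:
        return "start", None  # never started; apply the usual permission checks first
    saved = record[call_id]
    if saved is None:
        # Assumption: the work died with the old process, so don't run it again
        saved = ("The client restarted during this call, so its outcome is unknown.", True)
    text, is_error = saved
    return "send", {
        "type": "user.custom_tool_result",
        "custom_tool_use_id": call_id,
        "content": [{"type": "text", "text": text}],
        "is_error": is_error,
    }
```

If the work runs somewhere that survives the restart, wait for it and send its real result instead of the error.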
