# Managed Agents - Common Client Patterns

Patterns you'll write on the client side when driving a Managed Agent session, grounded in working SDK examples.

Code samples are TypeScript - other languages follow the same shape; see `{lang}/managed-agents/README.md` (cURL: `curl/managed-agents.md`) for equivalents.

---

## 1. Lossless stream reconnect

**Problem:** SSE has no replay. If the connection drops mid-session, a naive reconnect re-opens the stream from "now" and you silently miss every event emitted in between.

**Solution:** on reconnect, open the stream first, fetch the full event history via `events.list()` *before* consuming that stream, and dedupe on event ID as the live stream catches up.

```ts
const seenEventIds = new Set<string>()
const stream = await client.beta.sessions.events.stream(session.id)

// Stream is now open and buffering server-side. Read history first.
for await (const event of client.beta.sessions.events.list(session.id)) {
  if (!event.processed_at) continue // still queued: the stream sends it once it's processed
  seenEventIds.add(event.id)
  handle(event)
}

// Tail the live stream. Dedupe only gates handle() - terminal checks must run
// even for already-seen events, or a terminal event that was in the history
// response gets skipped by `continue` and the loop never exits.
for await (const event of stream) {
  if (!('id' in event)) continue // live previews have no id
  if (!seenEventIds.has(event.id)) {
    seenEventIds.add(event.id)
    handle(event)
  }
  if (event.type === 'session.status_terminated') break
  if (event.type === 'session.status_idle' && event.stop_reason.type !== 'requires_action') break
}
```

Run this again whenever the stream throws or ends before one of the two breaks: the server can end a quiet stream with no error. A session status of `idle` alone doesn't mean the turn is over, so go by the `stop_reason` of the latest idle event. For tool calls found in the history, skip any that already have a result or that your own record shows you started, and answer the rest. With async tools, see `shared/managed-agents-async-tools.md` -> Reconnecting.
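
A minimal sketch of those two history checks for custom tools, assuming the history is ordered oldest-first. `planReconnect`, `startedByMe` (your own record of call IDs you began), and the trimmed `HistoryEvent` type are hypothetical, not SDK names; calls still waiting on a confirmation are left to Pattern 4.

```ts
// Assumption: trimmed-down event shape with only the fields this sketch reads.
type HistoryEvent = {
  id: string
  type: string
  evaluated_permission?: string
  custom_tool_use_id?: string
  stop_reason?: { type: string }
}

// Hypothetical helper: decide what to do after reading the history (oldest-first).
function planReconnect(history: HistoryEvent[], sessionStatus: string, startedByMe: Set<string>) {
  const answered = new Set<string>()
  let lastStop: string | undefined
  let terminated = false
  for (const e of history) {
    if (e.type === 'user.custom_tool_result' && e.custom_tool_use_id) answered.add(e.custom_tool_use_id)
    if (e.type === 'session.status_idle') lastStop = e.stop_reason?.type
    if (e.type === 'session.status_terminated') terminated = true
  }

  // `idle` only counts as finished when the latest idle isn't waiting on you.
  const turnOver =
    terminated || (sessionStatus === 'idle' && lastStop !== undefined && lastStop !== 'requires_action')

  // Allowed calls with no result yet that this client hasn't already started.
  const toRun = history
    .filter(e => e.type === 'agent.custom_tool_use' && e.evaluated_permission === 'allow')
    .filter(e => !answered.has(e.id) && !startedByMe.has(e.id))
    .map(e => e.id)

  return { turnOver, toRun }
}
```

If `turnOver` is true, skip tailing the stream: an idle or terminated event emitted before the stream opened won't be replayed, so the loop would have nothing to break on.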

---

## 2. `processed_at` - queued vs processed

Every event on the stream carries `processed_at` (ISO 8601), set when the event finishes processing. For client-sent events (`user.message`, `user.interrupt`) it's `null` while the event is queued behind earlier ones, and populated once the agent processes it - so the same event appears on the stream twice, once with `null` and once with a timestamp. (Exception: a `user.interrupt` sent while the session is paused at its budget is accepted and ignored - it never appears at all; see `shared/managed-agents-events.md` § Reaching a session budget.)

**Three event types skip the queued phase:** `user.define_outcome`, `user.custom_tool_result`, and `user.tool_result` are processed on receipt and echoed back with `processed_at` already populated. A pending -> acknowledged UI that assumes "first sighting is always `null`" will never clear for these - treat a populated `processed_at` on first sighting as immediately acknowledged.

```ts
for await (const event of stream) {
  if (event.type === 'user.message') {
    if (event.processed_at == null) onQueued(event.id)
    else onProcessed(event.id, event.processed_at)
  }
}
```

Use this to drive pending -> acknowledged UI state for anything you send. How you map a locally-rendered optimistic message to the server-assigned `event.id` is application-specific (typically via the return value of `events.send()` or FIFO ordering).
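
One way the FIFO option could look, assuming this client is the only sender of `user.message` and that echoes arrive in send order. `OptimisticTracker`, `localId`, and `EchoEvent` are hypothetical names for illustration.

```ts
// Assumption: trimmed-down event shape with only the fields this sketch reads.
type EchoEvent = { id: string; type: string; processed_at: string | null }
type UiState = 'pending' | 'acknowledged'

// Hypothetical helper: pair local message IDs with server event IDs in FIFO order.
class OptimisticTracker {
  private unmatched: string[] = []
  private localByEventId = new Map<string, string>()
  private states = new Map<string, UiState>()

  // Call when you render the message locally and send it.
  sent(localId: string): void {
    this.unmatched.push(localId)
    this.states.set(localId, 'pending')
  }

  // Call for every event on the stream.
  observe(event: EchoEvent): void {
    if (event.type !== 'user.message') return
    let localId = this.localByEventId.get(event.id)
    if (localId === undefined) {
      localId = this.unmatched.shift() // first sighting: oldest unmatched message
      if (localId === undefined) return // nothing local to pair it with
      this.localByEventId.set(event.id, localId)
    }
    // Depends only on processed_at, never on having seen a null first.
    if (event.processed_at != null) this.states.set(localId, 'acknowledged')
  }

  state(localId: string): UiState | undefined {
    return this.states.get(localId)
  }
}
```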

---

## 3. Interrupt a running session

Send `user.interrupt` as a normal event. The session keeps running until it reaches a safe boundary, then goes idle.

```ts
await client.beta.sessions.events.send(session.id, {
  events: [{ type: 'user.interrupt' }],
})

// Drain until the session is truly done - see Pattern 5 for the full gate.
for await (const event of stream) {
  if (event.type === 'session.status_terminated') break
  if (
    event.type === 'session.status_idle' &&
    event.stop_reason.type !== 'requires_action'
  ) break
}
```

Reference: `interrupt.ts` - sends the interrupt the moment it sees `span.model_request_start`, drains to idle, then verifies via `sessions.retrieve()`.
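
A sketch of that flow written from the description alone, not the contents of `interrupt.ts`. `interruptOnFirstRequest` is hypothetical, and `sendInterrupt` / `getStatus` are assumed wrappers around `events.send()` and `sessions.retrieve()`.

```ts
// Assumption: trimmed-down event shape with only the fields this sketch reads.
type StreamEvent = { type: string; stop_reason?: { type: string } }

// Hypothetical helper: interrupt once, drain to the gate, then report the queryable status.
async function interruptOnFirstRequest(
  stream: AsyncIterable<StreamEvent>,
  sendInterrupt: () => Promise<void>,
  getStatus: () => Promise<string>,
): Promise<string> {
  let sent = false
  for await (const event of stream) {
    if (!sent && event.type === 'span.model_request_start') {
      sent = true // later model requests must not trigger a second interrupt
      await sendInterrupt()
    }
    if (event.type === 'session.status_terminated') break
    if (event.type === 'session.status_idle' && event.stop_reason?.type !== 'requires_action') break
  }
  return getStatus()
}
```

The returned status can briefly lag the idle event (Pattern 6), so don't treat a single `running` as a failed interrupt.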

---

## 4. `tool_confirmation` round-trip

A call evaluates to `ask` when the tool has `permission_policy: { type: 'always_ask' }`, or when it has `{ type: 'auto' }` and the server reached no determination. The `agent.tool_use` / `agent.mcp_tool_use` / `agent.custom_tool_use` event then carries `evaluated_permission === 'ask'` and the session goes idle waiting for a decision (with async tools, only the call waits, and the idle might not come: `shared/managed-agents-async-tools.md`). Respond with `user.tool_confirmation`.

```ts
for await (const event of stream) {
  if (
    (event.type === 'agent.tool_use' || event.type === 'agent.mcp_tool_use' || event.type === 'agent.custom_tool_use') &&
    event.evaluated_permission === 'ask'
  ) {
    await client.beta.sessions.events.send(session.id, {
      events: [{
        type: 'user.tool_confirmation',
        tool_use_id: event.id,         // not a toolu_ id - use event.id
        result: (await approve(event)) ? 'allow' : 'deny', // you write approve(): ask a person or apply your own rule; deny when unattended
        // deny_message: '...',        // optional, only with result: 'deny'
      }],
    })
  }
}
```

Key points:
- `tool_use_id` is `event.id` (typically `sevt_...`), **not** a `toolu_...` ID.
- `result` is `'allow' | 'deny'`. Use `deny_message` to tell the model *why* you denied - it gets surfaced back to the agent.
- Multiple pending tools: respond once per tool-use event with `evaluated_permission === 'ask'`.
- A custom tool's call that you allow is still yours to run: `shared/managed-agents-tools.md` § Custom Tools.
- Gate on `evaluated_permission === 'ask'`, not on the policy you configured - it covers `always_ask` and `auto`-indeterminate alike. Calls the server **denies** under `auto` (`evaluated_permission === 'deny'`, `evaluation.evaluated_permission.reason_code` `'high_risk'` or `'indeterminate'`) never enter this flow: the agent gets an error tool result and the session keeps running; sending a confirmation for one is a 400.
- Log `event.evaluation` for audit (`type` + `reason_code`), and tolerate a `type` or `reason_code` you don't recognize - branch on known values, pass unknown ones through.
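
The points above can be sketched as two small helpers. `buildConfirmation` and `auditLine` are hypothetical, and the `evaluation` shape is an assumption pieced together from the fields named in this section, so check it against the SDK types.

```ts
// Assumption: trimmed-down event shape; the nesting under `evaluation` is inferred.
type ToolUseEvent = {
  id: string
  type: string
  evaluated_permission?: string
  evaluation?: { type?: string; evaluated_permission?: { reason_code?: string } }
}
type Confirmation = {
  type: 'user.tool_confirmation'
  tool_use_id: string
  result: 'allow' | 'deny'
  deny_message?: string
}

const TOOL_USE_TYPES = ['agent.tool_use', 'agent.mcp_tool_use', 'agent.custom_tool_use']

// Hypothetical helper: returns null for anything that must not be confirmed.
function buildConfirmation(event: ToolUseEvent, approved: boolean, why?: string): Confirmation | null {
  if (!TOOL_USE_TYPES.includes(event.type) || event.evaluated_permission !== 'ask') return null
  if (approved) return { type: 'user.tool_confirmation', tool_use_id: event.id, result: 'allow' }
  const denial: Confirmation = { type: 'user.tool_confirmation', tool_use_id: event.id, result: 'deny' }
  if (why) denial.deny_message = why // only ever set on a deny
  return denial
}

// Hypothetical helper: log values verbatim so unrecognized ones pass through.
function auditLine(event: ToolUseEvent): string {
  const kind = event.evaluation?.type ?? 'none'
  const reason = event.evaluation?.evaluated_permission?.reason_code ?? 'none'
  return `${event.id} permission=${event.evaluated_permission ?? 'none'} type=${kind} reason=${reason}`
}
```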

Reference: `tool-permissions.ts`.

---

## 5. Correct idle-break gate

Do not break on `session.status_idle` alone. The session goes idle transiently - e.g. between parallel tool executions, or while waiting for a `user.tool_confirmation` or `user.custom_tool_result`. Break on `session.status_terminated`, or on an idle whose `stop_reason` is anything other than `requires_action`. That includes `budget_reached`, which only a budget update can resume, so break unless you intend to change or remove the budget.

```ts
for await (const event of stream) {
  handle(event)
  if (event.type === 'session.status_terminated') break
  if (event.type === 'session.status_idle') {
    if (event.stop_reason.type === 'requires_action') continue // waiting on you - handle it
    break // end_turn, retries_exhausted, or budget_reached - see list below
  }
}
```

`stop_reason.type` values on `session.status_idle`:
- `requires_action` - agent is waiting on a client-side event (tool confirmation, custom tool result). Handle it, don't break. **Self-hosted exception:** if the session went `requires_action`-idle with no pending `agent.tool_use` / `agent.mcp_tool_use` (`ask`) or `agent.custom_tool_use` to answer, the worker failed the claimed work item (typically a memory-store mount error, logged only on the worker host). Don't `continue` forever on that - surface it, fix the host, and send `user.interrupt` to re-queue the work (`shared/managed-agents-self-hosted-sandboxes.md` § Memory stores -> Troubleshooting).
- `retries_exhausted` - terminal failure. Break, then check `sessions.retrieve()` for the error state.
- `end_turn` - normal completion.
- `budget_reached` - the session hit its spend cap and paused. Not terminal and not resumable by any event: change (typically raise) or remove the session's `budget` to resume, or treat it as done. A `session.usage` event with the final cost immediately precedes this idle. See `shared/managed-agents-core.md` § Session budgets.
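
The list above can be sketched as one decision function. `classifyIdle`, the action names, and `pendingCalls` (your own count of unanswered `ask` calls and custom tool calls) are hypothetical; an unrecognized `stop_reason` is assumed to end the turn, matching the gate in the loop.

```ts
// Hypothetical action names - not part of the API.
type IdleAction = 'answer_pending' | 'worker_failed' | 'check_error' | 'budget_paused' | 'done'

function classifyIdle(stopReason: string, pendingCalls: number, selfHosted: boolean): IdleAction {
  switch (stopReason) {
    case 'requires_action':
      // Self-hosted with nothing to answer: the worker failed the work item.
      return selfHosted && pendingCalls === 0 ? 'worker_failed' : 'answer_pending'
    case 'retries_exhausted':
      return 'check_error' // break, then read the error via sessions.retrieve()
    case 'budget_reached':
      return 'budget_paused' // only a budget change or removal resumes it
    default:
      return 'done' // end_turn, or (assumption) a value this code doesn't know
  }
}
```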

---

## 6. Post-idle status-write race

The SSE stream emits `session.status_idle` slightly before the session's queryable status reflects it. Clients that break on idle and immediately call `sessions.delete()` or `sessions.archive()` intermittently get a 400 with "cannot delete/archive while running."

If the user asked you to delete or archive the session, poll first:

```ts
let s
for (let i = 0; i < 10; i++) {
  s = await client.beta.sessions.retrieve(session.id)
  if (s.status !== 'running') break
  await new Promise(r => setTimeout(r, 200))
}
if (s?.status !== 'running') {
  await client.beta.sessions.archive(session.id)
} // else: still running after 2s - don't archive, let it settle or escalate
```

While a workflow run is open, the status is not enough: an archive or a delete might return a 400 even when the session is `idle`, and an archive that succeeds ends the run. Before either, ask the agent to stop its runs, or wait until each run has ended (`shared/managed-agents-multiagent.md` § While a run is open).
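
A minimal sketch that polls both conditions. `waitUntilSettled` is hypothetical, `getStatus` is an assumed wrapper around `sessions.retrieve()`, and `countOpenRuns` stands in for however your client tracks runs that haven't ended.

```ts
// Hypothetical helper: true once the session isn't running and no workflow run is open.
async function waitUntilSettled(
  getStatus: () => Promise<string>,
  countOpenRuns: () => Promise<number>, // assumption: supplied by your own run tracking
  attempts = 10,
  delayMs = 200,
): Promise<boolean> {
  for (let i = 0; i < attempts; i++) {
    if ((await getStatus()) !== 'running' && (await countOpenRuns()) === 0) return true
    await new Promise(r => setTimeout(r, delayMs))
  }
  return false // not settled in time - don't archive or delete
}
```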

---

## 7. Stream-first, then send

Always open the stream **before** sending the kickoff event. Otherwise the agent may start emitting events before your consumer is attached, and since SSE has no replay, you'll miss them.

```ts
const stream = await client.beta.sessions.events.stream(session.id)
await client.beta.sessions.events.send(session.id, {
  events: [{ type: 'user.message', content: [{ type: 'text', text: 'Hello' }] }],
})
for await (const event of stream) { /* ... */ }
```

---

## 8. File-mount gotchas

**The mounted resource has a different `file_id` than the file you uploaded.** Session creation makes a session-scoped copy.

```ts
const uploaded = await client.beta.files.upload({ file })
// uploaded.id         -> the original file
const session = await client.beta.sessions.create({
  /* ... */
  resources: [{ type: 'file', file_id: uploaded.id, mount_path: '/data.csv' }],
})
// session.resources[0].file_id !== uploaded.id  <- different IDs
```

The original stays until you delete it (`files.delete(uploaded.id)`); the session-scoped copy is garbage-collected with the session. `mount_path` must be absolute - see `shared/managed-agents-environments.md`.
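
A sketch that guards both gotchas on the client. `fileResource` and `pairFileIds` are hypothetical.

```ts
type FileResource = { type: 'file'; file_id: string; mount_path: string }

// Hypothetical helper: reject a relative mount_path before calling the API.
function fileResource(fileId: string, mountPath: string): FileResource {
  if (!mountPath.startsWith('/')) throw new Error(`mount_path must be absolute: ${mountPath}`)
  return { type: 'file', file_id: fileId, mount_path: mountPath }
}

// Hypothetical helper: remember which ID is yours to delete.
function pairFileIds(requested: FileResource[]) {
  return requested.map((r) => ({
    mountPath: r.mount_path,
    originalId: r.file_id, // pass this one to files.delete() when you're done with it
  }))
}
```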

---

## 9. Secrets for non-MCP APIs and CLIs - keep them host-side via custom tools

**Problem:** you want the agent to call a third-party API or run a CLI that needs a secret (API key, token, service-account credential), but you can't or don't want to hand the secret to a vault.

**First check:** for cloud environments, the first-class answer is now a vault `environment_variable` credential - the agent's shell sees an opaque placeholder and the real secret is substituted at egress. See `shared/managed-agents-tools.md` -> Vaults. Use this pattern instead when that doesn't fit: **self-hosted sandboxes** (env-var credentials not yet supported there), clients that reject the placeholder via local format validation, secrets that must never leave your infrastructure, or calls that need host-side binaries.

**Solution:** move the authenticated call to your side. Declare a custom tool on the agent; when the agent emits an allowed `agent.custom_tool_use`, your orchestrator (the process reading the SSE stream) executes the call with its own credentials and responds with `user.custom_tool_result`. The container never sees the key.

```ts
// Agent template: declare the tool, no credentials
tools: [{ type: 'custom', name: 'linear_graphql', input_schema: { /* query, vars */ } }]

// Orchestrator: handle the call with host-side creds
for await (const event of stream) {
  // 'allow' only. For 'ask' and 'deny', see shared/managed-agents-tools.md § Custom Tools
  if (event.type === 'agent.custom_tool_use' && event.name === 'linear_graphql' && event.evaluated_permission === 'allow') {
    const result = await linear.request(event.input.query, event.input.vars) // host's key
    await client.beta.sessions.events.send(session.id, {
      events: [{
        type: 'user.custom_tool_result',
        custom_tool_use_id: event.id,
        content: [{ type: 'text', text: JSON.stringify(result) }],
      }],
    })
  }
}
```

Same shape works for `gh` CLI, local eval scripts, or anything else that needs host-side auth or binaries.
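
With several host-side tools, a lookup by tool name keeps the loop small. A minimal sketch, where `runHostTool` and `HostTool` are hypothetical and reporting failures as JSON text in `content` is an assumed convention.

```ts
// Assumption: trimmed-down event shape with only the fields this sketch reads.
type CustomToolUse = {
  id: string
  type: string
  name: string
  input: Record<string, unknown>
  evaluated_permission?: string
}
type HostTool = (input: Record<string, unknown>) => Promise<unknown>

// Hypothetical helper: run an allowed call and build the event to send back.
async function runHostTool(event: CustomToolUse, hostTools: Map<string, HostTool>) {
  if (event.type !== 'agent.custom_tool_use' || event.evaluated_permission !== 'allow') return null
  let payload: unknown
  try {
    const tool = hostTools.get(event.name)
    if (!tool) throw new Error(`unknown tool: ${event.name}`)
    payload = (await tool(event.input)) ?? null
  } catch (err) {
    payload = { error: err instanceof Error ? err.message : String(err) }
  }
  return {
    type: 'user.custom_tool_result' as const,
    custom_tool_use_id: event.id,
    content: [{ type: 'text' as const, text: JSON.stringify(payload) }],
  }
}
```

Catching the error means a failed call still gets an answer instead of leaving the session waiting. For a CLI, pass the agent's input as an argument array (Node's `execFile`) rather than interpolating it into a shell string.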

**Security note:** this does not expose a public endpoint. `agent.custom_tool_use` arrives on the SSE stream your orchestrator already holds open with your Anthropic API key, and `user.custom_tool_result` goes back via `events.send()` under the same key. Your orchestrator is a client, not a server - nothing unauthenticated is listening.

**Do not embed API keys in the system prompt or user messages as a workaround.** Prompts and messages are stored in the session's event history, returned by `events.list()`, and included in compaction summaries - a secret placed there is durably persisted and readable via the API for the life of the session.
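
A last-line check before `events.send()` can catch accidental leaks, such as a key echoed in a tool's output. A minimal sketch, where `assertNoSecrets` is hypothetical and only verbatim copies are detected (an encoded or split secret gets through).

```ts
// Hypothetical helper: throw if any known secret appears verbatim in outgoing events.
function assertNoSecrets(events: unknown[], secrets: string[]): void {
  const body = JSON.stringify(events)
  for (const secret of secrets) {
    if (!secret) continue // an empty string would match everything
    // Compare in JSON-escaped form, since `body` is serialized.
    const escaped = JSON.stringify(secret).slice(1, -1)
    // The message leaves the secret out so it can't leak into logs.
    if (body.includes(escaped)) throw new Error('refusing to send: payload contains a secret')
  }
}
```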
