# Managed Agents - Core Concepts

## Architecture

Managed Agents is built around four core concepts:

| Concept | Endpoint | What it is |
|---|---|---|
| **Agent** | `/v1/agents` | A persisted, versioned object defining the agent's capabilities and persona: model, system prompt, tools, MCP servers, skills. **Must be created before starting a session.** See the Agents section below. |
| **Session** | `/v1/sessions` | A stateful interaction with an agent. References a pre-created agent by ID + an environment + initial instructions. Produces an event stream. |
| **Environment** | `/v1/environments` | A template defining the configuration for container provisioning. |
| **Container** | N/A | An isolated compute instance where the agent's **tools** execute (bash, file ops, code). The agent loop does not run here - it runs on Anthropic's orchestration layer and acts on the container via tool calls. |

```
                       +-------------------------------------+
                       |  Anthropic orchestration layer      |
Agent (config) ------->|  (agent loop: Claude + tool calls)  |
                       +--------------+----------------------+
                                      | tool calls
                                      v
Environment (template) --> Container (tool execution workspace)
                                 |
                         Session -+
                                 +-- Resources (files, repos, memory stores - attached at startup)
                                 +-- Vault IDs (MCP credential references)
                                 +-- Conversation (event stream in/out)
```

> **Agent creation is a prerequisite.** Sessions reference a pre-created agent by ID - `model`/`system`/`tools` are set on the agent object; a session can override them for that session only (§ Override agent configuration for a session). Every flow starts with `POST /v1/agents`.

---

## Session Lifecycle

```
rescheduling -> running <-> idle -> terminated
```

| Status         | Description                                                        |
| -------------- | ------------------------------------------------------------------ |
| `idle` | The agent has stopped working and is awaiting input. It is waiting for a `user.message` to continue, blocked on a `user.custom_tool_result` or `user.tool_confirmation`, or paused because the session budget cap was reached. The attached `stop_reason` says why the agent stopped. |
| `running` | The session has started running and the agent is actively doing work. |
| `rescheduling` | The session is being (re)scheduled after a retryable error and is ready to be picked up by the orchestration system. |
| `terminated` | Session has ended and is in an irreversible, unusable state - **either on completion or because of an unrecoverable error**. Terminated does not by itself mean failure; fetch the session to tell the two apart. |

- Events can be sent when the session is `running` or `idle`. Messages are queued and processed in order. Exceptions: a session waiting on you (`stop_reason: requires_action`) or paused at its budget (`budget_reached`) accepts only **settle events**, which resolve work already in progress rather than starting new work (`user.tool_confirmation`, `user.tool_result`, `user.custom_tool_result`, `user.interrupt`); see § Session budgets. With async tools (`shared/managed-agents-async-tools.md`), a session waiting on you usually accepts a `user.message` too.
- The agent transitions `idle -> running` when it receives a new event, then back to `idle` when done.
- Errors surface as `session.error` events in the stream, not as a status value.
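
The send rules above can be sketched as a client-side pre-check. `can_send` is a hypothetical helper, not an SDK call, and it assumes you have already reduced `stop_reason` to a plain string (or `None` when there is none).

```python
from typing import Optional

# Events that resolve work already in progress rather than starting new work.
SETTLE_EVENTS = frozenset({
    "user.tool_confirmation",
    "user.tool_result",
    "user.custom_tool_result",
    "user.interrupt",
})


def can_send(status: str, stop_reason: Optional[str], event_type: str,
             async_tools: bool = False) -> bool:
    """Hypothetical helper: predict whether the session should accept this event."""
    if status not in ("running", "idle"):
        return False
    if stop_reason == "budget_reached":
        return event_type in SETTLE_EVENTS
    if stop_reason == "requires_action":
        # With async tools a user.message is "usually" accepted, so this is optimistic.
        return event_type in SETTLE_EVENTS or (async_tools and event_type == "user.message")
    return True


print(can_send("idle", "budget_reached", "user.message"))  # False
```

The server remains the authority: treat a `True` as "worth sending" and still handle a rejection.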

Every session has a live trace view in the Anthropic Console at `https://platform.claude.com/workspaces/{workspace}/agents/sessions/{session_id}`. Print this URL immediately after creating a session so the user can watch tool calls and messages stream in real time. **`{workspace}` is the workspace the API key belongs to** - use `default` only when that's the org's Default workspace. The session response does **not** include a workspace field and the Console has no workspace-agnostic session route, so for non-default workspaces substitute the workspace's ID (visible in the Console URL bar, or expose it as a config value alongside the API key). A `default` link to a session that lives in another workspace lands on a **"Session not found"** page - the **Search workspaces** button there will locate it, but it is not an automatic redirect.
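
A minimal sketch of building that link, assuming the workspace ID lives in a config value; the `console_url` helper, the `CONSOLE_WORKSPACE` variable name, and the placeholder session ID are hypothetical.

```python
import os


def console_url(session_id: str, workspace: str) -> str:
    """Hypothetical helper: build the Console trace link for a session."""
    return f"https://platform.claude.com/workspaces/{workspace}/agents/sessions/{session_id}"


# CONSOLE_WORKSPACE is an assumed variable name. The "default" fallback is only
# correct when the API key belongs to the org's Default workspace.
workspace = os.environ.get("CONSOLE_WORKSPACE", "default")
print(console_url("SESSION_ID", workspace))  # pass session.id in real code
```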

### Built-in session features

- **Context compaction** - when the session approaches the maximum context size, the API automatically condenses session history to keep the interaction going
- **Prompt caching** - tokens repeated from earlier in the session are cached, reducing processing time and cost
- **Extended thinking** - on by default; `agent.thinking` events signal thinking progress and carry no thinking content

### Session operations

| Operation | Notes |
|---|---|
| List / fetch | Paginated list or single resource by ID |
| Update | `title`, `metadata`, and the session-local `agent.tools`/`agent.mcp_servers` can be overridden (see § Updating the agent configuration mid-session). `budget` can only be changed or removed (see § Session budgets). `vault_ids` is create-only - update requests setting it are rejected. |
| Archive | Session becomes **read-only**. Not reversible. |
| Delete | Permanently deletes session, event history, container, and checkpoints. |

These are ops/inspection calls - typically made from a terminal, not application code. From the shell (see `shared/anthropic-cli.md`):

```sh
ant beta:sessions list --transform '{id,title,status,created_at}' --format jsonl
ant beta:sessions retrieve --session-id "$SID"
ant beta:sessions:events stream --session-id "$SID" --format yaml   # watch events live
ant beta:sessions archive  --session-id "$SID"
ant beta:sessions delete   --session-id "$SID"
```

---

## Sessions

A session is a running agent instance inside an environment.

### Session Object

Key fields returned by the API:

| Field           | Type     | Description                                         |
| --------------- | -------- | --------------------------------------------------- |
| `type` | string | Always `"session"` |
| `id` | string | Unique session ID |
| `title` | string | Human-readable title |
| `status` | string | `idle`, `running`, `rescheduling`, `terminated` |
| `created_at` | string | ISO 8601 timestamp |
| `updated_at` | string | ISO 8601 timestamp |
| `archived_at` | string | ISO 8601 timestamp (nullable) |
| `environment_id` | string | Environment ID |
| `agent` | object | Agent configuration |
| `resources` | array | Attached files, repos, and memory stores |
| `metadata` | object | User-provided key-value pairs (max 8 keys) |
| `usage` | object | Cumulative usage: token counts, `server_tool_use` (web search/fetch request counts), `list_cost` (consumption priced at public list rates, as `{amount, currency}` with the amount an integer string in minor units - cents), and `active_seconds` (time with >=1 thread running; concurrent-thread overlap counted once - unlike `stats.active_seconds`, which sums per-thread time) |
| `budget` | object | The session's spend cap, when one was set at creation - see § Session budgets |
| `stats` | object | Timing statistics - `stats.active_seconds` sums per-thread time, unlike `usage.active_seconds` |
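
The two `active_seconds` fields diverge once threads overlap. This sketch illustrates the difference on made-up `(start, end)` intervals; both function names are hypothetical and the platform's own accounting may differ in detail.

```python
def summed_seconds(intervals):
    """Hypothetical model of stats.active_seconds: add up each thread's time."""
    return sum(end - start for start, end in intervals)


def union_seconds(intervals):
    """Hypothetical model of usage.active_seconds: count overlapping time once."""
    total = 0
    covered_until = None
    for start, end in sorted(intervals):
        if covered_until is None or start >= covered_until:
            total += end - start            # no overlap with earlier intervals
            covered_until = end
        elif end > covered_until:
            total += end - covered_until    # count only the part not yet covered
            covered_until = end
    return total


# Illustrative data: two 60-second threads that overlap for 30 seconds.
threads = [(0, 60), (30, 90)]
print(summed_seconds(threads), union_seconds(threads))  # 120 90
```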

### Creating a session

**A session is meaningless without an agent.** Sessions reference a pre-created agent by ID. Create the agent first via `agents.create()`, then reference it:

```ts
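import Anthropic from "@anthropic-ai/sdk";

const client = new Anthropic(); // reads ANTHROPIC_API_KEY from the environment
const environmentId = process.env.ENVIRONMENT_ID!; // assumed variable name: ID of an existing environment

// 1. Create the agent (reusable, versioned)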
const agent = await client.beta.agents.create(
  {
    name: "Coding Assistant",
    model: "claude-opus-5-6",
    system: "You are a helpful coding agent.",
    tools: [
      {
        type: "agent_toolset_20260401",
        default_config: { permission_policy: { type: "auto" } },
        configs: [
          { name: "web_fetch", enabled: false },
          { name: "web_search", enabled: false },
        ],
      },
    ],
  },
);

// 2. Start a session that references it
const session = await client.beta.sessions.create(
  {
    agent: agent.id,  // string shorthand -> latest version. Or: { type: "agent", id: agent.id, version: agent.version }
    environment_id: environmentId,
    async_tools: { type: "enabled" },
    title: "Hello World Session",
  },
);
```

> Tip: **Watch it live in Console.** While developing, print a link so you can click through to the session UI instead of parsing the event stream: `https://platform.claude.com/workspaces/{workspace}/agents/sessions/{session.id}`. Use `default` for `{workspace}` only when the API key belongs to the org's Default workspace; otherwise substitute the workspace's ID (the session response does not carry it - read it from the Console URL bar or make it a config value). Include this `print`/`console.log` in code you generate for users who are iterating locally.

**Session creation parameters:**

| Field           | Type     | Required | Description                                    |
| --------------- | -------- | -------- | ---------------------------------------------- |
| `agent`         | string or object | **Yes** | Three forms: string shorthand `"agent_abc123"` (latest version); pinned `{type: "agent", id, version}`; or `{type: "agent_with_overrides", id, version?, ...}` to override `model`/`system`/`tools`/`mcp_servers`/`skills` for this session only - see § Override agent configuration for a session |
| `environment_id`| string   | **Yes**  | Environment ID                                 |
| `title`         | string   | No       | Human-readable name (appears in logs/dashboards) |
| `resources`     | array    | No       | Files, GitHub repos, or memory stores, attached to the container at startup. Memory stores are session-create-only (not addable via `resources.add()`). |
| `initial_events`| array    | No       | Events to send at creation, processed in order - collapses create + first send into one call. See § Seeding a session with `initial_events` below. |
| `vault_ids`     | array    | No       | Vault IDs (`vlt_*`) - MCP credentials with auto-refresh + `environment_variable` secrets substituted at egress. See `shared/managed-agents-tools.md` -> Vaults. |
| `budget`        | object   | No       | Hard dollar cap on the session's spend: `{type: "limit", max_list_cost: {amount, currency}}`. **Create-only** - can be changed or removed later, never added. See § Session budgets. |
| `async_tools`   | object   | No       | `{type: "enabled"}` lets the agent keep working and read messages while its tool calls run. **Create-only**, off when omitted (set it on new sessions), and changes how the client answers calls: read `shared/managed-agents-async-tools.md` first. |
| `metadata`      | object   | No       | User-provided key-value pairs                  |

#### Seeding a session with `initial_events`

Creating a session without `initial_events` registers the session in `idle` and starts no work; the sandbox is provisioned when the session first needs it. Passing a **non-empty** `initial_events` array starts the agent loop in the same call - the session is **created directly in `running`**, never passing through `idle`. A client that waits for an `idle -> running` transition to know work began will wait forever; check `status` on the create response instead.

```python
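import os
import anthropic

client = anthropic.Anthropic()  # reads ANTHROPIC_API_KEY from the environment
AGENT_ID = os.environ["AGENT_ID"]              # assumed variable name
ENVIRONMENT_ID = os.environ["ENVIRONMENT_ID"]  # assumed variable name

session = client.beta.sessions.create(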
    agent=AGENT_ID,
    environment_id=ENVIRONMENT_ID,
    initial_events=[
        {"type": "user.message", "content": [{"type": "text", "text": "Review the auth module."}]},
    ],
)
```

- **Only `user.message` and `user.define_outcome` are accepted**, max **50** events. The tool-result kinds (`user.tool_confirmation`, `user.tool_result`, `user.custom_tool_result`) are rejected because no agent turn exists yet, and `user.interrupt` because there is no turn to stop. Unlike a scheduled deployment's `initial_events`, a session's does **not** accept `system.message`.
- Each event is validated and persisted before the create response returns, in list order, with a server-assigned ID - exactly as if you had posted it to the send-events endpoint immediately after creation. Per-event content rules are the same as on that endpoint.
- **The events are not echoed on the create response.** Read them back with `sessions.events.list(session.id)` if you need their server-assigned IDs.
- **Validation is all-or-nothing:** if any event fails, the whole request is rejected and no session is created. An empty list is equivalent to omitting the field.
- Rejections: more than one `user.define_outcome` -> 400; a `user.define_outcome` without a `rubric` -> 400; more than 100 file-sourced `document` content blocks across the whole list -> 400; a request body over 32 MB -> 413.
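
Because one bad event rejects the whole create, a cheap local check can save a round trip. This is a partial sketch: `check_initial_events` is a hypothetical helper, it assumes `rubric` is a top-level key on the outcome event, and it leaves the document-block count, body size, and per-event content rules to the server.

```python
ALLOWED_TYPES = {"user.message", "user.define_outcome"}
MAX_EVENTS = 50


def check_initial_events(events: list) -> list:
    """Hypothetical pre-flight check: return the problems found (empty if none)."""
    problems = []
    if len(events) > MAX_EVENTS:
        problems.append(f"too many events: {len(events)} > {MAX_EVENTS}")
    for index, event in enumerate(events):
        if event.get("type") not in ALLOWED_TYPES:
            problems.append(f"event {index}: type {event.get('type')!r} is not accepted")
    outcomes = [e for e in events if e.get("type") == "user.define_outcome"]
    if len(outcomes) > 1:
        problems.append("more than one user.define_outcome")
    # Assumption: rubric is a top-level key on the event.
    if any("rubric" not in e for e in outcomes):
        problems.append("user.define_outcome without a rubric")
    return problems


print(check_initial_events([{"type": "system.message"}]))
# ["event 0: type 'system.message' is not accepted"]
```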

An outcome-driven session is therefore a single call - pass one `user.define_outcome` in `initial_events` instead of creating the session and then sending the event (see `shared/managed-agents-outcomes.md`).

**Agent configuration fields** (passed to `agents.create()`):

| Field         | Type     | Required | Description                                    |
| ------------- | -------- | -------- | ---------------------------------------------- |
| `name`        | string   | **Yes**  | Human-readable name (1-256 chars)              |
| `model`       | string or object | **Yes** | Claude model ID (bare string, or an object taking `id`, `speed`, `effort`, and `inference_geo`). See § Effort on the agent model and § Pinning inference geography below. |
| `system`      | string   | No       | System prompt - defines the agent's behavior (up to 100K chars) |
| `tools`       | array    | No       | Encompasses three kinds: (1) pre-built Claude Agent tools (`agent_toolset_20260401`), (2) MCP tools (`mcp_toolset`), and (3) custom client-side tools. Max 256. |
| `mcp_servers` | array    | No       | MCP server connections - standardized third-party capabilities (e.g. GitHub, Asana). Max 20, unique names. See `shared/managed-agents-tools.md` -> MCP Servers. |
| `skills`      | array    | No       | Customized "best-practices" context with progressive disclosure. Max 500. See `shared/managed-agents-tools.md` -> Skills. |
| `description` | string   | No       | Description of the agent (up to 2048 chars)    |
| `multiagent`  | object   | No       | `{type: "multiagent_20261001", subagents: {type: "enabled", predefined_agents: [...]}, workflows: {type: "enabled"}}` - roster this agent may delegate to, and dynamic workflows (on unless disabled; add the system-prompt line for runs). See `shared/managed-agents-multiagent.md`. |
| `metadata`    | object   | No       | Arbitrary key-value pairs (max 16, keys <=64 chars, values <=512 chars) |

### Session budgets

A **session budget** is an optional hard spend ceiling set at session creation. The platform continuously prices everything the session consumes at **public list rates** (the session's **list cost**) and stops issuing new model requests once that total reaches the cap. A session at its budget **pauses and goes `idle` with `stop_reason: budget_reached`** - it is not terminated; history and sandbox are preserved, and changing or removing the budget resumes the paused work automatically.

```python
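import os
import anthropic

client = anthropic.Anthropic()  # reads ANTHROPIC_API_KEY from the environment
AGENT_ID = os.environ["AGENT_ID"]              # assumed variable name
ENVIRONMENT_ID = os.environ["ENVIRONMENT_ID"]  # assumed variable name

session = client.beta.sessions.create(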
    agent=AGENT_ID,
    environment_id=ENVIRONMENT_ID,
    budget={
        "type": "limit",
        "max_list_cost": {"amount": "2500", "currency": "USD"},  # minor units: "2500" = $25.00
    },
)
```
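
If your config stores the cap in dollars, one way to produce the cents string without float rounding is `Decimal`. A minimal sketch; `usd_budget` is a hypothetical helper, not part of the SDK.

```python
from decimal import Decimal


def usd_budget(dollars: str) -> dict:
    """Hypothetical helper: turn a dollar string into a session budget object."""
    cents = Decimal(dollars) * 100
    # The amount must be a positive whole number of cents.
    if cents <= 0 or cents != cents.to_integral_value():
        raise ValueError(f"not a positive whole number of cents: {dollars}")
    return {
        "type": "limit",
        "max_list_cost": {"amount": str(int(cents)), "currency": "USD"},
    }


print(usd_budget("25.00")["max_list_cost"]["amount"])  # 2500
```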

- `type` is always `"limit"`. `max_list_cost.amount` is the amount in **minor units of the currency (cents), as an integer string** with no leading zeros, > 0 - `"2500"` is $25.00, `"50"` is fifty cents. A string rather than a number so no float rounding is ever applied; decimal forms such as `"25.00"` are rejected. `max_list_cost.currency` is uppercase ISO-4217; **`USD` is the only supported currency.**
- **What counts toward list cost:** model tokens at each served model's list price, web searches at $10 per 1,000, and session running time at $0.08/hour. List cost is *not* your contracted price - with negotiated discounts, the session hits the cap when the list-price total does, and billed spend may be lower.
- **Enforcement is a pre-request gate:** before every model request the platform checks whether consumed list cost has reached the cap and pauses the thread if it has; the request that crosses the cap completes, so the final figure can exceed the cap by at most one model request per running thread. Treat the budget as a bound on new work, not an exact stop.
- The reported `list_cost` is **rounded to the nearest cent** while enforcement compares exact amounts - rounding can move the reported figure up to half a cent in either direction from the exact amount, so a session whose reported `list_cost` equals its cap may not yet be paused. Treat `stop_reason: budget_reached` (or the 400 on `user.message`), not the reported figure, as the signal that the cap was reached.
- **Create-only.** Adding a budget to a session created without one is a 400. Updates accept exactly two changes: **change the cap** (the new value can be higher or lower than the old cap, but must be strictly greater than the consumed list cost, else 400: `budget.max_list_cost must be greater than the session's consumed list cost`) or **remove** (`budget: null` - the `session.updated` event carries `budget: null` rather than a separate flag). Because the consumed cost usually sits a fraction past the old cap when the session pauses, base the new value on the session's reported `usage.list_cost`, not the old `max_list_cost`. **Removal is one-way**: a removed budget can never be re-added; to keep a cap, change it instead.
- **At the cap, only settle events are accepted** - events that resolve work already in progress rather than starting new work: `user.tool_confirmation`, `user.tool_result`, `user.custom_tool_result`, `user.interrupt`. A `user.interrupt` sent while the session is paused at its budget (all threads paused at the cap) is accepted and ignored: it does not appear in the event list and changes nothing. Raise or remove the budget to continue. Anything that starts new work (e.g. `user.message`) is a 400 naming that list. No event resumes the session - only a budget change/removal does.
- With async tools (`shared/managed-agents-async-tools.md`), scripts and calls still open at the cap can keep running, so the final cost can overshoot the cap by more than one model request per thread.
- **Multiagent:** one budget shared across all threads, no per-thread caps. Threads pause independently; each thread's consumption is priced at its own served model. A pending tool ask outranks the cap: a session with one thread at `requires_action` and another at `budget_reached` reports `requires_action` at the session level - answer it as usual (settle events aren't blocked).
- **Models without a list price can't be budgeted:** a budgeted create whose agent (or any roster agent, including the advisor's model) uses an unpriced model is a 400. If an unpriced model later appears in a running budgeted session's usage, changing the budget is rejected - remove the budget to resume.
- Stream behavior at the cap and the `session.usage` event: `shared/managed-agents-events.md` § Reaching a session budget.
- Scheduled deployments can carry a budget too - copied onto each fired session, with different update semantics (clearable and re-addable): `shared/managed-agents-scheduled-deployments.md` § Deployment budgets.
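
Two pieces of the arithmetic above, sketched with hypothetical helpers (`non_token_list_cost`, `raised_budget`) and made-up numbers. It assumes `usage` is the session's `usage` object read as a plain dict, and it leaves token pricing out because that depends on each served model.

```python
from decimal import Decimal


def non_token_list_cost(searches: int, running_hours: Decimal) -> Decimal:
    """Hypothetical estimate in dollars: $10 per 1,000 searches + $0.08 per hour."""
    return Decimal(searches) * 10 / 1000 + running_hours * Decimal("0.08")


def raised_budget(usage: dict, headroom_cents: int) -> dict:
    """Hypothetical helper: base the new cap on consumed cost, not on the old cap."""
    # The reported figure is within half a cent of the exact one, so one cent of
    # headroom is the minimum that keeps the new cap strictly greater.
    if headroom_cents < 1:
        raise ValueError("headroom must be at least one cent")
    consumed = int(usage["list_cost"]["amount"])
    return {
        "type": "limit",
        "max_list_cost": {"amount": str(consumed + headroom_cents), "currency": "USD"},
    }


print(non_token_list_cost(200, Decimal(3)))  # 2.24

# Illustrative: a session capped at "2500" paused after consuming 2503 cents.
usage = {"list_cost": {"amount": "2503", "currency": "USD"}}
print(raised_budget(usage, 1000)["max_list_cost"]["amount"])  # 3503
```

Pass the result as the `budget` of a session update. With async tools the consumed cost can still move between the read and the update, so leave more than the one-cent minimum.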

> **Not the same thing as Messages-API task budgets.** Session budgets are hard, dollar-denominated, platform-enforced caps on one session. `task_budget` on the Messages API is an advisory, token-denominated budget the model uses to pace itself within one agentic loop.

---

## Agents

**This is where every Managed Agents flow begins.** The agent object is a persisted, versioned configuration - you create it once, then reference it by ID every time you start a session. No agent -> no session.

### Agent Object

The API is **flat** - `model`, `system`, `tools` etc. are top-level fields, not wrapped in an `agent:{}` sub-object.

| Field              | Type     | Required | Description                                        |
| ------------------ | -------- | -------- | -------------------------------------------------- |
| `name`             | string   | Yes      | Human-readable name                                |
| `model`            | string or object | Yes | Claude model ID - bare string, or `{id, speed?, effort?, inference_geo?}` |
| `system`           | string   | No       | System prompt                                      |
| `tools`            | array    | No       | Agent toolset / MCP toolset / custom tools         |
| `mcp_servers`      | array    | No       | MCP server connections                             |
| `skills`           | array    | No       | Skill references (max 500)                         |
| `description`      | string   | No       | Description of the agent                           |
| `multiagent`       | object   | No       | Subagents, dynamic workflows, advisor - see `shared/managed-agents-multiagent.md` |
| `metadata`         | object   | No       | Arbitrary key-value pairs                          |

### Lifecycle: create once, run many, update in place

The agent is a **persistent resource**, not a per-run parameter. The intended pattern:

```
+- setup (once) ---------+     +- runtime (every invocation) -+
| agents.create()        |     | sessions.create(             |
|   -> store agent_id    | ---> |   agent={type:..., id: ID}   |
|     in config/env/db   |     | )                            |
+------------------------+     +------------------------------+
```

**Anti-pattern:** calling `agents.create()` at the top of every script run. This accumulates orphaned agent objects, pays create latency on every invocation, and defeats the versioning model. If you see `agents.create()` in a function that's called per-request or per-cron-tick, that's wrong - hoist it to one-time setup and persist the ID.
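
One way to hoist it, as a minimal sketch that persists the ID in a local JSON file. `load_or_create_agent` and the file layout are hypothetical; `create` stands in for a function that wraps `agents.create()` and returns its `id` and `version` as a dict.

```python
import json
from pathlib import Path
from typing import Callable


def load_or_create_agent(path: Path, create: Callable[[], dict]) -> dict:
    """Hypothetical helper: call create() only when no stored agent exists."""
    if path.exists():
        return json.loads(path.read_text())  # every later run: reuse the stored ID
    created = create()                       # first run only
    record = {"id": created["id"], "version": created["version"]}
    path.write_text(json.dumps(record))
    return record
```

This does not guard against two processes racing on the first run, so call it from a setup step rather than from concurrent workers.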

> **Recommended - define agents and environments as files and sync them with `ant apply`.** The split is **CLI for the control plane, SDK for the data plane**: agents and environments are relatively static resources you manage with `ant` (version-controlled files, synced by hand or from CI); sessions are dynamic and driven by your application through the SDK. See `shared/anthropic-cli.md` -> *Version-controlled Managed Agents resources* for the file layout, `claude-lock.json`, and the CI flow. The SDK `agents.create()` call shown elsewhere in this doc is the in-code equivalent - use it when you need to provision programmatically, but prefer files + `ant apply` for anything a human maintains.

### Effort on the agent model

Pass `model` as an object to set the effort level: `{"id": "claude-opus-5-6", "effort": "high"}`. `effort` accepts a level string (`low`, `medium`, `high`, `xhigh`, `max`) or an object such as `{"type": "high"}`. The create/update response echoes it in object form and fills in omitted `model` fields with their defaults.

> Warning: **A per-session `model` override replaces the agent's `model` object in full, so the agent's own `effort` isn't carried over.** To run the session at a specific effort level, set `effort` inside the override's `model` object. A level the model doesn't support returns a 400 error, and a `model` override without `effort` runs at that model's default effort level.

The same object form carries `speed` for fast mode, on a model that has it: `{"id": "claude-opus-5-5", "speed": "fast"}`.
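
Since `effort` can be sent as a string but comes back as an object, comparing a checked-in definition against a response needs a normalizing step. A small sketch, assuming `model` is read as a plain string or dict; `effort_level` is a hypothetical helper.

```python
from typing import Optional, Union


def effort_level(model: Union[str, dict]) -> Optional[str]:
    """Hypothetical helper: return the effort level string, or None if unset."""
    if isinstance(model, str):
        return None                 # a bare model ID carries no effort
    effort = model.get("effort")
    if isinstance(effort, dict):
        return effort["type"]       # object form, as echoed in responses
    return effort                   # level string, or None


sent = {"id": "claude-opus-5-6", "effort": "high"}
echoed = {"id": "claude-opus-5-6", "effort": {"type": "high"}}
print(effort_level(sent) == effort_level(echoed))  # True
```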

### Pinning inference geography (`inference_geo`)

The `model` object also takes `inference_geo` to pin the geography that serves the agent's model requests: `{"id": "claude-opus-5-6", "inference_geo": "us"}`. Accepts `"us"` or `"global"` - and unlike the Messages API, where `inference_geo` is a top-level request parameter, here it is always nested inside `model`, never top-level. When unset, each model request follows the workspace's default inference geo at the time it's served.

- **Validated at every stage:** the pin is checked against the workspace's `allowed_inference_geos` when the agent is saved, when a session is created from it, and on every turn the session serves. If the workspace allowlist later narrows so the pin is no longer allowed, new sessions can't be created from the agent and **running sessions refuse further turns** - pins are never grandfathered (workspaces rely on them for compliance).
- Setting `inference_geo` on a model that doesn't support geographic inference pinning returns a 400.
- **Fixed for a session's lifetime** - the pin can't change mid-session. Set it on the agent, or set/clear it for one session with a `model` override at session create (see § Override agent configuration for a session).
- **Multiagent rosters must be geo-uniform:** the coordinator's pin and every roster member's must all be the same value or all be unset - see `shared/managed-agents-multiagent.md`.
- Like `effort`, an `inference_geo` inside a per-session `model` override **is applied** - and because overrides replace the `model` object in full, an override that *omits* `inference_geo` clears the agent's pin for that session.
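
To switch models for one session without silently dropping the pin, copy it into the override yourself. A sketch under the assumption that the agent's `model` is available as a dict; `model_override` is a hypothetical helper.

```python
def model_override(agent_model: dict, new_id: str) -> dict:
    """Hypothetical helper: swap the model ID but keep the agent's geo pin and effort."""
    override = {"id": new_id}
    # The override replaces the model object in full, so anything not copied is lost.
    for field in ("inference_geo", "effort"):
        if agent_model.get(field) is not None:
            override[field] = agent_model[field]
    return override


agent_model = {"id": "claude-opus-5-6", "inference_geo": "us", "effort": "high"}
print(model_override(agent_model, "claude-opus-5-5"))
# {'id': 'claude-opus-5-5', 'inference_geo': 'us', 'effort': 'high'}
```

The create can still return a 400 if the target model doesn't support geographic pinning or the copied effort level.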

### Versioning

Each `POST /v1/agents/{id}` (update) that changes the agent creates a new immutable version - a sequential integer, starting at 1 and incrementing on each such update; an update that changes nothing returns the current version. The agent's history is append-only - you can't edit a past version.

**`version` on update is optional.** Supply it for optimistic concurrency, or omit it to apply the update unconditionally:

| `version` | Behavior | Fits |
|---|---|---|
| Supplied (must be >= 1) | 409 if it doesn't match the agent's current version - **even when the fields you send already equal the stored values**. Re-read and retry. | Interactive callers; the recommended default |
| Omitted | Applies unconditionally. The most recent update silently replaces any concurrent one, with no error to either caller. | Hand-rolled sync loops - e.g. a CI script pushing checked-in agent definitions with `agents.update()`, where the loop owns the agent |
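
The "re-read and retry" path can be sketched as an optimistic-concurrency loop. All names here are hypothetical: `read` stands in for `GET /v1/agents/{id}`, `update` for `POST /v1/agents/{id}`, and `VersionConflict` for however your client surfaces the 409.

```python
from typing import Callable


class VersionConflict(Exception):
    """Hypothetical stand-in for an HTTP 409 on agent update."""


def update_with_retry(read: Callable[[], dict], update: Callable[..., dict],
                      change: Callable[[dict], dict], attempts: int = 3) -> dict:
    """Recompute the change against the latest version on every attempt."""
    for _ in range(attempts):
        current = read()
        try:
            return update(version=current["version"], **change(current))
        except VersionConflict:
            continue  # someone else updated first: re-read and try again
    raise VersionConflict(f"still conflicting after {attempts} attempts")
```

`change` receives the freshly read agent, so an edit such as appending to `tools` is rebuilt on top of the concurrent update instead of overwriting it.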

**Update semantics.** Omitted fields are preserved. Scalar fields (`model`, `system`, `name`, `description`) are replaced; `system` and `description` can be cleared with `null`, while `model` and `name` cannot. Array fields (`tools`, `mcp_servers`, `skills`) are replaced wholesale - `null` or `[]` clears them. **`effort` is the sole exception inside a `model` object you supply:** if the model `id` is unchanged, omitting `effort` leaves the stored level alone; if you change the `id`, an omitted `effort` resets to the new model's default. Other `model` fields are replaced along with the object - **supplying `model` without `inference_geo` clears the agent's inference geo pin.**
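
These rules can be modeled locally to preview an update before sending it. This is a sketch, not the server's logic: `preview_update` is hypothetical, it assumes `model` is in object form on both sides, it represents "the model's default effort" as a missing `effort` key, and it covers only the fields named in this paragraph.

```python
ARRAY_FIELDS = {"tools", "mcp_servers", "skills"}


def preview_update(stored: dict, update: dict) -> dict:
    """Hypothetical helper: predict the agent config after an update."""
    result = dict(stored)  # omitted fields are preserved
    for field, value in update.items():
        if value is None and field in ("model", "name"):
            raise ValueError(f"{field} cannot be cleared")
        if field == "model":
            model = dict(value)  # replaced as a whole, so an omitted geo pin is dropped
            same_id = model["id"] == stored["model"]["id"]
            if same_id and "effort" not in model and "effort" in stored["model"]:
                model["effort"] = stored["model"]["effort"]  # the sole exception
            result["model"] = model
        elif field in ARRAY_FIELDS:
            result[field] = list(value or [])  # null or [] clears
        else:
            result[field] = value  # scalar replace; null clears system/description
    return result


stored = {"model": {"id": "claude-opus-5-6", "effort": "high", "inference_geo": "us"}}
print(preview_update(stored, {"model": {"id": "claude-opus-5-6"}})["model"])
# {'id': 'claude-opus-5-6', 'effort': 'high'}
```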

**Why version:**
- **Reproducibility** - pin a session to a known-good config: `{type: "agent", id, version: 3}`
- **Safe iteration** - update the agent without breaking sessions already running on the old version
- **Rollback** - if a new system prompt regresses, pin new sessions back to the prior version while you debug

**`version` on session create is optional too.** Omit it (or use the string shorthand `agent="agent_abc123"`) to get the latest version at session-creation time. Pass it explicitly (`{type: "agent", id, version: N}`) to pin for reproducibility.

**Getting the version to pin:** `agents.create()` and `agents.update()` both return `version` in the response. Store it alongside `agent_id`. To fetch the current latest for an existing agent: `GET /v1/agents/{id}` -> `.version`.

**When to update vs create new:** Update (`POST /v1/agents/{id}`) when it's conceptually the same agent with tweaked behavior (better prompt, extra tool). Create a new agent when it's a different persona/purpose. Rule of thumb: if you'd give it the same `name`, update.

### Agent Endpoints

| Operation        | Method   | Path                                  |
| ---------------- | -------- | ------------------------------------- |
| Create           | `POST`   | `/v1/agents`                          |
| List             | `GET`    | `/v1/agents`                          |
| Get              | `GET`    | `/v1/agents/{id}`                     |
| Update           | `POST`   | `/v1/agents/{id}`                     |
| Archive          | `POST`   | `/v1/agents/{id}/archive`             |

> Warning: **Archive is permanent.** Archiving makes the agent read-only: existing sessions continue to run, but **new sessions cannot reference it**, and there is no unarchive. Since agents have no `delete`, this is the terminal lifecycle state. Never archive a production agent as routine cleanup.

### Using an Agent in a Session

Reference the agent by string ID (latest version) or by object with an explicit version:

```python
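import anthropic

client = anthropic.Anthropic()  # reads ANTHROPIC_API_KEY from the environment
# Assumes `agent` is the object returned by agents.create() and
# `environment_id` is the ID of an existing environment.

# String shorthand - uses the agent's latest version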
session = client.beta.sessions.create(
    agent=agent.id,
    environment_id=environment_id,
)

# Or pin to a specific version (int)
session = client.beta.sessions.create(
    agent={"type": "agent", "id": agent.id, "version": agent.version},
    environment_id=environment_id,
)
```

### Override agent configuration for a session

The third `agent` form, `agent_with_overrides`, replaces parts of the agent's configuration for **a single session** - try a different model or grant an extra tool without versioning the agent. Pass `id` (and optionally `version`; omitted = latest, same default as the other two forms) plus any of `model`, `system`, `tools`, `mcp_servers`, `skills`:

```python
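import anthropic

client = anthropic.Anthropic()  # reads ANTHROPIC_API_KEY from the environment
# Assumes `agent` is the object returned by agents.create() and
# `environment_id` is the ID of an existing environment.

session = client.beta.sessions.create(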
    agent={
        "type": "agent_with_overrides",
        "id": agent.id,
        "model": "claude-opus-5-6",   # replace the agent's model for this session
        "system": None,           # clear the system prompt for this session
    },
    environment_id=environment_id,
)
```

Each overridable field follows tri-state rules:
- **Omit** -> the session inherits the value from the referenced agent version.
- **`null` (or `[]` for list fields)** -> the session runs with that field cleared. Applies in full to `system` and `skills`. Three exceptions: `model` is never clearable (`model: null` -> 400 `agent_model_required`); clearing `tools` returns 400 when the session's effective `skills` is non-empty (skills require the `read` tool); and clearing `mcp_servers` returns 400 when the effective `tools` still contains an `mcp_toolset` referencing one of the agent's servers - override `tools` in the same request to drop those entries, then clear `mcp_servers`.
- **A value** -> replaces the agent's value **in full**. Overrides never merge - a `tools` override must list every tool the session should have. A `model` override also replaces the agent's `model` object in full: the agent's own `effort` isn't carried over, so set `effort` inside the override's `model` object to run the session at a specific effort level (a level the model doesn't support returns a 400 error, and a `model` override without `effort` runs at that model's default effort level). An `inference_geo` inside a `model` override **is** applied - and because the object is replaced in full, an override that omits it clears the agent's pin, so the session follows the workspace's default inference geo. The overridden value is validated against the workspace's `allowed_inference_geos` at session create.
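
The tri-state rules and their three exceptions can be sketched as a local resolver. `resolve_overrides` is a hypothetical helper that models the documented behavior on plain dicts (raising `ValueError` where the API returns a 400); it skips the `allowed_inference_geos` check.

```python
FIELDS = ("model", "system", "tools", "mcp_servers", "skills")


def resolve_overrides(agent: dict, overrides: dict) -> dict:
    """Hypothetical helper: predict the session's effective configuration."""
    # Omitted -> inherit; present -> replace in full (never merge).
    effective = {f: overrides[f] if f in overrides else agent.get(f) for f in FIELDS}

    def cleared(field: str) -> bool:
        return field in overrides and overrides[field] in (None, [])

    if cleared("model"):
        raise ValueError("agent_model_required")
    if cleared("tools") and effective["skills"]:
        raise ValueError("skills require the read tool")
    if cleared("mcp_servers"):
        names = {server["name"] for server in agent.get("mcp_servers") or []}
        if any(tool.get("type") == "mcp_toolset" and tool.get("mcp_server_name") in names
               for tool in effective["tools"] or []):
            raise ValueError("tools still reference a cleared MCP server")
    return effective


base = {
    "model": {"id": "claude-opus-5-6"},
    "tools": [{"type": "mcp_toolset", "mcp_server_name": "linear"}],
    "mcp_servers": [{"type": "url", "name": "linear", "url": "https://mcp.linear.app/sse"}],
}
# Dropping the toolset in the same request makes clearing mcp_servers valid.
print(resolve_overrides(base, {"tools": [], "mcp_servers": []})["mcp_servers"])  # []
```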

Overrides are session-local: they do **not** modify the agent resource or create a new agent version. The response's `agent` object reflects the post-override configuration, while its `id` and `version` still identify the base agent - so you can trace a session back to its base. In multiagent sessions, overrides apply to the coordinator and its `{type: "self"}` copies; roster agents referenced by ID always use their own as-created configuration (see `shared/managed-agents-multiagent.md`).

### Updating the agent configuration mid-session

`sessions.update()` can change `agent.tools` and `agent.mcp_servers` (including permission policies and the per-tool web settings - `allowed_domains` / `blocked_domains` etc., see `shared/managed-agents-tools.md` § Web search & web fetch settings) on an **existing** session. Updated domain lists apply to the rest of the session.

- This is a **session-local override** - it does not create a new agent version and does not propagate back to the agent object.
- The provided arrays are **full replacements**. Keep the toolset's `default_config` and `configs`, and each custom tool's `permission_policy`; otherwise the policy reverts to `always_allow` and the web tools come back on. To append one tool, `GET` the session, modify the array, and `POST` it back.
- The session must be `idle` - interrupt first if it is running. (With async tools, `running` can mean the agent is only waiting on a call, and an interrupt ends that work: `shared/managed-agents-async-tools.md`.)
- `vault_ids` is **create-only**: the update param exists in the SDK but is rejected by the API ("Not yet supported") - attach vaults when you create the session.

Among the agent-configuration fields, only `tools` and `mcp_servers` can change after a session is created - to run with a `model`, `system`, or `skills` other than the agent's values, use `agent_with_overrides` at create time (above). (`title`, `metadata`, and `budget` have their own session-update paths - see § Session operations / § Session budgets.) The agent's model configuration - including its `inference_geo` pin - and its configured `system` field are fixed for the session's lifetime; you can still **append system-level context between turns** by sending a `system.message` event (see `shared/managed-agents-events.md` § Adding system context mid-session).

```python
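import anthropic

client = anthropic.Anthropic()  # reads ANTHROPIC_API_KEY from the environment

# Assumes `session` is an existing, idle session returned by sessions.create().
# Both arrays replace the session's current values in full.
client.beta.sessions.update(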
    session.id,
    agent={
        "tools": [
            {
                "type": "agent_toolset_20260401",
                "default_config": {"permission_policy": {"type": "auto"}},
                "configs": [
                    {"name": "web_fetch", "enabled": False},
                    {"name": "web_search", "enabled": False},
                ],
            },
            {"type": "mcp_toolset", "mcp_server_name": "linear"},
        ],
        "mcp_servers": [{"type": "url", "name": "linear", "url": "https://mcp.linear.app/sse"}],
    },
)
```
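
For the "append one tool" case, the read-modify-write step might look like this sketch. `append_tool_payload` is a hypothetical helper; it assumes the fetched session is a plain dict and that its `tools` and `mcp_servers` entries can be sent back unchanged.

```python
import copy
from typing import Optional


def append_tool_payload(session: dict, tool: dict, server: Optional[dict] = None) -> dict:
    """Hypothetical helper: build the agent payload for a session update."""
    if session["status"] != "idle":
        raise ValueError("session must be idle; interrupt it first")
    # Deep-copy the existing entries so default_config, configs, and permission
    # policies survive the full replacement.
    tools = copy.deepcopy(session["agent"].get("tools") or [])
    servers = copy.deepcopy(session["agent"].get("mcp_servers") or [])
    tools.append(tool)
    if server is not None:
        servers.append(server)
    return {"tools": tools, "mcp_servers": servers}


# Illustrative session, as if fetched with GET.
fetched = {
    "status": "idle",
    "agent": {"tools": [{
        "type": "agent_toolset_20260401",
        "default_config": {"permission_policy": {"type": "auto"}},
    }]},
}
payload = append_tool_payload(
    fetched,
    {"type": "mcp_toolset", "mcp_server_name": "linear"},
    {"type": "url", "name": "linear", "url": "https://mcp.linear.app/sse"},
)
print(len(payload["tools"]), len(payload["mcp_servers"]))  # 2 1
```

Pass `payload` as the `agent` argument of `sessions.update()`.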

