# Managed Agents - Environments & Resources

## Environments

Creating a session requires an `environment_id`. Environments are **reusable configuration templates** for spinning up containers in Anthropic's infrastructure - you might create different environments for different use cases (e.g. data visualization vs web development, with different package sets). Anthropic handles scaling, container lifecycle, and work orchestration.

### Networking

| Network Policy   | Description                                                   |
| ---------------- | ------------------------------------------------------------- |
| `unrestricted`   | Full egress (except for a general safety blocklist)           |
| `limited`        | Deny-by-default; opt in via `allowed_hosts` / `allow_package_managers` / `allow_mcp_servers` |

```json
{
  "networking": {
    "type": "limited",
    "allow_package_managers": true,
    "allow_mcp_servers": true,
    "allowed_hosts": ["api.example.com"]
  }
}
```

All three `limited` fields are optional. `allow_package_managers` (default `false`) permits PyPI/npm/etc.; `allow_mcp_servers` (default `false`) permits the agent's configured MCP server endpoints without listing them in `allowed_hosts`. In `allowed_hosts`, a bare hostname matches that exact host: `example.com` does not match `www.example.com`. `*.example.com` matches every subdomain of `example.com`, but not `example.com` itself.
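
A minimal sketch of those two matching rules, useful for checking an `allowed_hosts` list before you submit it. `hostAllowed` is a hypothetical helper (not an SDK function), and the real check runs on Anthropic's side.

```ts
// Hypothetical helper that mirrors the allowed_hosts rules locally.
function hostAllowed(host: string, allowedHosts: string[]): boolean {
  return allowedHosts.some((pattern) => {
    if (pattern.startsWith("*.")) {
      // "*.example.com" -> ".example.com": any subdomain, but never the apex
      return host.endsWith(pattern.slice(1));
    }
    return host === pattern; // bare hostname: exact match only
  });
}

console.log(hostAllowed("www.example.com", ["example.com"]));   // false
console.log(hostAllowed("www.example.com", ["*.example.com"])); // true
console.log(hostAllowed("example.com", ["*.example.com"]));     // false
```

To allow both the apex and its subdomains, list `example.com` and `*.example.com`.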

**MCP caveat:** Under `limited` networking, either set `allow_mcp_servers: true` or add each MCP server domain to `allowed_hosts`. Otherwise creating a session for an agent that declares those servers fails with a 400 naming the blocked hosts.

**Packages caveat:** Under `limited` networking, declaring `packages` on the environment requires `allow_package_managers: true`; otherwise the request fails with a 400. Listing the registry in `allowed_hosts` is not enough.
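
Both caveats can be caught before the API returns a 400. A minimal client-side sketch, where `preflightLimited`, its parameters, and its messages are hypothetical and the server remains the authority:

```ts
interface LimitedNetworking {
  type: "limited";
  allowed_hosts?: string[];
  allow_package_managers?: boolean;
  allow_mcp_servers?: boolean;
}

// Hypothetical helper: returns one message per configuration likely to fail with a 400.
function preflightLimited(
  net: LimitedNetworking,
  mcpServerUrls: string[],
  declaresPackages: boolean,
): string[] {
  const problems: string[] = [];
  const listed = (host: string): boolean =>
    (net.allowed_hosts ?? []).some((p) =>
      p.startsWith("*.") ? host.endsWith(p.slice(1)) : host === p,
    );

  // MCP hosts pass via the flag, or by being listed one by one.
  if (!net.allow_mcp_servers) {
    for (const serverUrl of mcpServerUrls) {
      const host = new URL(serverUrl).hostname;
      if (!listed(host)) problems.push(`MCP host blocked: ${host}`);
    }
  }
  // Packages pass only via the flag; allowed_hosts is deliberately not consulted.
  if (declaresPackages && !net.allow_package_managers) {
    problems.push("packages requires allow_package_managers: true");
  }
  return problems;
}
```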

**With `limited` networking, `allowed_hosts` also applies to `web_search` / `web_fetch`**, which run on Anthropic's servers:
- A `web_fetch` call for a URL on a host that `allowed_hosts` does not match returns an error result to the agent, and `web_search` omits results from hosts that it does not match.
- `allow_package_managers` and `allow_mcp_servers` add no hosts for these tools. When `allowed_hosts` lists no hosts, no `web_fetch` or `web_search` call returns a page or a search result.
- A host that you add to `allowed_hosts` for these tools is also open to the sandbox.
- `unrestricted` networking and self-hosted environments do not limit these tools.

Turn these tools off (`enabled: false`) unless the job needs the web; when it does, list the sites in `allowed_hosts` and also in the tool's `allowed_domains` (or set `blocked_domains` to shut some out). `enabled` and the two domain lists go on the tool's `configs` entry in the agent toolset - see `shared/managed-agents-tools.md` § Agent Toolset and § Web search & web fetch settings.
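
Because the same sites have to appear on both the environment and the agent, one option is to derive both configs from a single list. A minimal sketch, assuming `allowed_domains` accepts plain hostnames; `webAccessConfig` and the example sites are hypothetical.

```ts
// Hypothetical helper: builds the environment's networking block and the
// toolset's web tool entries from one list of sites.
function webAccessConfig(sites: string[]) {
  const needsWeb = sites.length > 0;
  const toolEntry = (toolName: string) =>
    needsWeb
      ? { name: toolName, enabled: true, allowed_domains: sites } // assumption: plain hostnames
      : { name: toolName, enabled: false }; // no web needed: turn the tool off
  return {
    networking: { type: "limited", allowed_hosts: sites }, // environment config
    configs: [toolEntry("web_fetch"), toolEntry("web_search")], // agent toolset
  };
}

const docsOnly = webAccessConfig(["docs.example.com"]);
console.log(JSON.stringify(docsOnly, null, 2));
```

Keep the list short: every host in it is reachable from the sandbox as well as from the web tools.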

### Creating an environment

The SDK adds the `managed-agents-2026-04-01` beta header to this call automatically. TypeScript:

```ts
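import Anthropic from "@anthropic-ai/sdk";

const client = new Anthropic(); // reads ANTHROPIC_API_KEY from the environment

// Pass env.id as environment_id when creating sessions
const env = await client.beta.environments.create({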
  name: "my_env",
  config: {
    type: "cloud",
    networking: { type: "limited", allow_package_managers: true, allow_mcp_servers: true },
  },
});
```

### Self-hosted sandboxes

To run tool execution in **your own infrastructure** instead of Anthropic's, set `config: {type: "self_hosted"}` - the agent loop stays on Anthropic's side, but `bash` / file ops / code execute in a container you control via an outbound-polling worker. The `networking` block does not apply (you control egress). Resource mounting (`file`, `github_repository`) and memory stores behave differently - see `shared/managed-agents-self-hosted-sandboxes.md` for the worker, credentials, and cloud-vs-self-hosted comparison.
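
A minimal sketch of how the two config shapes differ, using a hypothetical `environmentParams` helper. The local `EnvironmentConfig` type is a simplified assumption, not the SDK's own type.

```ts
// Simplified, hypothetical type: `networking` exists only on the cloud variant.
type EnvironmentConfig =
  | { type: "cloud"; networking: { type: "limited"; allowed_hosts: string[] } }
  | { type: "self_hosted" };

function environmentParams(envName: string, selfHosted: boolean, hosts: string[] = []) {
  const config: EnvironmentConfig = selfHosted
    ? { type: "self_hosted" } // you control egress, so `hosts` is ignored
    : { type: "cloud", networking: { type: "limited", allowed_hosts: hosts } };
  return { name: envName, config };
}
```

The returned object is intended for `client.beta.environments.create(...)`.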

### Environment CRUD

| Operation        | Method   | Path                                       | Notes |
| ---------------- | -------- | ------------------------------------------ | ----- |
| Create           | `POST`   | `/v1/environments`                         | |
| List             | `GET`    | `/v1/environments`                         | Paginated (`limit`, `page`) |
| Get              | `GET`    | `/v1/environments/{id}`                    | |
| Update           | `POST`   | `/v1/environments/{id}`                    | Changes apply only to **new** containers; existing sessions keep their original config |
| Delete           | `DELETE` | `/v1/environments/{id}`                    | Returns 204. |
| Archive          | `POST`   | `/v1/environments/{id}/archive`            | Makes it **read-only**; existing sessions continue, new sessions cannot reference it. No unarchive - terminal state. |
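
For raw HTTP callers, the per-environment rows of the table can be sketched as request descriptors. The methods and paths come from the table; `environmentRequest` is hypothetical, and the base URL plus the `x-api-key` / `anthropic-version` headers follow the usual Claude API conventions.

```ts
type EnvironmentOp = "get" | "update" | "delete" | "archive";

const ENVIRONMENT_ROUTES: Record<EnvironmentOp, { method: string; suffix: string }> = {
  get: { method: "GET", suffix: "" },
  update: { method: "POST", suffix: "" },          // affects new containers only
  delete: { method: "DELETE", suffix: "" },        // returns 204
  archive: { method: "POST", suffix: "/archive" }, // terminal: no unarchive
};

// Hypothetical helper: returns the arguments for fetch(url, init).
function environmentRequest(op: EnvironmentOp, id: string, apiKey: string, body?: object) {
  const { method, suffix } = ENVIRONMENT_ROUTES[op];
  const headers: Record<string, string> = {
    "x-api-key": apiKey,               // Claude API auth header
    "anthropic-version": "2026-10-21", // API version header
    "anthropic-beta": "managed-agents-2026-04-01",
  };
  if (body !== undefined) headers["content-type"] = "application/json";
  return {
    url: `https://api.anthropic.com/v1/environments/${encodeURIComponent(id)}${suffix}`,
    init: { method, headers, body: body === undefined ? undefined : JSON.stringify(body) },
  };
}
```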

---

## Resources

Attach files, GitHub repositories, and memory stores to a session. Resources are resolved during session creation, so a bad `file_id` or an unreachable repo surfaces on the create call rather than mid-run. Creating a session does **not** by itself start work or provision the sandbox - without `initial_events` the session is only registered, and the sandbox comes up when the session first needs it (see `shared/managed-agents-core.md` -> Seeding a session with `initial_events`). Max **999 file resources** per session. Multiple GitHub repositories per session are supported. For `type: "memory_store"` resources (persistent cross-session memory - max 8 per session), see `shared/managed-agents-memory.md`.
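
If the `resources` array is built programmatically, the two per-session caps can be checked up front. A minimal sketch; `resourceLimitErrors` and its messages are hypothetical.

```ts
const MAX_FILE_RESOURCES = 999;
const MAX_MEMORY_STORES = 8;

// Hypothetical helper: counts resources by type and reports any exceeded cap.
function resourceLimitErrors(resources: { type: string }[]): string[] {
  const countOf = (kind: string) => resources.filter((r) => r.type === kind).length;
  const errors: string[] = [];
  if (countOf("file") > MAX_FILE_RESOURCES) {
    errors.push(`more than ${MAX_FILE_RESOURCES} file resources`);
  }
  if (countOf("memory_store") > MAX_MEMORY_STORES) {
    errors.push(`more than ${MAX_MEMORY_STORES} memory stores`);
  }
  return errors;
}
```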

### File Uploads (input - host -> agent)

Upload a file first via the Files API, then reference it by `file_id` (and optionally a `mount_path`):

```ts
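import fs from "fs";
import Anthropic from "@anthropic-ai/sdk";

const client = new Anthropic();
// `agent` and `envId` come from earlier agents.create / environments.create calls

// 1. Upload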
const file = await client.beta.files.upload({
  file: fs.createReadStream("data.csv"),
});

// 2. Attach as a session resource
const session = await client.beta.sessions.create({
  agent: agent.id,
  environment_id: envId,
  resources: [
    { type: "file", file_id: file.id, mount_path: "/data.csv" }
  ],
});
```

**A file's `mount_path` is rooted under `/mnt/session/uploads/`:** `mount_path: "/data.csv"` puts the file at `/mnt/session/uploads/data.csv`, not at `/data.csv`.

`mount_path` is optional; when set, it should be absolute. Without it, the file lands at `/mnt/session/uploads/<file_id>`. A prompt that points the agent at the file should use the full `/mnt/session/uploads/...` path. Parent directories are created automatically. Agent working directory defaults to `/workspace`. Files are mounted read-only - the agent writes modified versions to new paths.
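
A minimal sketch of those rules for computing the path to put in a prompt. `sandboxPath` and the example file ID are hypothetical, and rejecting a relative `mount_path` is a local choice rather than documented API behavior.

```ts
const UPLOADS_ROOT = "/mnt/session/uploads";

// Hypothetical helper: where a file resource appears inside the container.
function sandboxPath(fileId: string, mountPath?: string): string {
  if (mountPath === undefined) return `${UPLOADS_ROOT}/${fileId}`; // default location
  if (!mountPath.startsWith("/")) {
    throw new Error("mount_path should be absolute"); // local choice, not an API error
  }
  return UPLOADS_ROOT + mountPath; // rooted under uploads, not at the filesystem root
}

console.log(sandboxPath("file_example", "/data.csv")); // /mnt/session/uploads/data.csv
console.log(sandboxPath("file_example"));              // /mnt/session/uploads/file_example
```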

### Session outputs (output - agent -> host)

The agent can write files to `/mnt/session/outputs/` during a session. These are automatically captured by the Files API and can be listed and downloaded afterwards:

```ts
// After the turn completes, list output files scoped to this session:
for await (const f of client.beta.files.list({
  scope_id: session.id,
  betas: ["managed-agents-2026-04-01"],
})) {
  if (!f.downloadable) continue; // the list also holds the files you mounted
  console.log(f.filename, f.size_bytes);
  const resp = await client.beta.files.download(f.id);
  const text = await resp.text(); // text files only; use resp.arrayBuffer() for binary outputs
}
```

**Requirements and caveats:**
- A self-hosted sandbox has no `/mnt/session/outputs/`, and its worker doesn't upload deliverables. There, name an output directory under the working directory in the agent's system prompt (by its full path), and collect the files yourself.
- The `write` tool (or `bash`) must be enabled for the agent to create output files.
- Session-scoped `files.list` / `files.download` return the outputs written to `/mnt/session/outputs/`.
- The filter parameter is **`scope_id`** (REST query param `?scope_id=<session_id>`). Filtering by `scope_id` requires the `managed-agents-2026-04-01` header, which `client.beta.files` does not add, so pass `betas: ["managed-agents-2026-04-01"]` explicitly (on raw HTTP, send `anthropic-beta: managed-agents-2026-04-01`).
- The list call uses the `beta` files namespace only to pass that header; upload and download also work on `client.files`.
- `scope_id` requires `@anthropic-ai/sdk` >= 0.88.0 / `anthropic` (Python) >= 0.92.0 - older versions don't type it.
- In the `ant` CLI, use `ant beta:files list --scope-id <session_id> --beta managed-agents-2026-04-01`.
- Pass the session ID returned by `sessions.create()` verbatim (e.g. `sesn_011CZx...`) - the API validates the prefix.
- There's a brief indexing lag (~1-3s) between `session.status_idle` and output files appearing in `files.list`. Retry once or twice if no downloadable files show up (mounted inputs can keep the list itself non-empty).
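
The retry for the indexing lag can be sketched as follows. `listOutputs`, the trimmed-down `FilesLister` interface, and the default attempt count and delay are assumptions; only the `files.list` parameters and the `downloadable` field come from this page.

```ts
interface ListedFile {
  id: string;
  filename: string;
  downloadable?: boolean;
}

// Hypothetical minimal view of the client: just the call this helper needs.
interface FilesLister {
  beta: {
    files: { list(params: { scope_id: string; betas: string[] }): AsyncIterable<ListedFile> };
  };
}

async function listOutputs(
  client: FilesLister,
  sessionId: string,
  attempts = 3,   // assumption: first try plus two retries
  delayMs = 1500, // assumption: chosen to cover the ~1-3s lag
): Promise<ListedFile[]> {
  for (let attempt = 1; attempt <= attempts; attempt++) {
    const outputs: ListedFile[] = [];
    for await (const f of client.beta.files.list({
      scope_id: sessionId,
      betas: ["managed-agents-2026-04-01"],
    })) {
      if (f.downloadable) outputs.push(f); // skip mounted inputs
    }
    if (outputs.length > 0) return outputs;
    if (attempt < attempts) await new Promise((resolve) => setTimeout(resolve, delayMs));
  }
  return []; // nothing indexed, or the agent wrote nothing
}
```

This returns as soon as any output is visible; if you expect specific filenames, check for those instead of a non-empty result.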

> **Fallback when `scope_id` filtering is unavailable** (older SDK, or endpoint returns an error): send a follow-up `user.message` asking the agent to `read` each file under `/mnt/session/outputs/` and return the contents. The agent streams the file bodies back as `agent.message` text. This works for text files only and costs output tokens - use it to unblock, not as the primary path.
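
A minimal sketch of that follow-up message. The `content` block shape, the prompt wording, and the `outputDumpEvent` name are assumptions; check the session events reference for the exact payload and send call.

```ts
// Hypothetical helper: builds the user.message event for the text-only fallback.
function outputDumpEvent(filenames: string[] = []) {
  const dir = "/mnt/session/outputs/";
  const target =
    filenames.length > 0
      ? filenames.map((f) => dir + f).join(", ") // naming files limits output tokens
      : `every file under ${dir}`;
  return {
    type: "user.message",
    // assumption: content is a list of text blocks
    content: [{ type: "text", text: `Read ${target} and return the full contents verbatim.` }],
  };
}
```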

This gives you a bidirectional file bridge: upload reference data in, download agent artifacts out.

### GitHub Repositories

A `github_repository` resource clones a GitHub repository into the session container during initialization, before the agent begins execution. The agent can read, edit, commit, and push via `bash` (`git`). Multiple repositories per session are supported - add one `resources` entry per repo. Repositories are cached, so future sessions that use the same repository start faster.

Mounting a repository also loads any skills stored in its root `.claude/skills` directory - discovered once per session, from the repository state checked out at session start (cloud sandboxes only). See `shared/managed-agents-tools.md` -> Skills from a GitHub repository.

Repositories are attached for the lifetime of the session - to change which repositories are mounted, create a new session. You **can** rotate a repository's `authorization_token` on a running session via `client.beta.sessions.resources.update(resource_id, {session_id, authorization_token})`; the resource `id` is returned at session creation and by `resources.list()`.
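
A minimal sketch of a token rotation: find the resource by repo URL, then call `resources.update` with its `id`. `rotateRepoToken` and the trimmed-down interfaces are hypothetical, and it is an assumption that returned resources echo `type` and `url`.

```ts
// Assumed subset of a resource as returned at session creation or by resources.list().
interface SessionResource {
  id: string;
  type: string;
  url?: string;
}

// Hypothetical minimal view of the client: just the call this helper needs.
interface ResourceUpdater {
  beta: {
    sessions: {
      resources: {
        update(
          resourceId: string,
          params: { session_id: string; authorization_token: string },
        ): Promise<unknown>;
      };
    };
  };
}

async function rotateRepoToken(
  client: ResourceUpdater,
  sessionId: string,
  resources: SessionResource[],
  repoUrl: string,
  newToken: string,
): Promise<string> {
  const repo = resources.find((r) => r.type === "github_repository" && r.url === repoUrl);
  if (!repo) throw new Error(`no github_repository resource for ${repoUrl}`);
  await client.beta.sessions.resources.update(repo.id, {
    session_id: sessionId,
    authorization_token: newToken,
  });
  return repo.id; // the resource that was updated
}
```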

**Fields:**

| Field | Required | Notes |
|---|---|---|
| `type` | Yes | `"github_repository"` |
| `url` | Yes | The GitHub repository URL |
| `authorization_token` | Yes | GitHub Personal Access Token with repository access. **Never echoed in API responses.** |
| `mount_path` | No | Path where the repository will be cloned. Defaults to `/workspace/<repo-name>`. |
| `checkout` | No | `{type: "branch", name: "..."}` or `{type: "commit", sha: "..."}`. Defaults to the repo's default branch. |
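
A minimal sketch that builds these entries and computes where each repo will be cloned. `repoResource` and `clonePath` are hypothetical, and the URL must have the form `https://github.com/<owner>/<repo>`, without a `.git` suffix.

```ts
type Checkout = { type: "branch"; name: string } | { type: "commit"; sha: string };

interface RepoResource {
  type: "github_repository";
  url: string;
  authorization_token: string;
  mount_path?: string;
  checkout?: Checkout;
}

// Hypothetical builder: omitted options fall back to the server defaults.
function repoResource(
  url: string,
  token: string,
  options: { mount_path?: string; checkout?: Checkout } = {},
): RepoResource {
  return { type: "github_repository", url, authorization_token: token, ...options };
}

// Hypothetical helper: explicit mount_path, else /workspace/<repo-name>.
function clonePath(repo: RepoResource): string {
  if (repo.mount_path) return repo.mount_path;
  const segments = new URL(repo.url).pathname.split("/").filter(Boolean);
  const repoName = segments[segments.length - 1];
  return `/workspace/${repoName}`;
}
```

Two repositories with the same name under different owners would share a default path, so give at least one an explicit `mount_path`. A `commit` checkout pins the starting state, while a `branch` checkout follows the branch head at session start.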

**Token permission levels** (fine-grained PATs):
- `Contents: Read` - clone only
- `Contents: Read and write` - push changes and create pull requests

**How auth works:** `authorization_token` is never placed inside the container. `git pull` / `git push` and GitHub REST calls against the attached repository are routed through an Anthropic-side git proxy that injects the token after the request leaves the sandbox. Code running in the container - including anything the agent writes - cannot read or exfiltrate it.

> Important: **To generate pull requests** you also need GitHub **MCP server** access - the `github_repository` resource gives filesystem + git access only. See `shared/managed-agents-tools.md` -> MCP Servers. The PR workflow is: edit files in the mounted repo -> push branch via `bash` (authenticated via the git proxy using `authorization_token`) -> create PR via the MCP `create_pull_request` tool (authenticated via the vault).

**TypeScript:**

```ts
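import Anthropic from '@anthropic-ai/sdk';

const client = new Anthropic();
// `envId` and `vaultId` refer to an environment and a vault created earlier

// 1. Create the agent - declare GitHub MCP (no auth here)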
const agent = await client.beta.agents.create(
  {
    name: 'GitHub Agent',
    model: 'claude-opus-5-6',
    mcp_servers: [
      { type: 'url', name: 'github', url: 'https://api.githubcopilot.com/mcp/' },
    ],
    tools: [
      {
        type: 'agent_toolset_20260401',
        default_config: { enabled: true, permission_policy: { type: 'auto' } },
        configs: [
          { name: 'web_fetch', enabled: false },
          { name: 'web_search', enabled: false },
        ],
      },
      { type: 'mcp_toolset', mcp_server_name: 'github' },
    ],
  },
);

// 2. Start a session - attach vault for MCP auth + mount the repo
const session = await client.beta.sessions.create({
  agent: agent.id,
  environment_id: envId,
  vault_ids: [vaultId],  // vault contains the GitHub MCP OAuth credential
  resources: [
    {
      type: 'github_repository',
      url: 'https://github.com/owner/repo',
      authorization_token: process.env.GITHUB_TOKEN,  // repo clone token (!= MCP auth)
      checkout: { type: 'branch', name: 'main' },
    },
  ],
});
```

**Python:**

```python
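import os

import anthropic

client = anthropic.Anthropic()
# `env_id` and `vault_id` refer to an environment and a vault created earlier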

agent = client.beta.agents.create(
    name="GitHub Agent",
    model="claude-opus-5-6",
    mcp_servers=[{
        "type": "url",
        "name": "github",
        "url": "https://api.githubcopilot.com/mcp/",
    }],
    tools=[
        {
            "type": "agent_toolset_20260401",
            "default_config": {"enabled": True, "permission_policy": {"type": "auto"}},
            "configs": [
                {"name": "web_fetch", "enabled": False},
                {"name": "web_search", "enabled": False},
            ],
        },
        {"type": "mcp_toolset", "mcp_server_name": "github"},
    ],
)

session = client.beta.sessions.create(
    agent=agent.id,
    environment_id=env_id,
    vault_ids=[vault_id],  # vault contains the GitHub MCP OAuth credential
    resources=[{
        "type": "github_repository",
        "url": "https://github.com/owner/repo",
        "authorization_token": os.environ["GITHUB_TOKEN"],  # repo clone token (!= MCP auth)
        "checkout": {"type": "branch", "name": "main"},
    }],
)
```

---

## Files API

Upload and manage files for use as session resources, and download files the agent wrote to `/mnt/session/outputs/`.

| Operation        | Method   | Path                                  | SDK |
| ---------------- | -------- | ------------------------------------- | --- |
| Upload           | `POST`   | `/v1/files`                           | `client.beta.files.upload({ file })` |
| List             | `GET`    | `/v1/files?scope_id=...`              | `client.beta.files.list({ scope_id, betas: ["managed-agents-2026-04-01"] })` |
| Get Metadata     | `GET`    | `/v1/files/{id}`                      | `client.beta.files.retrieveMetadata(id)` |
| Download         | `GET`    | `/v1/files/{id}/content`              | `client.beta.files.download(id)` -> `Response` |
| Delete           | `DELETE` | `/v1/files/{id}`                      | `client.beta.files.delete(id)` |

The `scope_id` filter on List scopes the results to that session: the files it wrote to `/mnt/session/outputs/`, plus the files you mounted (skip those by checking `downloadable`). Without the filter, you get all files uploaded to your account.
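
On raw HTTP, the scoped and unscoped List calls differ in the query string and the beta header. A minimal sketch; `listFilesRequest` is hypothetical, and the base URL plus the `x-api-key` / `anthropic-version` headers follow the usual Claude API conventions.

```ts
// Hypothetical helper: returns the arguments for fetch(url, init).
function listFilesRequest(apiKey: string, sessionId?: string) {
  const url = new URL("https://api.anthropic.com/v1/files");
  const headers: Record<string, string> = {
    "x-api-key": apiKey,               // Claude API auth header
    "anthropic-version": "2026-10-21", // API version header
  };
  if (sessionId !== undefined) {
    url.searchParams.set("scope_id", sessionId); // pass the session ID verbatim
    headers["anthropic-beta"] = "managed-agents-2026-04-01"; // required for scope_id
  }
  return { url: url.toString(), init: { method: "GET", headers } };
}
```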
