# Managed Agents - Events & Steering

## Events

### Sending Events

Send events to a session via `POST /v1/sessions/{id}/events`.

| Event Type                | When to Send                                        |
| ------------------------- | --------------------------------------------------- |
| `user.message`            | Send a user message |
| `user.interrupt`          | Interrupt the agent while it's running |
| `user.tool_confirmation`  | Approve/deny a tool call that paused for approval (`always_ask`, or `auto` when the server reached no determination) |
| `user.custom_tool_result` | Provide result for a custom tool call |
| `user.define_outcome`     | Start a rubric-graded iterate loop - see `shared/managed-agents-outcomes.md` |
| `system.message`          | Append privileged system-level context for this turn and every turn after it; see § Adding system context mid-session |

#### Adding system context mid-session (`system.message`)

The `system` field on the agent definition sets the top-level system prompt and is fixed for the session's lifetime. A `system.message` event **appends** to the session's system context as a `role: "system"` turn - it does not replace that prompt. The content applies to the accompanying turn and all subsequent turns. Use it for a different persona, revised constraints, or runtime-fetched context that should shape behavior going forward:

```python
client.beta.sessions.events.send(
    session.id,
    events=[
        {
            "type": "system.message",
            "content": [
                {"type": "text", "text": "The user's current timezone is America/New_York."},
            ],
        },
    ],
)
```

Constraints:

- **Model-gated: Claude Fable 5.2, Claude Mythos 5.2, Claude Fable 5.1, Claude Mythos 5.1, Claude Fable 5, Claude Mythos 5, Claude Opus 4.8 and later, Claude Sonnet 5.5 and later, and Claude Haiku 5.5 (not Claude Sonnet 5).** Only the agent's **primary** model is checked - `system.message` lands on the primary thread only, so subagent models are not considered. On an unsupported primary model the event is rejected with a `model_does_not_support_mid_conversation_system` validation error.
- **While the session is idle with `stop_reason: requires_action`** (blocked on `user.custom_tool_result` / `user.tool_confirmation`), a `system.message` is accepted **only when it trails a tool result event in the same request**. Sent on its own - or alongside a `user.message` - it is rejected until the pending tool events are resolved. With async tools (`shared/managed-agents-async-tools.md`), it can also follow a `user.message` in the same request.
- `content` accepts 1-1000 text items.
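
A minimal sketch of how a client might respect these constraints when assembling the `events` list, assuming no async tools. The helper name `build_system_batch` and its parameters are hypothetical, and tool result events are passed through as opaque dicts you have already built:

```python
def build_system_batch(texts, tool_results=(), requires_action=False):
    """Hypothetical helper: return an `events` list ending in a system.message."""
    if not 1 <= len(texts) <= 1000:
        raise ValueError("system.message content accepts 1-1000 text items")
    if requires_action and not tool_results:
        # Assumes no async tools: alone, the event would be rejected here.
        raise ValueError("resolve the pending tool events in the same request")
    system_event = {
        "type": "system.message",
        "content": [{"type": "text", "text": text} for text in texts],
    }
    # Tool results go first so the system.message trails them.
    return [*tool_results, system_event]
```

The returned list can be passed as `events=` to `client.beta.sessions.events.send(...)`. The model check is left to the server, which rejects unsupported primary models.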

### Receiving Events

Three methods:

1. **Streaming (SSE)**: `GET /v1/sessions/{id}/events/stream` - real-time Server-Sent Events. **Long-lived** - the server sends periodic heartbeats to keep the connection alive.
2. **Polling**: `GET /v1/sessions/{id}/events` - paginated event list (query params: `limit` default 1000, `page`). **Returns immediately** - this is a plain paginated GET, not a long-poll.
3. **Webhooks**: Anthropic POSTs session state transitions to your HTTPS endpoint - thin payloads (IDs only), HMAC-signed, Console-registered. See `shared/managed-agents-webhooks.md`.

**No-code inspection - the Console session viewer** (Console sidebar -> **Managed Agents** -> **Sessions**; Developers and Admins only). Point users here for debugging before they parse the stream themselves:

- A session list (ID, name, status, agent, tokens in/out, cost; filter by status/created, search by ID).
- A **timeline minimap** with one lane per thread in multiagent sessions.
- The **transcript** grouped by model request (thinking, tool calls with inputs/results, streaming text), with a **Filter events** box (matches ID, type, tool name, or text; Enter steps between matches) and copy/download-as-JSON (filtered export when a filter is active).
- An **Inspector** side panel (toggle with `d`) with five tabs:
  - **Session** - details, metadata, cumulative-cost chart vs. budget.
  - **Events** - raw events in server order, JSON per event, plus a **Deltas** view for messages that streamed while the page was open.
  - **Tools** - every configured tool with call counts, failures, median duration; jump to any call.
  - **Resources** - mounted files, repos, memory stores with per-session memory changes, `/mnt/session/outputs` files, skills under `/workspace/skills`.
  - **Threads** - status, context size, cost per thread; context-size chart for the current thread; switch threads.

Deep-link with `?event={event_id}` on the session URL - handy to include in error reports alongside the Console link from `shared/managed-agents-core.md`.

All **persisted** events carry `id`, `type`, and `processed_at` (ISO 8601), set when the event finishes processing. On events you send, `processed_at` is `null` while the event is still queued behind earlier ones - **except** `user.define_outcome`, `user.custom_tool_result`, and `user.tool_result`, which are processed on receipt and echoed back with `processed_at` already populated. The stream-only `event_start` / `event_delta` preview events (see § Live previews) carry only the `id` of the event they preview.

> Warning: **Robust polling (raw HTTP).** If you bypass the SDK and roll your own poll loop, don't rely on `requests` or `httpx` timeouts as wall-clock caps - they're **per-chunk** read timeouts, reset every time a byte arrives. A trickling response (heartbeats, a wedged chunked-encoding body, a misbehaving proxy) can keep the call blocked indefinitely even with `timeout=(5, 60)` or `httpx.Timeout(120)`. Neither library has a "total wall-clock" timeout built in. For a hard deadline: track `time.monotonic()` at the loop level and break/cancel if a single request exceeds your budget (e.g. via a watchdog thread, or `asyncio.wait_for()` around async httpx). **Prefer the SDK** - `client.beta.sessions.events.stream()` and `client.beta.sessions.events.list()` handle timeout + retry sanely.
>
> If `GET /v1/sessions/{id}/events` (paginated) ever hangs after headers, you've likely hit `GET /v1/sessions/{id}/events/stream` by mistake or a server-side stall - report it; don't treat it as a client-config problem.
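
A minimal sketch of the `asyncio.wait_for()` option, using only the standard library. `trickling_request` is a hypothetical stand-in for an async httpx call whose body arrives one byte at a time, and `with_deadline` is a hypothetical wrapper name:

```python
import asyncio


async def trickling_request(chunks, gap_s):
    """Hypothetical stand-in for an HTTP read that receives one byte per gap."""
    body = b""
    for _ in range(chunks):
        # Every gap is short, so a per-chunk read timeout would never fire.
        await asyncio.sleep(gap_s)
        body += b"."
    return body


async def with_deadline(request, deadline_s):
    """Cap the whole request; return None if it overruns (it is cancelled)."""
    try:
        return await asyncio.wait_for(request, timeout=deadline_s)
    except asyncio.TimeoutError:
        return None
```

The deadline wraps the entire awaitable rather than each read, so it holds no matter how often bytes arrive. A poll loop would treat `None` as "retry".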

### Event Types (Received)

Event types use dot notation, grouped by namespace:

| Event Type | Description |
| --- | --- |
| `agent.message` | Agent text output |
| `agent.thinking` | Progress signal that the agent is thinking - it does **not** carry the thinking content |
| `agent.tool_use` | Agent used a built-in tool (`agent_toolset_20260401`). Carries `evaluated_permission` (`allow`/`ask`/`deny`) and usually `evaluation` - see `shared/managed-agents-tools.md` § `evaluated_permission` and `evaluation` |
| `agent.tool_result` | Result from a built-in tool |
| `agent.mcp_tool_use` | Agent used an MCP tool. Carries `evaluated_permission` and usually `evaluation`, same as `agent.tool_use` |
| `agent.mcp_tool_result` | Result from an MCP tool |
| `agent.custom_tool_use` | Agent invoked a custom tool. Read its `evaluated_permission` to see whether to run the call and send `user.custom_tool_result` (`shared/managed-agents-tools.md` § Custom Tools) |
| `agent.thread_context_compacted` | Conversation context was compacted |
| `session.status_idle` | Agent has stopped working and is awaiting input. It is either waiting for a `user.message` to continue, blocked on a `user.custom_tool_result` or `user.tool_confirmation`, or paused because the session budget cap was reached. The attached `stop_reason` says which. With async tools, a call can wait on you without the session going idle (`shared/managed-agents-async-tools.md`). |
| `session.status_running` | Session has started running, and the agent is actively working. |
| `session.status_rescheduled` | Session is (re)scheduling after a retryable error has occurred, ready to be picked up by the orchestration system. |
| `session.status_terminated` | Session ended and is irreversibly unusable - **on completion or on error**, not error-only. |
| `session.updated` | A session update changed at least one field - carries only the changed fields (a budget removal carries `budget: null`) |
| `session.usage` | Snapshot of the session's cumulative usage and tracked list cost - see § Reaching a session budget below |
| `session.error` | Error occurred during processing |
| `span.model_request_start` | Model inference started |
| `span.model_request_end` | Model inference completed |
| `span.outcome_evaluation_start` / `_ongoing` / `_end` | Grader progress for outcome-oriented sessions - see `shared/managed-agents-outcomes.md` |
| `session.thread_created` | Subagent thread spawned (multiagent), an advisor consultation started (thread name `anthropic.advisor`), or a workflow run created a thread (`workflow_run_id` is the run's id, and `null` on any other thread) - see `shared/managed-agents-multiagent.md` |
| `session.thread_status_running` / `_idle` / `_rescheduled` / `_terminated` | Thread status transitions - mostly seen in multiagent sessions, but a single-agent session's primary thread also emits `_idle` when pausing at a session budget (§ Reaching a session budget). `_idle` carries `stop_reason`. |
| `agent.thread_message_sent` / `_received` | Cross-thread message, carries `to_session_thread_id` / `from_session_thread_id` (multiagent) |
| `workflow_run.created` / `.status_running` / `.status_idle` / `.status_ended` / `.phase_started` / `.phase_ended` / `.error` | Workflow run lifecycle: the run was created, is running or idle, or ended (with `result`); one of its phases started or ended; or the server reports a run error or a refused start - see `shared/managed-agents-multiagent.md` § Dynamic workflows |

The stream also echoes back user-sent events (`user.message`, `user.interrupt`, `user.tool_confirmation`, `user.tool_result`, `user.custom_tool_result`, `user.define_outcome`) - except a `user.interrupt` sent while the session is paused at its budget, which is accepted and ignored and never appears (§ Reaching a session budget), and a `user.tool_confirmation` for a call that closed first.

Stream-only delta preview events (`event_start`, `event_delta`) are the one exception to the `{domain}.{action}` naming convention - see § Live previews below; they never appear in `GET /v1/sessions/{id}/events`.
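
One way to use the naming convention is to route events by exact type first and by domain second. This is a sketch over plain event dicts; `domain`, `dispatch`, and the `"preview"` label are hypothetical names, not part of the API:

```python
PREVIEW_TYPES = {"event_start", "event_delta"}


def domain(event_type):
    """Return the part before the dot; previews have no dot, so label them."""
    if event_type in PREVIEW_TYPES:
        return "preview"  # hypothetical label, not a wire value
    return event_type.partition(".")[0]


def dispatch(event, handlers):
    """Prefer a handler for the exact type, then one for the whole domain."""
    handler = handlers.get(event["type"]) or handlers.get(domain(event["type"]))
    # Unhandled types are ignored instead of raising.
    return handler(event) if handler else None
```

Ignoring unhandled types keeps the loop working for event families a client does not care about, such as `workflow_run.*` in a single-agent session.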

---

## Live previews

By default, assistant text reaches the stream as buffered `agent.message` events - emitted only after the model request that produced them finishes. **Live previews** let you render that text incrementally while the model is still generating. The buffered `agent.message` is always the authoritative record; a client that ignores previews still receives a complete, correct stream. The wire format is **not** Messages-API streaming: the delta type is `content_delta`, not `content_block_delta`, so Messages-API accumulator code does not carry over unchanged.

**Opt in per stream connection** by adding the `event_deltas[]` query parameter, repeated once per event type to preview. Accepted values: `agent.message`, `agent.thinking` - any other value returns a 400, as does a request with more than 100 values. **Both stream endpoints accept it:** the session-level stream (`GET /v1/sessions/{id}/events/stream`) and each session thread's own stream (`GET /v1/sessions/{sid}/threads/{tid}/stream`). In a shell, quote the URL or percent-encode the brackets as `%5B%5D` - bare `[]` is a glob pattern.

**Previews are thread-scoped.** A connection previews only the thread it is reading. A child thread's previews are delivered on that child's stream and are *never* cross-posted to the session-level stream, whose previews stay scoped to the primary thread. To watch a subagent's text as the model generates it, open that subagent's thread stream - see `shared/managed-agents-multiagent.md`. Run one accumulator instance per connection.

```python
stream = client.beta.sessions.events.stream(
    session_id=session.id,
    event_deltas=["agent.message"],
)
```
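
For a raw HTTP client, a minimal sketch of building either stream path with the repeated, percent-encoded parameter. The helper name `stream_path` is hypothetical; the host, auth, and beta headers are left out:

```python
from urllib.parse import urlencode

PREVIEWABLE = {"agent.message", "agent.thinking"}


def stream_path(session_id, event_deltas=(), thread_id=None):
    """Hypothetical helper: path plus query for a session or thread stream."""
    if len(event_deltas) > 100 or not set(event_deltas) <= PREVIEWABLE:
        raise ValueError("the server would answer this with a 400")
    if thread_id is None:
        path = f"/v1/sessions/{session_id}/events/stream"
    else:
        # Thread streams have no /events/ segment.
        path = f"/v1/sessions/{session_id}/threads/{thread_id}/stream"
    # A list of pairs repeats the key; urlencode turns [] into %5B%5D.
    query = urlencode([("event_deltas[]", kind) for kind in event_deltas])
    return f"{path}?{query}" if query else path
```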

When a previewed event begins, the stream emits an `event_start` carrying the upcoming event's `type` and `id`; for `agent.message` it's followed by `event_delta` events carrying incremental text:

```json
{"type": "event_start", "event": {"type": "agent.message", "id": "sevt_01abc..."}}
{"type": "event_delta", "event_id": "sevt_01abc...", "delta": {"type": "content_delta", "index": 0, "content": {"type": "text", "text": "Here is the summary"}}}
```

`event_start` and `event_delta` have no `id` or `processed_at` of their own - the only identifier they carry is the `id` of the event they preview. For `agent.thinking`, **only** the `event_start` is emitted (a "thinking has started" signal) - no deltas follow, and the buffered `agent.thinking` that concludes the preview carries no thinking content either. It is a progress signal, not a content carrier; there is nothing to read out of it.

**Accumulate-and-reconcile pattern.** Treat the preview as a scratch buffer keyed by `(event_id, index)`:

1. On `event_start`, create an empty entry for the announced `id`.
2. On each `event_delta`, append `delta.content.text` to `(event_id, delta.index)` and render the running text.
3. When the buffered `agent.message` arrives, match it by `id`, **discard the accumulated preview**, and render the message's content instead.

The identifiers always line up: `event_start.event.id`, every `event_delta.event_id`, and the buffered event's `id` are the same value. On a normal turn the order is fixed: `session.status_running` -> `span.model_request_start` -> `event_start` -> `event_delta`* -> buffered `agent.message` -> `span.model_request_end`. If the turn errors or is interrupted the buffered event may never arrive, but `span.model_request_end` still does - close any unreconciled preview when you see it.

Python/TypeScript/Go SDKs ship an accumulator helper that implements this; in other SDKs apply the manual pattern to the generated event types.

**Two guarantees the pattern relies on:** concatenating a preview's deltas in arrival order, keyed by `(event_id, index)`, yields a *prefix* of `content[index].text` in the buffered event (a prefix, not necessarily the whole text - deltas may be shed under load); and a connection emits at most one `event_start` per `event_id`, with the buffered event as the last thing that connection delivers for that `id`.
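
A minimal sketch of the manual pattern over plain event dicts; it is not the SDK's accumulator helper. The class name `PreviewAccumulator` and the `"preview"` / `"final"` labels are hypothetical, and the buffered message's `content` is assumed to be a list of blocks with `type` and `text`:

```python
class PreviewAccumulator:
    """Hypothetical accumulator; use one instance per stream connection."""

    def __init__(self):
        self.open = {}  # event_id -> {content index: text so far}

    def feed(self, event):
        """Return ("preview" | "final", text) when there is text to render."""
        kind = event["type"]
        if kind == "event_start":
            self.open[event["event"]["id"]] = {}
        elif kind == "event_delta":
            delta = event["delta"]
            parts = self.open.setdefault(event["event_id"], {})
            index = delta["index"]
            parts[index] = parts.get(index, "") + delta["content"]["text"]
            return "preview", "".join(parts[i] for i in sorted(parts))
        elif kind == "span.model_request_end":
            # Errored or interrupted turns may leave previews unreconciled.
            self.open.clear()
        else:
            # A buffered event with a matching id closes its preview.
            self.open.pop(event.get("id"), None)
            if kind == "agent.message":
                # Assumed block shape: {"type": "text", "text": ...}
                blocks = event["content"]
                return "final", "".join(b["text"] for b in blocks if b["type"] == "text")
        return None
```

The `"final"` text replaces the preview rather than extending it, so shed deltas never leave a truncated message on screen.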

**Limitations:**
- **Best effort** - under load the server may shed deltas for an event; you receive a contiguous prefix and then no further deltas for that event. The buffered `agent.message` still arrives complete. Never treat an accumulated preview as final.
- **No replay on reconnect** - deltas are delivered only to the connection that opted in, while it's open; this holds for the session-level stream and each thread stream alike. A connection opened after a model request started receives no deltas for that in-flight event. After a drop, follow the consolidation pattern in § Reconnecting after a dropped stream - the history fetch returns any buffered events emitted during the gap; missed deltas cannot be re-requested.
- **One thread, text only** - previews cover assistant text on the thread the connection is reading. Tool use, tool results, MCP results, and activity on any *other* thread are never previewed on that connection.
- **Never persisted** - `event_start` / `event_delta` exist only on the live SSE stream, never in `GET /v1/sessions/{id}/events` or any thread's event history.

**Troubleshooting:**

| You see | What it means |
| --- | --- |
| Buffered events but no `event_start` / `event_delta` | This connection didn't opt in (`event_deltas[]` is per connection, not per session), or the turn ran on a different thread. List `GET /v1/sessions/{sid}/threads` to find which one ran. |
| 404 on the stream URL | Wrong path or ID, or the request carries no managed-agents beta header - the thread endpoints are beta-gated, so without it they don't exist. The thread path is `/threads/{tid}/stream`, **not** `/threads/{tid}/events/stream` (which doesn't exist) and not `/events/stream` (session level only). |
| 400 naming `event_deltas` | Only `agent.message` and `agent.thinking` are accepted, max 100 values. |

---

## Steering Patterns

Practical patterns for driving a session via the events surface.

### Stream-first ordering

**Open the stream before sending events.** The stream only delivers events that occur *after* it's opened - it does not replay current state or historical events. If you send a message first and open the stream second, events emitted before it opens (including fast status transitions) never arrive on that stream; list the session's events to read them.

```ts
// openStream / sendMessage are placeholders for your own SDK wrappers

// Correct - open the stream, then send
{
  const stream = await openStream(sessionId);  // opens SSE connection
  await sendMessage(sessionId, text);
}

// Wrong - events emitted before the stream opens never arrive on it
{
  await sendMessage(sessionId, text);
  const stream = await openStream(sessionId);
}
```

**For full history,** use `GET /v1/sessions/{id}/events` (paginated list) - the stream only gives you live events from connection onward.

### Reconnecting after a dropped stream

**The SSE stream has no replay.** If your connection drops (httpx read timeout, network blip) and you reconnect, you only get events emitted *after* reconnection. Any events emitted during the gap are lost from the stream.

**The consolidation pattern:** on every (re)connect, overlap the stream with a history fetch and dedupe by event ID:

```python
def connect_with_consolidation(client, session_id):
    # 1. Open the SSE stream first
    stream = client.beta.sessions.events.stream(session_id=session_id)

    # 2. Fetch history to cover any gap
    history = client.beta.sessions.events.list(
        session_id=session_id,
    )

    # 3. Yield history first, then stream - dedupe by event.id
    seen = set()
    for ev in history:
        if not ev.processed_at:
            continue  # still queued: the stream sends it once it's processed
        seen.add(ev.id)
        yield ev
    for ev in stream:
        if ev.id not in seen:
            seen.add(ev.id)
            yield ev
```

For tool calls found in the history, skip any call that already has a result or that your own records show you started, and answer the rest. With async tools, see `shared/managed-agents-async-tools.md` -> Reconnecting.
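
A sketch of that filter for custom tool calls, over plain event dicts. The helper name `calls_to_answer` is hypothetical, and the field linking a result to its call is `custom_tool_use_id`, which holds the `agent.custom_tool_use` event's id:

```python
# Results point back at their call through this field.
RESULT_LINK = "custom_tool_use_id"


def calls_to_answer(history, started_ids):
    """Hypothetical helper: custom tool calls with no result and not yet started."""
    history = list(history)  # iterated twice below
    answered = {
        ev[RESULT_LINK] for ev in history if ev["type"] == "user.custom_tool_result"
    }
    return [
        ev
        for ev in history
        if ev["type"] == "agent.custom_tool_use"
        and ev["id"] not in answered
        and ev["id"] not in started_ids
    ]
```

`started_ids` is your own record of the calls you started, so it has to survive the reconnect. Each returned call still needs its `evaluated_permission` read before you run it.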

### Message queuing

**You don't have to wait for a response before sending the next message.** User events are queued server-side and processed in order. This is useful for chat bridges where the user sends rapid follow-ups:

```ts
const stream = await openStream(sessionId);
// All three go into one session; agent processes them in order
await sendMessage(sessionId, "Summarize the README");
await sendMessage(sessionId, "Actually also check the CONTRIBUTING guide");
await sendMessage(sessionId, "And compare the two");
// Read that stream - agent responds to all three as a coherent turn
```

You can send events to the session at any time; there is no need to wait for a specific session status before enqueuing new events via `client.beta.sessions.events.send()`. Two exceptions: while a call is waiting on you (`stop_reason: requires_action`) or the session is paused at its budget (`budget_reached`), only settle events are accepted - a `user.message` there is a 400 (with async tools, a session waiting on you usually accepts it: `shared/managed-agents-async-tools.md`). See § Reaching a session budget for the list of settle events.
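
A chat bridge could avoid those 400s by holding back non-settle events locally. A minimal sketch, assuming no async tools; `split_outbox` is a hypothetical name, and `stop_reason` is the `type` of the last session-level stop reason you saw (`None` while running):

```python
SETTLE_EVENTS = {
    "user.tool_confirmation",
    "user.tool_result",
    "user.custom_tool_result",
    "user.interrupt",
}
BLOCKING_REASONS = {"requires_action", "budget_reached"}


def split_outbox(outbox, stop_reason):
    """Hypothetical helper: return (send_now, hold), preserving order in each."""
    if stop_reason not in BLOCKING_REASONS:
        return list(outbox), []  # the server queues these in order
    # Assumes no async tools: only settle events go out while blocked.
    send_now = [ev for ev in outbox if ev["type"] in SETTLE_EVENTS]
    hold = [ev for ev in outbox if ev["type"] not in SETTLE_EVENTS]
    return send_now, hold
```

This is deliberately conservative: it also holds a `system.message`, even though one trailing a tool result would be accepted at `requires_action`.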

### Interrupt

A `user.interrupt` event **jumps the queue** (ahead of any pending user messages) and forces the session into `idle`. Exception: while the session is paused at its budget, an interrupt is accepted and ignored - it is never persisted and changes nothing (§ Reaching a session budget). Use this for "stop" / "nevermind" / "cancel" commands:

```ts
await client.beta.sessions.events.send(sessionId, {
  events: [{ type: 'user.interrupt' }],
});
```

The agent stops mid-task. It does not see the interrupt as a message - it just halts. Send a follow-up `user` event to explain what to do instead. If an outcome is active, the interrupt also marks `span.outcome_evaluation_end.result: "interrupted"` (see `shared/managed-agents-outcomes.md`) - though not at a budget pause, where the interrupt is accepted and ignored (see § Reaching a session budget).

**The interrupted turn ends with `stop_reason: end_turn`** - the same value a turn that finishes on its own carries. There is no interruption-specific stop reason, so a drain loop can't distinguish the two from `stop_reason` alone; track that you sent the interrupt.
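
One way to track that client-side, as a sketch over plain event dicts. `TurnTracker` and the `"interrupted"` / `"completed"` labels are hypothetical names; `stop_reason` is read as an object with a `type` field, matching § Event payloads:

```python
class TurnTracker:
    """Hypothetical helper that remembers whether we interrupted this turn."""

    def __init__(self):
        self.running = False
        self.interrupt_sent = False

    def note_sent(self, events):
        # An interrupt against an idle session is normally a no-op, so skip it.
        if self.running and any(ev["type"] == "user.interrupt" for ev in events):
            self.interrupt_sent = True

    def observe(self, event):
        """Return a label when the session goes idle, else None."""
        if event["type"] == "session.status_running":
            self.running = True
        elif event["type"] == "session.status_idle":
            interrupted = self.interrupt_sent
            self.running = self.interrupt_sent = False
            reason = event["stop_reason"]["type"]
            if reason == "end_turn":
                return "interrupted" if interrupted else "completed"
            return reason
        return None
```

Treat the label as best effort: a turn can finish on its own just before your interrupt is processed.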

**Against an already-`idle` session an interrupt is normally a no-op.** The exception is a session on a self-hosted environment whose worker failed the claimed work item (a memory-store mount error, for instance): it sits `idle` with `stop_reason: requires_action` and no error event, and `user.interrupt` re-queues the work for the next worker claim (`shared/managed-agents-self-hosted-sandboxes.md` § Memory stores -> Troubleshooting).

**In a multiagent session, omitting `session_thread_id` interrupts every non-archived thread, including the primary** - it is not primary-only. Pass `session_thread_id` to stop one thread. See `shared/managed-agents-multiagent.md`; for the effect on dynamic workflow runs, see its § Dynamic workflows -> Interrupting with runs open.

> **Note**: Interrupt events may have empty IDs in the current implementation. When troubleshooting, use the `processed_at` timestamp along with surrounding event IDs. (Not applicable to an interrupt sent at the budget cap - that event is never persisted, so there is nothing to locate.)

### Reaching a session budget

A session created with a budget (see `shared/managed-agents-core.md` § Session budgets) pauses instead of overspending. Before every model request, the platform checks whether consumed list cost has reached the cap. If it has, the thread pauses and the session goes idle with `stop_reason: budget_reached` rather than terminating. On the stream, the pause arrives as three events, in order:

1. `session.thread_status_idle` with `stop_reason: budget_reached`, for each thread as it pauses. When a thread's final request both crosses the cap and finishes its turn, that thread reports `stop_reason: end_turn` while the session still reports `budget_reached` - key on the **session-level** `stop_reason`, not thread-level ones, to detect the pause.
2. `session.usage` - a snapshot of the session's cumulative usage and tracked list cost.
3. `session.status_idle` with `stop_reason: budget_reached`. The `session.usage` event always immediately precedes this idle.
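
The sequence above can be detected with a small scan that ignores thread-level idles. A sketch over plain event dicts; `find_budget_pause` is a hypothetical name, and `stop_reason` is read as an object with a `type` field, matching § Event payloads:

```python
def find_budget_pause(events):
    """Hypothetical helper: return the usage snapshot for a budget pause, else None."""
    last_usage = None
    for ev in events:
        if ev["type"] == "session.usage":
            last_usage = ev
        elif (
            # Session-level only: a thread idle may say end_turn at the cap.
            ev["type"] == "session.status_idle"
            and ev["stop_reason"]["type"] == "budget_reached"
        ):
            return last_usage  # session.usage immediately precedes this idle
    return None
```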

While at the cap the session accepts **only settle events** (`user.tool_confirmation`, `user.tool_result`, `user.custom_tool_result`, `user.interrupt`); anything that starts new work, including `user.message`, is a 400 naming that list. A `user.interrupt` sent while the session is paused at its budget (all threads paused at the cap) is accepted and ignored: it does not appear in the event list and changes nothing. Raise or remove the budget to continue.

When one thread waits on a tool ask and another is paused at the cap, the session-level `stop_reason` is `requires_action`, not `budget_reached` - settling the ask doesn't trigger a model request, so respond as usual.

With a workflow run open, see `shared/managed-agents-multiagent.md` § Dynamic workflows: an interrupt at the cap ends no run (the budget has already paused them), and each run the budget pauses gets `workflow_run.status_idle`, then `workflow_run.status_running` when it resumes.

**No event you send resumes a session paused at its cap.** Update the session's budget instead: change it to a value above the consumed list cost (higher or lower than the old cap), or remove it with `"budget": null`. An accepted update resumes the paused work automatically.

**`session.usage`** carries the session's cumulative token totals, `list_cost` (`{amount, currency}`, rounded to the nearest cent), `active_seconds` (concurrent-thread overlap counted once - the figure runtime cost is priced on), `server_tool_use` counts (`web_search_requests`, and `web_fetch_requests` - informational, currently always 0 since web fetch is not metered), and an echo of the session's `budget` when one is set. It appears in the events list and the session stream - a stream reader sees the final cost of the work that hit the cap without an extra fetch; child threads' own streams do not carry it.

The same totals live on the session object's `usage` field, and each thread's own `usage` carries per-thread `list_cost` and `active_seconds` - but per-thread costs do **not** sum to the session total: the session figure additionally includes session running time and each figure is rounded independently, so the session figure is the authoritative one.

To enforce a spend limit, set a budget rather than polling usage and interrupting the session yourself - the platform's gate runs before each model request.
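
To see why session-level `active_seconds` can be lower than the sum over threads, one reading of "overlap counted once" is the length of the union of the threads' active intervals. This sketch illustrates that reading only and is not the platform's metering code; `union_seconds` and the sample intervals are hypothetical:

```python
def union_seconds(intervals):
    """Total length of the union of (start, stop) intervals, in seconds."""
    total = 0.0
    covered_until = float("-inf")
    for start, stop in sorted(intervals):
        start = max(start, covered_until)  # skip the part already counted
        if stop > start:
            total += stop - start
            covered_until = stop
    return total


# Hypothetical threads: active for 0-10 s and 5-15 s, overlapping for 5 s.
threads = [(0, 10), (5, 15)]
per_thread_sum = sum(stop - start for start, stop in threads)  # 20
session_level = union_seconds(threads)  # 15.0
```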

### Event payloads

Some events carry useful metadata beyond the status change itself:

`session.status_idle` includes a `stop_reason` field that explains why the session stopped and what further action, if any, is required from you:

```json
{
  "id": "sevt_456",
  "processed_at": "2026-04-07T04:27:43.197Z",
  "stop_reason": {
    "event_ids": [
      "sevt_123"
    ],
    "type": "requires_action"
  },
  "type": "status_idle"
}
```
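
A sketch of using that payload, assuming `event_ids` lists the events the session is blocked on and that you keep already-seen events indexed by `id`. The helper name `blocking_events` is hypothetical:

```python
def blocking_events(idle_event, events_by_id):
    """Hypothetical helper: return (known events, ids still to look up)."""
    reason = idle_event["stop_reason"]
    if reason["type"] != "requires_action":
        return [], []
    # Assumption: event_ids names the events that are waiting on the client.
    ids = reason.get("event_ids", [])
    known = [events_by_id[i] for i in ids if i in events_by_id]
    missing = [i for i in ids if i not in events_by_id]
    return known, missing
```

A non-empty `missing` list suggests the connection opened late or dropped; the paginated events list can fill the gap.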

`span.model_request_end` contains a `model_usage` field for cost tracking and efficiency analysis:

```json
{
  "type": "span.model_request_end",
  "id": "sevt_456",
  "is_error": false,
  "model_request_start_id": "sevt_123",
  "model_usage": {
    "cache_creation_input_tokens": 0,
    "cache_read_input_tokens": 6656,
    "input_tokens": 3571,
    "output_tokens": 727
  },
  "processed_at": "2026-04-07T04:11:32.189Z"
}
```
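
A sketch of rolling these spans up into token totals and a cache-read share. It assumes `input_tokens` excludes cached tokens (the sample payload, where cache reads exceed `input_tokens`, is consistent with that); `summarize_usage` and `cache_read_share` are hypothetical names:

```python
from collections import Counter

FIELDS = (
    "cache_creation_input_tokens",
    "cache_read_input_tokens",
    "input_tokens",
    "output_tokens",
)


def summarize_usage(events):
    """Hypothetical helper: sum model_usage over span.model_request_end events."""
    totals = Counter()
    for ev in events:
        if ev["type"] == "span.model_request_end":
            for field in FIELDS:
                totals[field] += ev["model_usage"].get(field, 0)
    # Assumption: the three input fields are disjoint, so they sum to the prompt size.
    prompt = sum(totals[field] for field in FIELDS[:3])
    share = totals["cache_read_input_tokens"] / prompt if prompt else 0.0
    return {**{field: totals[field] for field in FIELDS}, "cache_read_share": share}
```

For the sample payload the share is 6656 / (0 + 6656 + 3571), roughly 0.65. For cost, prefer the `list_cost` on `session.usage` over recomputing it from tokens.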

**`agent.thread_context_compacted`** - emitted when the conversation history was summarized to fit the context window. Includes `pre_compaction_tokens` (not shown in this sample payload) so you know how much context was compacted:

```json
{
  "id": "sevt_abc123",
  "processed_at": "2026-03-24T14:05:15.787Z",
  "type": "agent.thread_context_compacted"
}
```

### Archive and delete

Leave sessions in place after a run: they're the user's debugging record in the Console session viewer. Archive (`client.beta.sessions.archive(sessionId)`: read-only, no unarchive) or delete (`client.beta.sessions.delete(sessionId)`: permanent) only when the user explicitly asks.

> Archiving an agent or environment is permanent too, and new sessions can't reference it. See `shared/managed-agents-overview.md` -> Common Pitfalls.


