# Managed Agents - Memory Stores

> **Public beta.** Memory stores ship under the `agent-memory-2026-07-22` beta header; the SDK sets it automatically on all `client.beta.memory_stores.*` calls. Don't add `managed-agents-2026-04-01` to these calls - sending both headers on a memory store request returns a 400. Attaching a store to a session is a session call and still uses `managed-agents-2026-04-01`. If `client.beta.memory_stores` is missing, upgrade to the latest SDK release.

By default, a session can't see what the agent learned in earlier sessions. A **memory store** is a workspace-scoped collection of small text documents that persists across sessions. When a store is attached to a session (via `resources[]`), it is mounted into the container as a filesystem directory; the agent reads and writes it with the ordinary file tools, and a system-prompt note tells it the mount is there.

Every mutation to a memory produces an immutable **memory version** (`memver_...`), giving you an audit trail, a history to roll back to, and the ability to redact content from a past version.

> Warning: **Never store credentials, API keys, or tokens in memory stores.** Memories persist across sessions and are returned verbatim into future contexts - a key written once is replayed into every later session that mounts the store. Use vault `environment_variable` credentials instead (`shared/managed-agents-tools.md` -> Vaults). If a secret has already been written, delete the memory and redact the affected versions (see "Redact a version" below).

## Object model

| Object | ID prefix | Scope | Notes |
| --- | --- | --- | --- |
| Memory store | `memstore_...` | Workspace | Attach to sessions via `resources[]` |
| Memory | `mem_...` | Store | One text file, addressed by `path` (<= 100KB each - prefer many small files) |
| Memory version | `memver_...` | Memory | Immutable snapshot per mutation; `operation` in `created` / `modified` / `deleted` |

## Create a store

`description` is passed to the agent so it knows what the store contains - write it for the model, not for humans.

```python
import anthropic

client = anthropic.Anthropic()  # reads ANTHROPIC_API_KEY from the environment

store = client.beta.memory_stores.create(
    name="User Preferences",
    description="Per-user preferences and project context.",
)
print(store.id)  # memstore_01Hx...
```

Other SDKs: TypeScript `client.beta.memoryStores.create({...})`; Go `client.Beta.MemoryStores.New(ctx, ...)`. See `shared/managed-agents-api-reference.md` -> SDK Method Reference for the full per-language table.

Stores support `retrieve` / `update` / `list` (with `include_archived`, `created_at_{gte,lte}` filters) / `delete` / **`archive`**. Archiving is permanent - there is no unarchive. An archived store can't be attached to new sessions or updated, and its memories can't be created or updated. Existing session attachments continue, but the store rejects new memory writes. Through the API you can still read and delete its memories, redact past versions, and delete the store.

### Seed with content (optional)

Pre-load reference material before any session runs. `memories.create` creates a memory at the given `path`; if a memory already exists there the call returns `409` (`memory_path_conflict_error`, with the `conflicting_memory_id`). The store ID is the first positional argument.

```python
client.beta.memory_stores.memories.create(
    store.id,
    path="/formatting_standards.md",
    content="All reports use GAAP formatting. Dates are ISO-8601...",
)
```
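
To seed several files and make the step safe to re-run, treat the `409` as "already seeded" and check the 100KB limit (102,400 bytes) up front. A minimal sketch: `seed_store` is a hypothetical helper, and it assumes SDK errors expose an HTTP `status_code`.

```python
from typing import Any

# The 100KB per-memory limit is 102,400 bytes.
MAX_MEMORY_BYTES = 102_400


def seed_store(client: Any, store_id: str, files: dict[str, str]) -> list[str]:
    """Hypothetical helper: create each path, skipping paths that already exist."""
    # Validate every size first so an oversized file fails before any write.
    for path, content in files.items():
        if len(content.encode("utf-8")) > MAX_MEMORY_BYTES:
            raise ValueError(f"{path} exceeds {MAX_MEMORY_BYTES} bytes; split it")

    created = []
    for path, content in files.items():
        try:
            client.beta.memory_stores.memories.create(
                store_id, path=path, content=content
            )
        except Exception as exc:
            # Assumption: SDK errors carry `status_code`; 409 = path occupied.
            if getattr(exc, "status_code", None) != 409:
                raise
            continue
        created.append(path)
    return created
```

Existing memories are left untouched, so re-running the seed never overwrites what an agent has since edited.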

## Attach to a session

Memory stores go in the session's `resources[]` array alongside `file` and `github_repository` resources (see `shared/managed-agents-environments.md` -> Resources). Memory stores attach at **session create time only** - `sessions.resources.add()` does not accept `memory_store`. Sessions on **self-hosted** environments attach them the same way (and `memory_store` is the *only* resource type those environments accept) - see the self-hosted note below.

```python
# `agent` and `environment` are assumed to have been created earlier
session = client.beta.sessions.create(
    agent=agent.id,
    environment_id=environment.id,
    resources=[
        {
            "type": "memory_store",
            "memory_store_id": store.id,
            "access": "read_write",  # or "read_only"; default is "read_write"
            "instructions": "User preferences and project context. Check before starting any task.",
        }
    ],
)
```

| Field | Required | Notes |
| --- | --- | --- |
| `type` | Yes | `"memory_store"` |
| `memory_store_id` | Yes | `memstore_...` |
| `access` | No | `"read_write"` (default) or `"read_only"` - enforced at the filesystem level on the cloud mount; on self-hosted sandboxes enforced by the worker's `write`/`edit` tools and by the upload path (see below) |
| `instructions` | No | Session-specific guidance for this store, in addition to the store's `name`/`description`. <= 4,096 chars. |

**Max 8 memory stores per session.** Attach multiple when different slices of memory have different owners or lifecycles - e.g. one read-only shared-reference store plus one read-write per-user store, or one store per end-user/team/project sharing a single agent config.
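
The shared-reference plus per-user pattern could be assembled as follows, checking the documented limits (8 stores, 4,096 chars of `instructions`) client-side. A sketch only: both helpers and the store IDs are hypothetical.

```python
from typing import Optional

MAX_STORES_PER_SESSION = 8
MAX_INSTRUCTIONS_CHARS = 4096


def memory_resource(
    store_id: str, access: str = "read_write", instructions: Optional[str] = None
) -> dict[str, str]:
    """Hypothetical helper: build one `memory_store` entry for `resources[]`."""
    if access not in ("read_write", "read_only"):
        raise ValueError(f"unknown access mode: {access}")
    entry = {"type": "memory_store", "memory_store_id": store_id, "access": access}
    if instructions is not None:
        if len(instructions) > MAX_INSTRUCTIONS_CHARS:
            raise ValueError("instructions exceed 4,096 chars")
        entry["instructions"] = instructions
    return entry


def check_store_count(resources: list[dict[str, str]]) -> list[dict[str, str]]:
    """Hypothetical helper: count only `memory_store` entries against the limit."""
    count = sum(1 for r in resources if r["type"] == "memory_store")
    if count > MAX_STORES_PER_SESSION:
        raise ValueError(f"{count} memory stores; max is {MAX_STORES_PER_SESSION}")
    return resources


# Placeholder IDs; pass the result as `resources=` to `sessions.create`.
resources = check_store_count([
    memory_resource("memstore_shared", "read_only", "Team standards. Consult only."),
    memory_resource("memstore_user", instructions="Record this user's preferences."),
])
```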

### How the agent sees it (FUSE mount)

Each attached store is mounted in the session container at `/mnt/memory/<store-name>/`. The agent interacts with it using the standard file tools (`bash`, `read`, `write`, `edit`, `glob`, `grep`) - there are no dedicated memory tools. On cloud sandboxes `access: "read_only"` makes the mount read-only at the filesystem level (on self-hosted sandboxes it is enforced by the worker's `write`/`edit` tools and the upload path - see below); `"read_write"` allows the agent to create, edit, and delete files under it. A short description of each mount (name, path, `instructions`, access) is automatically injected into the system prompt so the agent knows the store exists without you having to mention it.

Writes the agent makes under the mount are persisted back to the store and produce memory versions just like host-side `memories.update` calls.
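
To relate a file the agent touched to the memory you see host-side, translate between the two path forms. A minimal sketch, assuming a memory's `path` maps directly under the mount directory; both helpers and the `team-notes` directory name are hypothetical, and how a store name with spaces becomes a directory name is not covered here.

```python
from pathlib import PurePosixPath

MOUNT_ROOT = PurePosixPath("/mnt/memory")


def to_container_path(mount_name: str, memory_path: str) -> str:
    """Hypothetical helper: host-side memory `path` -> file path the agent sees."""
    # Strip the leading slash so the join stays under the mount directory.
    return str(MOUNT_ROOT / mount_name / memory_path.lstrip("/"))


def to_memory_path(mount_name: str, container_path: str) -> str:
    """Hypothetical helper: inverse mapping; ValueError if outside the mount."""
    relative = PurePosixPath(container_path).relative_to(MOUNT_ROOT / mount_name)
    return f"/{relative}"


print(to_container_path("team-notes", "/notes/a.md"))
# /mnt/memory/team-notes/notes/a.md
```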

**Self-hosted sandboxes: a synced local copy, not a live mount.** On a `self_hosted` environment the SDK worker (`EnvironmentWorker` - Python, TypeScript, Go; the `ant` CLI worker does not mount stores) downloads each attached store to the same `/mnt/memory/<store-name>/` path and reconciles it with the store on an interval. As a result, writes are visible to other sessions only after a sync, conflicts resolve in favor of the store, and `read_only` is enforced by the worker's tools rather than the filesystem (`bash` can still alter the local copy). Everything else - sync interval, per-session `secret`, host prep, troubleshooting - lives in `shared/managed-agents-self-hosted-sandboxes.md` § Memory stores. Memory stores are not available on self-hosted environments on Claude Platform on AWS or Claude Models on Google Cloud (Anthropic managed).
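
One way to picture those sync rules is a three-way comparison per file between the content at the last sync, the local copy, and the store. This is an illustrative model, not the worker's actual algorithm; `sync_action` and its return values are hypothetical.

```python
from typing import Optional


def sync_action(
    last_synced: Optional[str],
    local: Optional[str],
    remote: Optional[str],
    read_only: bool,
) -> str:
    """Hypothetical model of one file's reconcile step (None = file absent)."""
    if local == remote:
        return "noop"
    if remote != last_synced:
        # The store changed. It wins even if the local copy changed too.
        return "take_store"
    # Only the local copy changed; a read_only attachment never uploads it.
    return "skip_upload" if read_only else "upload"


print(sync_action("v1", "local edit", "v2", read_only=False))  # take_store
```

Under this model, a local edit that races a write from another session is discarded at the next sync.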

## Manage memories directly (host-side)

Use these for review workflows, correcting bad memories, or seeding stores out-of-band.

### List

Returns `Memory | MemoryPrefix` entries - a `MemoryPrefix` (`type: "memory_prefix"`, just a `path`) is a directory-like node when listing hierarchically. Use `path_prefix` to scope (include a trailing slash: `"/notes/"` matches `/notes/a.md` but not `/notes_backup/old.md`) and `depth` to bound the tree walk. Pass `view="full"` to include `content` in each item; the default `"basic"` returns metadata only.

```python
for m in client.beta.memory_stores.memories.list(store.id, path_prefix="/"):
    if m.type == "memory":
        print(f"{m.path}  ({m.content_size_bytes} bytes, sha={m.content_sha256[:8]})")
    else:  # "memory_prefix"
        print(f"{m.path}/")
```
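
For a review workflow, `path_prefix` and `view="full"` combine to pull a directory's contents without a `retrieve` per memory. A minimal sketch; `read_directory` is a hypothetical helper that adds the trailing slash and skips `memory_prefix` nodes rather than descending into them.

```python
from typing import Any


def read_directory(client: Any, store_id: str, prefix: str) -> dict[str, str]:
    """Hypothetical helper: map path -> content for memories directly under `prefix`."""
    # path_prefix must end with "/" and matches whole path segments.
    if not prefix.endswith("/"):
        prefix += "/"
    items = client.beta.memory_stores.memories.list(
        store_id, path_prefix=prefix, depth=1, view="full"
    )
    # memory_prefix entries carry only a path, so keep memories only.
    return {m.path: m.content for m in items if m.type == "memory"}
```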

### Read

```python
# memory_id is a `mem_...` ID, e.g. from `memories.list` or `memories.create`
mem = client.beta.memory_stores.memories.retrieve(memory_id, memory_store_id=store.id)
print(mem.content)
```

`retrieve` defaults to `view="full"` (content included), so you mainly need `view` on the list endpoints, which default to metadata only.

### Create vs. update

| Operation | Addressed by | Semantics |
| --- | --- | --- |
| `memories.create(store_id, path=..., content=...)` | **Path** | Create at `path`. `409` (`memory_path_conflict_error`, includes `conflicting_memory_id`) if the path is already occupied. |
| `memories.update(mem_id, memory_store_id=..., path=..., content=...)` | **`mem_...` ID** | Mutate existing memory. Change `content`, `path` (rename), or both. Renaming onto an occupied path returns the same `409 memory_path_conflict_error`. |

```python
mem = client.beta.memory_stores.memories.create(
    store.id,
    path="/preferences/formatting.md",
    content="Always use tabs, not spaces.",
)

client.beta.memory_stores.memories.update(
    mem.id,
    memory_store_id=store.id,
    path="/archive/2026_q1_formatting.md",  # rename
)
```
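
Because `create` is addressed by path and `update` by ID, a write-by-path ("upsert") needs both: try `create`, then use `conflicting_memory_id` from the `409` to `update`. A sketch under assumptions: `upsert_memory` is hypothetical, and it assumes the SDK exception exposes the parsed response as `body` with the error fields nested under `"error"`.

```python
from typing import Any


def upsert_memory(client: Any, store_id: str, path: str, content: str) -> Any:
    """Hypothetical helper: create at `path`, or overwrite the memory there."""
    memories = client.beta.memory_stores.memories
    try:
        return memories.create(store_id, path=path, content=content)
    except Exception as exc:
        # Assumption: body looks like {"error": {"type": ..., "conflicting_memory_id": ...}}
        body = getattr(exc, "body", None)
        error = body.get("error", {}) if isinstance(body, dict) else {}
        if error.get("type") != "memory_path_conflict_error":
            raise
        # The blocking memory can be an ancestor or descendant of `path`,
        # and its ID can be an empty string.
        conflicting_id = error.get("conflicting_memory_id")
        if error.get("conflicting_path") != path or not conflicting_id:
            raise
        return memories.update(
            conflicting_id, memory_store_id=store_id, content=content
        )
```

This is last-writer-wins: the fallback `update` sends no `precondition`, so it overwrites whatever is at the path.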

### Optimistic concurrency (precondition on `update`)

`memories.update` accepts a `precondition` so you can read -> modify -> write back without clobbering a concurrent writer. The only supported type is `content_sha256`. On mismatch the API returns `409` (`memory_precondition_failed_error`) - re-read and retry against fresh state.

```python
client.beta.memory_stores.memories.update(
    mem.id,
    memory_store_id=store.id,
    content="CORRECTED: Always use 2-space indentation.",
    precondition={"type": "content_sha256", "content_sha256": mem.content_sha256},
)
```
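
The full read -> modify -> write loop re-reads on every attempt so the edit is always applied to fresh content. A minimal sketch: `update_with_retry` and `max_attempts` are hypothetical, and it assumes SDK errors expose `status_code` and that a `409` on a content-only update means the precondition failed.

```python
from typing import Any, Callable


def update_with_retry(
    client: Any,
    store_id: str,
    memory_id: str,
    edit: Callable[[str], str],
    max_attempts: int = 3,
) -> Any:
    """Hypothetical helper: optimistic-concurrency update with bounded retries."""
    memories = client.beta.memory_stores.memories
    for _ in range(max_attempts):
        current = memories.retrieve(memory_id, memory_store_id=store_id)
        try:
            return memories.update(
                memory_id,
                memory_store_id=store_id,
                content=edit(current.content),
                precondition={
                    "type": "content_sha256",
                    "content_sha256": current.content_sha256,
                },
            )
        except Exception as exc:
            # Assumption: 409 here = another writer changed the content first.
            if getattr(exc, "status_code", None) != 409:
                raise
    raise RuntimeError(f"{memory_id}: still conflicting after {max_attempts} attempts")
```

`edit` may run more than once, so keep it free of side effects (e.g. `lambda text: text + "\n- Prefers dark mode"`).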

### Delete

```python
client.beta.memory_stores.memories.delete(mem.id, memory_store_id=store.id)
```

Pass `expected_content_sha256` for a conditional delete: the memory is removed only if its current content still matches that hash.
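
For example, a reviewer might delete a memory only if nobody has edited it since it was read. A sketch: `delete_if_unchanged` is hypothetical, and it assumes a hash mismatch surfaces as a `409` with a `status_code` attribute.

```python
from typing import Any


def delete_if_unchanged(client: Any, store_id: str, reviewed: Any) -> bool:
    """Hypothetical helper: `reviewed` is the memory as previously retrieved."""
    try:
        client.beta.memory_stores.memories.delete(
            reviewed.id,
            memory_store_id=store_id,
            expected_content_sha256=reviewed.content_sha256,
        )
    except Exception as exc:
        # Assumption: a hash mismatch is reported as 409.
        if getattr(exc, "status_code", None) != 409:
            raise
        return False  # changed since review; look again before deleting
    return True
```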

## Audit and rollback - memory versions

Every mutation creates an immutable `memver_...` snapshot. Versions accumulate for the lifetime of the parent memory. `memories.retrieve` always returns the current head; the version endpoints give you the history.

| Operation that triggers it | `operation` field on the version |
| --- | --- |
| `memories.create` at a new path | `"created"` |
| `memories.update` changing `content`, `path`, or both (or an agent-side write to the mount) | `"modified"` |
| `memories.delete` | `"deleted"` |

Each version also records `created_by` - an actor object with `type` in `session_actor` / `api_actor` / `user_actor` - and, after redaction, `redacted_at` + `redacted_by`.

### List versions

Newest-first, paginated. Filter by `memory_id`, `operation`, `session_id`, `api_key_id`, or `created_at_gte` / `created_at_lte`. Pass `view="full"` to include `content`; default is metadata-only.

```python
for v in client.beta.memory_stores.memory_versions.list(store.id, memory_id=mem.id):
    print(f"{v.id}: {v.operation}")
```
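
The `session_id` filter answers a different audit question: what did one session change in this store? A minimal sketch; `session_activity` is a hypothetical helper that tallies versions by `operation`.

```python
from collections import Counter
from typing import Any


def session_activity(client: Any, store_id: str, session_id: str) -> Counter:
    """Hypothetical helper: count one session's versions per operation."""
    versions = client.beta.memory_stores.memory_versions.list(
        store_id, session_id=session_id
    )
    # The metadata-only default view is enough; content is not needed to count.
    return Counter(v.operation for v in versions)
```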

### Retrieve a version

```python
# version_id is a `memver_...` ID, e.g. from `memory_versions.list`
version = client.beta.memory_stores.memory_versions.retrieve(
    version_id, memory_store_id=store.id
)
print(version.content)
```
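
Since versions are immutable, one way to roll back is to write an old version's content back as a new head. A sketch assuming the memory still exists and that a redacted version reports `content` as `None`; `rollback` is a hypothetical helper, not an SDK method.

```python
from typing import Any


def rollback(client: Any, store_id: str, memory_id: str, version_id: str) -> Any:
    """Hypothetical helper: restore a past version's content as the new head."""
    stores = client.beta.memory_stores
    version = stores.memory_versions.retrieve(version_id, memory_store_id=store_id)
    if version.content is None:  # assumption: redacted content comes back as None
        raise ValueError(f"{version_id} has no content to restore")
    head = stores.memories.retrieve(memory_id, memory_store_id=store_id)
    # The precondition rejects the rollback if a write lands after `head` was read.
    return stores.memories.update(
        memory_id,
        memory_store_id=store_id,
        content=version.content,
        precondition={"type": "content_sha256", "content_sha256": head.content_sha256},
    )
```

The rollback is an ordinary `update`, so it appends a `"modified"` version and leaves the history intact.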

### Redact a version

Scrubs content from a historical version while preserving the audit trail (actor + timestamps). Clears `content`, `content_sha256`, `content_size_bytes`, and `path`; everything else stays. Use for leaked secrets, PII, or user-deletion requests.

```python
client.beta.memory_stores.memory_versions.redact(version_id, memory_store_id=store.id)
```
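
For a leaked secret, the cleanup is to delete the memory and then redact every version that still holds the value. A minimal sketch: `purge_secret` is hypothetical, and it assumes a memory's versions remain listable by `memory_id` after the delete.

```python
from typing import Any


def purge_secret(client: Any, store_id: str, memory_id: str, secret: str) -> list[str]:
    """Hypothetical helper: delete the memory, then redact versions with `secret`."""
    stores = client.beta.memory_stores
    # Delete first so no new session mounts the secret.
    stores.memories.delete(memory_id, memory_store_id=store_id)
    # Assumption: history stays listable after the delete.
    versions = stores.memory_versions.list(store_id, memory_id=memory_id, view="full")
    # Collect IDs before redacting; skip versions that have no content.
    affected = [v.id for v in versions if v.content and secret in v.content]
    for version_id in affected:
        stores.memory_versions.redact(version_id, memory_store_id=store_id)
    return affected
```

Redaction cannot recall the value from sessions that already read it, so rotate the credential as well.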

## Endpoint reference

See `shared/managed-agents-api-reference.md` -> Memory Stores / Memories / Memory Versions for the full HTTP method/path tables. A selection of the raw HTTP endpoints:

```
POST   /v1/memory_stores
POST   /v1/memory_stores/{memory_store_id}/archive
GET    /v1/memory_stores/{memory_store_id}/memories
POST   /v1/memory_stores/{memory_store_id}/memories/{memory_id}
GET    /v1/memory_stores/{memory_store_id}/memory_versions
POST   /v1/memory_stores/{memory_store_id}/memory_versions/{version_id}/redact
```
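
Without the SDK you set the beta header yourself, and only the memory one. A sketch that builds (but does not send) the create-store request; `create_store_request` is hypothetical, and the base URL, `x-api-key`, `anthropic-version`, and `anthropic-beta` headers follow the standard Claude API conventions.

```python
import json
import urllib.request

BASE_URL = "https://api.anthropic.com"


def create_store_request(
    api_key: str, name: str, description: str
) -> urllib.request.Request:
    """Hypothetical helper: build POST /v1/memory_stores."""
    return urllib.request.Request(
        f"{BASE_URL}/v1/memory_stores",
        data=json.dumps({"name": name, "description": description}).encode("utf-8"),
        headers={
            "content-type": "application/json",
            "x-api-key": api_key,
            "anthropic-version": "2026-10-21",
            # Memory header only: adding managed-agents-2026-04-01 returns a 400.
            "anthropic-beta": "agent-memory-2026-07-22",
        },
        method="POST",
    )
```

Send it with `urllib.request.urlopen(...)`.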

For cURL examples and the CLI (`ant beta:memory-stores ...`), fetch the Memory URL in `shared/live-sources.md` -> Managed Agents.
