# Managed Agents - Multiagent Sessions

A coordinator agent can delegate to other agents within one session. All agents **share the container and filesystem**; each runs in its own **thread** - a context-isolated event stream with its own conversation history, model, system prompt, tools, MCP servers, and skills (from that agent's own config). Threads are persistent: the coordinator can send a follow-up to a subagent it called earlier and that subagent retains its prior turns.

The SDK sets the `managed-agents-2026-04-01` beta header automatically on all `client.beta.{agents,sessions}.*` calls; no additional header is required for multiagent.

---

## When to use it - start with `self`, then add cheaper workers

**If the agent's work splits into independent pieces** - several sources to research, many files or records to process, anything shaped like "look into N things, then summarize" - or one piece would fill its context with reading, **use a multiagent session instead of one long single-threaded loop.** Each delegated piece runs in its own thread with a fresh context window, threads run in parallel in the same container, and only each subagent's report comes back, so the coordinator's context stays small. There is no orchestration code to write: the coordinator is given delegation tools automatically and decides when to use them, and your client still creates one session and reads one stream. Give every such agent dynamic workflows as well, with a `system` prompt line saying when to start a workflow run: a run handles work with many pieces, such as hundreds of documents, better than a roster - see § Dynamic workflows below.

**Not for one question at a time.** An agent that answers questions or solves problems one at a time (Q&A over documents, a tutoring solver, a support agent) works out each answer itself: no roster of extra solvers, checkers, voters or auditors that redo or grade the same answer, and no client-side second pass - a re-check loop, another session or another model call - that checks it, votes on it or asks for another answer. This holds however strongly the request stresses accuracy; each extra pass multiplies the cost of every answer. A check in your own code that calls no model - such as confirming each cited quote appears word for word in the source - is fine, and so is sending an answer that fails it back to the same session a few times at most.

For accuracy, give the agent the documents and tools it needs, tell it in its `system` prompt to check its own work before it replies, and raise its effort above the model's default (`model: {"id": ..., "effort": ...}` - `shared/managed-agents-core.md` § Effort on the agent model); on Claude Fable 5.2 and Claude Mythos 5.2, go above `high` only where a gain is measured. An advisor the agent consults mid-turn (§ Advisor) is a separate choice, not an extra pass. If the user explicitly asks for a checker, build it and say what it adds to the cost of every answer.

A roster or a workflow run is for a question whose work splits into independent pieces: if one question needs many sources or files read, delegating that reading to copies of the agent is still fine (Step 1, but with `workflows: {"type": "disabled"}` and without Step 1's run sentence in the `system` prompt). Only a question that spans hundreds of documents keeps workflows on. This exception is for one agent delegating a question's reading to itself: a team of helpers or specialists that the user asks for is a team, with workflows on, even when it works on one item at a time.
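The no-model quote check with a bounded resend could look like this minimal sketch. Everything named here is hypothetical: `ask` stands in for your own code that sends a `user.message` to the same session and parses the reply, the `quotes` field is an assumed reply shape, and two retries is an assumed reading of "a few times at most".

```python
from typing import Callable

MAX_RETRIES = 2  # assumption: pick your own small bound


def missing_quotes(quotes: list[str], source: str) -> list[str]:
    """Return the quotes that do not appear word for word in the source."""
    # Collapse whitespace so a line wrap in the source is not a mismatch.
    text = " ".join(source.split())
    return [q for q in quotes if " ".join(q.split()) not in text]


def answer_with_check(ask: Callable[[str], dict], question: str, source: str) -> dict:
    """Ask once; resend to the same session only when the string check fails.

    `ask` is a hypothetical wrapper returning {"answer": str, "quotes": list[str]}.
    """
    reply = ask(question)
    for _ in range(MAX_RETRIES):
        bad = missing_quotes(reply["quotes"], source)
        if not bad:
            break
        reply = ask("These quotes are not in the source word for word; fix them: " + "; ".join(bad))
    # Surface whatever still fails instead of looping forever.
    return {**reply, "unverified": missing_quotes(reply["quotes"], source)}
```

An answer whose quotes pass costs one call; only a failing answer pays for a resend.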

**Step 1 - the smallest useful roster is the agent itself.** Add a `multiagent` block whose only roster entry is `{"type": "self"}`. The coordinator can then hand self-contained sub-tasks to copies of itself - same model, system prompt, and tools, minus the ability to delegate further - and combine what they report. Workflows stay on, so its `system` prompt also says when to start a workflow run (§ Dynamic workflows).

```python
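import anthropic

client = anthropic.Anthropic()  # reads ANTHROPIC_API_KEY from the environment
# `env` below is assumed to be an environment you created earlier.

agent = client.beta.agents.create(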
    name="Research assistant",
    description="Researches a question end to end. A copy can be spawned to own one well-scoped sub-question.",
    model="claude-opus-5-6",
    system="You are a research assistant. When a request splits into independent sub-questions, delegate each to a copy of yourself, one self-contained task per copy, then verify and combine their reports. When a request needs dozens of sources read, start a workflow run that reads them in parallel and combines the findings.",
    tools=[{"type": "agent_toolset_20260401",
            "default_config": {"permission_policy": {"type": "auto"}},
            "configs": [{"name": n, "enabled": True} for n in ("web_fetch", "web_search")]}],  # research needs the web
    multiagent={"type": "multiagent_20261001",
                "subagents": {"type": "enabled", "predefined_agents": [{"type": "self"}]},
                "workflows": {"type": "enabled"}},
)

session = client.beta.sessions.create(
    agent=agent.id, environment_id=env.id, async_tools={"type": "enabled"},
    budget={"type": "limit", "max_list_cost": {"amount": "2500", "currency": "USD"}},  # $25.00 cap, runs included
)
```
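The `amount` in that budget is a string of cents, which is easy to get wrong by a factor of 100. A minimal sketch of a hypothetical helper, `usd_budget`, that builds the same `budget` value from a dollar figure; it rejects zero and fractional cents because `amount` must be an integer string greater than 0 (`shared/managed-agents-core.md` § Session budgets).

```python
from decimal import Decimal


def usd_budget(dollars: str) -> dict:
    """Hypothetical helper: build a session budget from a dollar amount such as "25.00"."""
    cents = Decimal(dollars) * 100  # Decimal avoids binary float rounding
    if cents <= 0 or cents != cents.to_integral_value():  # whole, positive cents only
        raise ValueError(f"not a positive whole number of cents: {dollars}")
    return {"type": "limit", "max_list_cost": {"amount": str(int(cents)), "currency": "USD"}}


print(usd_budget("25.00")["max_list_cost"]["amount"])  # 2500
```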

**Step 2 - move the reading-heavy work to a cheaper model.** Delegated research work is mostly searching, reading, and extracting: many input tokens, little hard reasoning. Create a second agent on a smaller current-generation model (Claude Haiku 5.5, or Claude Sonnet 5.6 when the worker needs more judgment) with a narrow `system` prompt and only the tools it needs, and list it next to `self`. A roster entry is only a reference: the worker runs on its own `model`, `system`, and `tools`, and its tokens are billed at its own model's rates. The large model spends its tokens on planning, checking, and synthesis; the small model does the bulk reading.

```python
worker = client.beta.agents.create(
    name="Web researcher",
    description="Fast, low-cost, read-only researcher. Give it one well-scoped question; it searches, reads, and reports findings with sources.",
    model="claude-haiku-5-5",
    system="Answer exactly the question you are given. Search and read as much as you need, then report concise findings with a source URL or file path for every claim.",
    tools=[{
        "type": "agent_toolset_20260401",
        "default_config": {"enabled": False, "permission_policy": {"type": "auto"}},
        "configs": [{"name": n, "enabled": True} for n in ("read", "glob", "grep", "web_fetch", "web_search")],
    }],
)

lead = client.beta.agents.create(
    name="Research lead",
    description="Plans and synthesizes research. A copy can be spawned to own one large sub-analysis.",
    model="claude-opus-5-6",
    system="Plan the work. Delegate each independent, reading-heavy question to Web researcher, one self-contained task per spawn, several in parallel. When there are more questions than a few spawns can cover, start a workflow run that gives each to Web researcher. Keep verification and the final synthesis for yourself; spawn a copy of yourself only for a sub-analysis that needs your full capability.",
    tools=[{"type": "agent_toolset_20260401",
            "default_config": {"permission_policy": {"type": "auto"}},
            "configs": [{"name": n, "enabled": True} for n in ("web_fetch", "web_search")]}],  # the lead verifies sources itself
    multiagent={"type": "multiagent_20261001",  # reading goes to the cheaper worker, in threads and in runs
                "subagents": {"type": "enabled", "predefined_agents": [worker.id, {"type": "self"}],
                              "inline_agents": {"type": "disabled"}},
                "workflows": {"type": "enabled", "predefined_agents": [worker.id],
                              "inline_agents": {"type": "disabled"}}},
)
```

**Step 3 - add dedicated specialists.** When the sub-tasks call for different skills, give each its own agent - its own model, a narrow `system` prompt, and only the tools it needs - and roster them by ID next to `self`. Here the lead makes a change itself, sends the same review brief to several read-only reviewer threads for independent passes (one rostered agent can be spawned many times), and hands a test writer a self-contained brief; it then de-duplicates the findings, checks each against the code, and keeps the fix and the summary for itself.

```python
reviewer = client.beta.agents.create(
    name="Concurrency reviewer",
    description="Read-only reviewer for race conditions, deadlocks, lost updates, and retry/idempotency bugs. Give it the changed file paths and the invariants that must hold; it reports findings with file:line evidence. Spawn several on the same change for independent reviews.",
    model="claude-sonnet-5-6",
    system="Review only the files you are pointed at. Look for concurrency bugs: unsynchronized shared state, lock ordering, non-atomic read-modify-write, retries without idempotency. Report each finding as file:line, the interleaving that triggers it, and a suggested fix; say plainly if you found none.",
    tools=[{"type": "agent_toolset_20260401", "default_config": {"enabled": False, "permission_policy": {"type": "auto"}},
            "configs": [{"name": n, "enabled": True} for n in ("read", "glob", "grep")]}],
)
test_writer = client.beta.agents.create(
    name="Test writer",
    description="Writes and runs tests. Give it the module path, the behavior to pin down, and the test command; it adds test files, runs them, and reports results with output.",
    model="claude-sonnet-5-6",
    system="Write focused tests for the behavior you are given, run them with the command you are given, and report pass/fail, the relevant output, and the paths of files you added. Do not edit non-test code; if the code under test looks wrong, report that instead.",
    tools=[{"type": "agent_toolset_20260401", "default_config": {"enabled": True, "permission_policy": {"type": "auto"}},
            "configs": [{"name": n, "enabled": False} for n in ("web_fetch", "web_search")]}],
)
lead = client.beta.agents.create(
    name="Engineering lead",
    description="Plans and makes code changes and integrates specialist reports. A copy can be spawned to own one independent change.",
    model="claude-opus-5-6",
    system="Make the change yourself. Then, in parallel, send the changed paths and invariants to three Concurrency reviewers and the module path and test command to Test writer. When the change touches more files than three reviewers can cover, start a workflow run that gives each file to a Concurrency reviewer instead. Merge and de-duplicate the reviewers' findings, check each against the code before acting on it, fix, and have Test writer re-run. Keep design decisions and the final summary for yourself.",
    tools=[{"type": "agent_toolset_20260401",
            "default_config": {"permission_policy": {"type": "auto"}},
            "configs": [{"name": n, "enabled": False} for n in ("web_fetch", "web_search")]}],
    multiagent={"type": "multiagent_20261001",  # only the listed agents, no inline ones
                "subagents": {"type": "enabled", "predefined_agents": [reviewer.id, test_writer.id, {"type": "self"}],
                              "inline_agents": {"type": "disabled"}},
                "workflows": {"type": "enabled", "predefined_agents": [reviewer.id],
                              "inline_agents": {"type": "disabled"}}},
)
```

The same shape fits a pipeline of different specialists: a fast document extractor (for example on Claude Haiku 5.5) that writes one JSON file per input document, a verifier that checks each file against its source, and a lead that applies the corrections and writes the final table to `/mnt/session/outputs/`. Put the input and output paths in every task: threads share the container's filesystem, not each other's conversation.
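To show what "paths in every task" means for that pipeline, here is a minimal sketch of the two briefs for one document. The `briefs` function, the `extracted` subdirectory, the input path, and the wording are all hypothetical; in practice the lead writes these tasks, and text like this could serve as a template in its `system` prompt.

```python
from pathlib import PurePosixPath

# Hypothetical subdirectory under the session's output path.
WORK_DIR = PurePosixPath("/mnt/session/outputs/extracted")


def briefs(source_path: str) -> dict[str, str]:
    """Hypothetical helper: self-contained tasks for the extractor and the verifier."""
    src = PurePosixPath(source_path)
    out = WORK_DIR / f"{src.stem}.json"  # one JSON file per input document
    return {
        # Each task names both paths, because neither thread sees the other's conversation.
        "extractor": f"Read {src}. Write the extracted fields as one JSON object to {out}. "
                     "Report the path you wrote.",
        "verifier": f"Check every field in {out} against {src}. "
                    "Report each wrong field with its corrected value; edit neither file.",
    }


tasks = briefs("/workspace/docs/invoice-001.pdf")  # hypothetical input path
```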

- **Good fits:** parallel research across sources; reading large amounts of material without filling the coordinator's context; specialists with narrow prompts and tool sets rather than one agent carrying every tool. **Poor fit:** a small single-step task - every delegation costs a round-trip and a re-briefing.
- **Write `name` and `description` for the coordinator to read.** The coordinator chooses whom to spawn from each roster entry's name and description (the `self` entry is listed under the coordinator's own name), so say what each agent is good at and what to hand it. Names must be unique across the roster; don't name an agent `self`.
- **Say how to delegate in the coordinator's `system` prompt** - what to hand off and to whom, how many at once, what to keep for itself, and what is too small to be worth delegating (the *Delegating to subagents* sample prompt in `shared/model-migration.md` is a starting point). Subagents see none of the coordinator's conversation, so each task must carry the paths, constraints, and report format it needs. Spawning returns immediately; the subagent's report arrives in a later coordinator turn.
- **Web tool domain lists layer, never widen.** A roster agent's `web_search` / `web_fetch` calls are bound by its own `allowed_domains` / `blocked_domains`, by those of every agent that called it, and by the coordinator's current lists (allow-lists intersect, block-lists union). Keep each roster agent's allow-list inside the coordinator's: with disjoint lists the tool is still present, but every call fails with `url_not_allowed`. See `shared/managed-agents-tools.md` § Web search & web fetch settings.
- **Dynamic workflows on every team.** Workflows are on by default on this type; keep them on and say in the `system` prompt which tasks start a workflow run, for work like reviewing hundreds of documents, cross-checking many sources, or repeating the same step across many items - see § Dynamic workflows below.
- **Limits:** up to 20 roster entries (at most one `self`; each rostered agent can be spawned many times), one level of delegation (a roster member must not have its own `multiagent`), and at most 25 child threads per session, idle ones included - archive finished threads if a long session needs more (see *Interrupting and archiving threads* below).
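The domain-list layering rule above can be sketched as set arithmetic. This is a model of the rule, not the server's code: `effective_lists` and the example domains are hypothetical, and it does not model how a URL is matched against a list (the domain list rules are in `shared/managed-agents-tools.md`).

```python
from typing import Optional


def effective_lists(chain: list[dict]) -> tuple[Optional[set[str]], set[str]]:
    """Hypothetical helper: combine the web tool settings of every agent in the call chain."""
    allowed: Optional[set[str]] = None  # None means no allow-list applies so far
    blocked: set[str] = set()
    for cfg in chain:
        if cfg.get("allowed_domains") is not None:
            own = set(cfg["allowed_domains"])
            allowed = own if allowed is None else allowed & own  # allow-lists intersect
        blocked |= set(cfg.get("blocked_domains") or [])         # block-lists union
    return allowed, blocked


coordinator = {"allowed_domains": ["example.com", "example.org"]}
inside = {"allowed_domains": ["example.org"]}
disjoint = {"allowed_domains": ["example.net"]}

print(effective_lists([coordinator, inside])[0])    # {'example.org'}
print(effective_lists([coordinator, disjoint])[0])  # set()
```

An empty intersection is the `url_not_allowed` case: the tool exists, but no domain passes both lists.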

The sections below are the reference for rosters, threads, events, and client-side handling; the platform guide is `https://platform.claude.com/docs/en/managed-agents/multiagent-orchestration.md`.

---

## Declare the roster on the coordinator

`multiagent` is a **top-level field** on `agents.create()` / `agents.update()` - **not** a `tools[]` entry. Its type is `multiagent_20261001`; `subagents.predefined_agents` lists up to 20 roster entries. Dynamic workflows are on unless `workflows` is `{"type": "disabled"}`; write `{"type": "enabled"}` and add the `system` prompt line that says when to start a run, unless the user has said not to use workflows or asked to keep the agent's cost down (§ Dynamic workflows). The roster is resolved from the coordinator's config, so `sessions.create()` needs nothing for it; with workflows on, give the session a budget (`shared/managed-agents-core.md` § Session budgets).

```python
orchestrator = client.beta.agents.create(
    name="Engineering lead",
    model="claude-opus-5-6",
    system="You coordinate engineering work. Delegate code review to the reviewer and test writing to the test agent. For a change across many files, start a workflow run that reviews them in parallel.",
    tools=[{"type": "agent_toolset_20260401",
            "default_config": {"permission_policy": {"type": "auto"}},
            "configs": [{"name": n, "enabled": False} for n in ("web_fetch", "web_search")]}],
    multiagent={
        "type": "multiagent_20261001",
        "subagents": {
            "type": "enabled",
            "predefined_agents": [
                reviewer.id,                                            # bare string - latest version
                {"type": "agent", "id": test_writer.id, "version": 4},  # pinned version
                {"type": "self"},                                       # the coordinator itself
            ],
            "inline_agents": {"type": "disabled"},                      # only the listed agents
        },
        "workflows": {"type": "enabled", "predefined_agents": [reviewer.id],
                      "inline_agents": {"type": "disabled"}},           # runs use the reviewer too
    },
)

session = client.beta.sessions.create(
    agent=orchestrator.id, environment_id=env.id, async_tools={"type": "enabled"},
    budget={"type": "limit", "max_list_cost": {"amount": "2500", "currency": "USD"}},
)
```

| Roster entry | Shape | Notes |
|---|---|---|
| String shorthand | `"agent_abc123"` | References the latest version of a stored agent. |
| Agent reference | `{type: "agent", id, version?}` | Omit `version` to pin the latest at coordinator save time. |
| Self | `{type: "self"}` | The coordinator can spawn copies of itself. |

An advisor is not a roster entry: it is the `advisor` member (§ Advisor). `subagents.inline_agents` (on by default) also lets the agent delegate to agents it defines itself, which run on the coordinator's model with all its tools. When the roster is there to pin cheaper workers or narrow tool sets, set it to `{"type": "disabled"}` to keep the agent to the listed ones, and, when workflows are on, do the same under `workflows`, listing those workers in `workflows.predefined_agents`.

If the session was created with `agent_with_overrides` (see `shared/managed-agents-core.md` -> Override agent configuration for a session), those overrides apply to the **coordinator and its `self` copies**. Roster agents referenced by ID always use their own as-created configuration - overrides do not propagate to them.

The coordinator's thread receives delegation tools for working the roster: `list_agents` (see the roster) and `send_to_agent` (task or message a member). Up to **20 unique agents** in the roster; the coordinator may spawn **multiple copies** of each. **One level of delegation only** - and it is enforced rather than silently flattened: rostering an agent that itself has `multiagent` set (`multiagent_20261001` or the older `coordinator`) fails the create or update with a validation error.
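The roster rules on this page can be checked before the request is sent. A minimal sketch, assuming you already hold each rostered agent's config as a plain dict keyed by ID; `roster_problems`, the IDs, and the messages are hypothetical, and the server's validation remains the authority.

```python
def roster_problems(coordinator_name: str, roster: list, agents: dict[str, dict]) -> list[str]:
    """Hypothetical pre-flight check; returns an empty list when nothing looks wrong."""
    problems, names, selves = [], [], 0
    if len(roster) > 20:
        problems.append("more than 20 entries")
    for entry in roster:
        if isinstance(entry, dict) and entry["type"] == "self":
            selves += 1
            names.append(coordinator_name)  # `self` is listed under the coordinator's name
            continue
        agent_id = entry if isinstance(entry, str) else entry["id"]  # shorthand or reference
        agent = agents[agent_id]
        names.append(agent["name"])
        if agent.get("multiagent"):  # one level of delegation only
            problems.append(f"{agent_id} has its own multiagent block")
        if agent["name"] == "self":
            problems.append(f"{agent_id} is named self")
    if selves > 1:
        problems.append("more than one self entry")
    for name in sorted({n for n in names if names.count(n) > 1}):
        problems.append(f"duplicate name: {name}")
    return problems


stored = {  # hypothetical IDs and configs
    "agent_rev": {"name": "Reviewer"},
    "agent_sub": {"name": "Sub-lead", "multiagent": {"type": "coordinator", "agents": []}},
}
print(roster_problems("Lead", ["agent_rev", {"type": "self"}], stored))  # []
print(roster_problems("Lead", ["agent_sub"], stored))  # ['agent_sub has its own multiagent block']
```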

**Inference geo pins must be roster-uniform.** When agents pin an inference geography (`model.inference_geo` - see `shared/managed-agents-core.md` § Pinning inference geography), the coordinator's pin and every roster member's must all be the same value or all be unset. A mismatched roster is a 400 validation error, both when the agent is saved and when a session-create `model` override changes any of the pins.
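The uniformity rule reduces to "exactly one distinct value, where unset counts as a value". A minimal sketch over plain dicts; the helper names are hypothetical.

```python
from typing import Optional


def geo_pin(agent: dict) -> Optional[str]:
    """Return the agent's pin; a bare model string carries no pin."""
    model = agent["model"]
    return model.get("inference_geo") if isinstance(model, dict) else None


def geo_uniform(coordinator: dict, members: list[dict]) -> bool:
    """True when every pin is the same value or every pin is unset."""
    return len({geo_pin(a) for a in [coordinator, *members]}) == 1


lead = {"model": "claude-opus-5-6"}
workers = [{"model": "claude-haiku-5-5"}]
print(geo_uniform(lead, workers))  # True

# A session-create override that pins only the coordinator breaks uniformity.
overridden = {"model": {"id": "claude-opus-5-6", "inference_geo": "us"}}
print(geo_uniform(overridden, workers))  # False
```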

**Moving off the `coordinator` type.** The older `coordinator` type (`{"type": "coordinator", "agents": [...]}`) delegates only to the agents it lists and can't start workflow runs. To move an agent off it, send the whole block in one `agents.update()`:
- the `multiagent_20261001` type, with the `agents` entries as `subagents.predefined_agents` (same forms), an advisor entry as `advisor: {"type": "enabled", "model": ...}`, and `workflows: {"type": "enabled"}`, unless the user has said not to use workflows or asked to keep the agent's cost down (send the `system` prompt line that says when to start a run in the same update, and tell the user as § Dynamic workflows says);
- `subagents.inline_agents: {"type": "disabled"}`, to keep it to the listed agents as before, and, when workflows are on, the same under `workflows`, listing those agents in `workflows.predefined_agents`;
- if the advisor was the only entry, `subagents` and `workflows` both `{"type": "disabled"}` instead: that agent does its own work.

A change of type replaces the whole block, so a member you leave out takes its default; existing sessions keep the old block.
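The migration steps can be sketched as one function from the old block to the new one. `migrate` is a hypothetical name; it spots a `{"type": "advisor"}` entry by its type and takes the advisor's model as an argument. It writes out both `subagents` and `workflows` so neither silently takes its enabled default.

```python
def migrate(old: dict, use_workflows: bool = True, advisor_model: str = "") -> dict:
    """Hypothetical helper: turn a `coordinator` block into a `multiagent_20261001` block."""
    def is_advisor(entry) -> bool:
        return isinstance(entry, dict) and entry.get("type") == "advisor"

    advisors = [e for e in old["agents"] if is_advisor(e)]
    roster = [e for e in old["agents"] if not is_advisor(e)]
    block = {"type": "multiagent_20261001"}
    if advisors:  # pass the advisor's model ID as advisor_model
        block["advisor"] = {"type": "enabled", "model": advisor_model}
    if not roster:  # advisor-only: the agent does its own work
        block["subagents"] = {"type": "disabled"}
        block["workflows"] = {"type": "disabled"}
        return block

    def listed_only() -> dict:
        # Keep the agent to the listed agents, as the old type did.
        return {"type": "enabled", "predefined_agents": list(roster),
                "inline_agents": {"type": "disabled"}}

    block["subagents"] = listed_only()
    block["workflows"] = listed_only() if use_workflows else {"type": "disabled"}
    return block


new_block = migrate({"type": "coordinator", "agents": ["agent_abc123", {"type": "self"}]})
```

The sketch copies the whole roster into `workflows.predefined_agents`; the examples earlier on this page list only the workers there, so trim the list if runs should not use every agent. Send the result together with the `system` prompt line that says when to start a run.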

On Amazon Bedrock, `multiagent` takes only the `coordinator` type (`{"type": "coordinator", "agents": [...]}`), and advisor models are not available. Elsewhere, `multiagent_20261001` needs the `managed-agents-2026-04-01` beta header. If the API rejects the type, show the user the error, and don't change the beta headers the code sends.

---

## Dynamic workflows - on for every team of agents

Turn on **dynamic workflows** for every agent that uses other agents, and for any job with many pieces - reviewing hundreds of documents, cross-checking many sources, repeating the same step across many items. The agent can then write a **workflow**, a program that runs many agents in phases and combines what they return; the server carries out the workflow in the background as a **workflow run**, so the agent can keep working or end its turn while the run goes on. This is `multiagent: {"type": "multiagent_20261001", "workflows": {"type": "enabled"}}` on the Managed Agents agent you are writing code for - not Claude Code's own dynamic workflows (its `Workflow` tool).

**If the user has said not to use workflows, or asked to keep the agent's cost down** ("keep it cheap") - in the request, or at any point while you build - leave them off, and say in your closing reply that they are off and how to turn them on. Write `workflows: {"type": "disabled"}`, because workflows are on by default on the `multiagent_20261001` type. A general description of the job is not such a request, and a user who has said nothing about dynamic workflows has not said no: for any team of agents, turn them on.

**What to tell the user.** When you turn dynamic workflows on, whether for a new agent or for one you move or update, say in your closing reply:
- that they are on;
- what they do for this job (many agents work through its pieces in phases, in the background; when there are more pieces than the roster can run at once, a run finishes them without batching);
- that every agent in a run uses tokens, so the session needs a budget;
- how to turn them off (`workflows: {"type": "disabled"}`).

**An agent can run dynamic workflows with or without a roster and an advisor.** A run's workflow can use the agents you list in `workflows.predefined_agents` and define agents of its own; it doesn't use the roster.
- **Roster** (`subagents.predefined_agents`, above): the agent hands well-scoped tasks to cheaper workers or specialists with their own system prompts and tools. Each agent works in its own session thread, which you can list and stream, and the agent can also have an advisor.
- **Dynamic workflows** (`"workflows": {"type": "enabled"}`, with or without a roster): the agent starts a run when its `system` prompt says the task calls for one - work with many pieces, parallel work, or a long task that should finish sooner. Tasks with more pieces than a session's 25 child threads can hold at once always call for one: a roster would have to run them in batches. The workflow can run the agents listed in `workflows.predefined_agents` and agents it defines (see "What a run's agents get", below). You follow the run by its phases and can read each of its threads.
- **Neither:** simple or single-step agents, and agents that answer one question at a time when answering needs no fan-out (one that delegates a question's reading to copies of itself gets a roster with workflows disabled; a team of helpers or specialists the user asks for still gets workflows). Every agent in a run uses tokens, so set a session budget when workflows are on (below).
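The on/off guidance in this section can be read as an ordered set of checks. A minimal sketch of that reading; the function and its flags are hypothetical, and each flag is a judgment you make about the job, not an API field.

```python
def workflows_member(*, uses_other_agents: bool, many_pieces: bool,
                     one_question_self_only: bool, user_opted_out: bool) -> dict:
    """Hypothetical helper: choose the `workflows` value for a multiagent_20261001 block."""
    if user_opted_out:            # said no to workflows, or asked to keep cost down
        on = False
    elif many_pieces:             # e.g. hundreds of documents, even for a single question
        on = True
    elif one_question_self_only:  # one agent delegating a question's reading to copies of itself
        on = False
    else:
        on = uses_other_agents    # any team of agents gets workflows
    # Write the value out either way: on create, omitting the member leaves workflows enabled.
    return {"type": "enabled" if on else "disabled"}


print(workflows_member(uses_other_agents=True, many_pieces=False,
                       one_question_self_only=False, user_opted_out=False))  # {'type': 'enabled'}
```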

**To turn it on,** set `multiagent` to the `multiagent_20261001` type with `workflows` enabled. Workflows default to enabled on that type, but write it out. The block's members:
- **`workflows`:** to let a run's workflow use agents you've already created, list them: `workflows: {"type": "enabled", "predefined_agents": [...]}` (up to 20, same entry forms as `subagents.predefined_agents`). Setting `workflows.inline_agents` (default `{"type": "enabled"}`) to `{"type": "disabled"}` stops the workflow from defining its own agents; the list then needs at least one agent, or the request is a 400.
- **`subagents`** works the same way: `subagents: {"type": "enabled", "predefined_agents": [...]}` is the roster (optional, up to 20), and `subagents.inline_agents` (default `{"type": "enabled"}`) lets the agent also delegate to agents it defines itself. When it is `{"type": "disabled"}`, the roster needs at least one agent, or the request is a 400.
- **`advisor`:** add `advisor: {"type": "enabled", "model": ...}` to the same block. On this type the advisor is only the `advisor` member - never a `{"type": "advisor"}` entry in `subagents.predefined_agents`.

On create, a member you omit takes its default (`workflows` and `subagents` enabled, `advisor` disabled):

```python
agent = client.beta.agents.create(
    name="Contract Reviewer",
    model="claude-opus-5-6",
    system="You review contracts. When you're asked to review more than a few contracts, start a workflow run that reads them in parallel and combines the findings. Review one or two contracts yourself, without a run.",
    tools=[{"type": "agent_toolset_20260401",
            "default_config": {"permission_policy": {"type": "auto"}},
            "configs": [{"name": n, "enabled": False} for n in ("web_fetch", "web_search")]}],
    multiagent={"type": "multiagent_20261001", "workflows": {"type": "enabled"}},
)
```

In TypeScript:

```typescript
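import Anthropic from "@anthropic-ai/sdk";

const client = new Anthropic(); // reads ANTHROPIC_API_KEY from the environment

const agent = await client.beta.agents.create({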
  name: "Contract Reviewer",
  model: "claude-opus-5-6",
  system: "You review contracts. When you're asked to review more than a few contracts, start a workflow run that reads them in parallel and combines the findings. Review one or two contracts yourself, without a run.",
  tools: [{
    type: "agent_toolset_20260401",
    default_config: { permission_policy: { type: "auto" } },
    configs: [{ name: "web_fetch", enabled: false }, { name: "web_search", enabled: false }],
  }],
  multiagent: { type: "multiagent_20261001", workflows: { type: "enabled" } },
});
```

In an `ant apply` agent file, the same `multiagent` block goes in the YAML frontmatter.
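To see what a short block like the one above expands to, here is a minimal sketch of the create-time defaults and the list rules. It models the documented rules, not the server: `resolve_on_create` is hypothetical, and it writes an omitted list as `[]`, since null (the default) and an empty list both mean no predefined agents.

```python
import copy


def resolve_on_create(block: dict) -> dict:
    """Hypothetical helper: fill in defaults and raise where the rules above are broken."""
    out = {"type": block["type"]}
    for member in ("subagents", "workflows"):
        cfg = copy.deepcopy(block.get(member) or {"type": "enabled"})  # enabled by default
        if cfg["type"] == "enabled":
            cfg.setdefault("inline_agents", {"type": "enabled"})
            listed = cfg.setdefault("predefined_agents", [])  # omitted list: no predefined agents
            if len(listed) > 20:
                raise ValueError(f"{member}: more than 20 entries")
            if cfg["inline_agents"]["type"] == "disabled" and not listed:
                raise ValueError(f"{member}: inline agents are off and no agent is listed")
            if any(isinstance(e, dict) and e.get("type") == "advisor" for e in listed):
                raise ValueError(f"{member}: use the advisor member instead")
        out[member] = cfg
    out["advisor"] = copy.deepcopy(block.get("advisor") or {"type": "disabled"})
    return out


resolved = resolve_on_create({"type": "multiagent_20261001", "workflows": {"type": "enabled"}})
print(resolved["subagents"]["type"], resolved["advisor"]["type"])  # enabled disabled
```

The omitted `subagents` member comes back enabled, so this agent can also delegate to agents it defines itself.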

**Use the SDK's own types.** The SDK release that adds dynamic workflows has types for the `multiagent_20261001` block (`BetaManagedAgentsMultiagent20261001Params` in Python and TypeScript) and for every `workflow_run.*` event. On an older release, ask the user to upgrade the SDK (Python needs 1.13.0 or later; a 0.x project upgrades with `python/claude-api/sdk-upgrade.md`); if they decline, or no release has the types yet, build the request via cURL / `ant` and leave a note to upgrade. Don't cast the block or the events, or silence the type checker, to make an older SDK accept them.

**With workflows on, always add a system-prompt line that says when to start a run.** You describe the work in a `user.message`; the agent writes the workflow and decides whether to start a run, so there is no API call that starts one. Turning workflows on gives the agent the ability to start runs; the prompt should also tell it when to use that ability. The contract-review agent above uses this system prompt:

```text
You review contracts. When you're asked to review more than a few contracts, start a workflow run that reads them in parallel and combines the findings. Review one or two contracts yourself, without a run.
```

To adapt it, name the kinds of tasks in the agent's domain that call for a run, such as scanning a whole repository or checking many sources, and the small tasks the agent should do itself. Keep runs to the tasks that need them - never "always use a workflow run" - because every agent in a run uses tokens. A user can also ask for a run in a `user.message`.

**The system prompt can also shape how a run does the work.** The agent writes the workflow from what its prompt says, so add lines like these when the job calls for them, worded for the agent's domain (to improve on a run that has already happened, first follow "Read the workflow before you change anything", below):
- **A second look, when a miss is costly** (the user stresses accuracy or completeness, or the job is a review, an audit or research): "In a run, use one agent per contract. Then have a second agent review every contract, not only the flagged ones, and look for what the first one missed. Anything that fails review is redone and reviewed again." Reading in parallel and combining gives speed and coverage; the review of every item is what raises quality. It also adds about one more agent per item: say so in your closing reply. When a job with reviews could go over the run's limit of 1,000 (§ Limits), have each agent take several items. Leave it out when the user wants the job cheap or fast. This is about the items of a run: it doesn't change "Not for one question at a time" (above).
- **When an agent fails:** "One agent failing must not fail the run. List a contract whose agent failed as not covered."
- **The date and time:** a run's agents don't know them. "Take the current time inside the workflow and give the date and time to every agent." Today the workflow can read the clock (in UTC; the API doesn't promise it), so this works for an agent that has no `bash`.
- **A time limit:** "Give the run a one-hour time limit." A run's lifetime is 24 hours by default, and the agent can set a shorter one (§ Limits), so ask for a limit a few times longer than the work should take, and under 24 hours.
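For the "second look" case, the number of items to give each agent follows from simple arithmetic. A minimal sketch, using the run's limit of 1,000 (§ Limits), one reader and one reviewer per batch, and a hypothetical `reserve` held back for redone items and the combining step.

```python
import math


def items_per_agent(items: int, limit: int = 1000, reserve: int = 100) -> int:
    """Hypothetical helper: smallest batch size that keeps readers plus reviewers under the limit."""
    max_batches = (limit - reserve) // 2  # each batch costs one reader and one reviewer
    return max(1, math.ceil(items / max_batches))


print(items_per_agent(400))   # 1
print(items_per_agent(1200))  # 3
```

With 1,200 contracts, three per agent gives 400 batches, or 800 agents before any redo; that batch size is the number to put in the system prompt.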

**Tell the user what you built on.** In your closing reply, say that the agent is built on Claude Managed Agents, and, if you turned dynamic workflows on, say so. If you chose Managed Agents because the project already uses it, or because the user's CLAUDE.md or your memory files say they use it, say so in one sentence.

**What a run's agents get.** Each of a run's threads runs an agent listed in `workflows.predefined_agents` or an agent the workflow defines. A listed agent runs with its own configuration, as a roster agent does when the coordinator delegates to it. An agent the workflow defines gets its system prompt from the workflow and runs on the session agent's model. It gets the session agent's `tools`, `mcp_servers`, and skills (all of them today; the API doesn't promise that), and its tools keep their permission policies. With no list, the workflow defines every agent it runs. The server creates session threads for the run as its workflow needs them (§ Following a run, below).

**Rules:**
- **Updating:** an `agents.update()` that sends the `multiagent_20261001` type to an agent that already has it is merged into the stored block, level by level. Every object you send needs its `type`. A key you omit keeps its stored value. A key you send as `null` goes back to its default, and so does every key inside it. A `predefined_agents` list you send replaces the stored list. A member you send with a `type` other than the stored one (`disabled` to `enabled`, say) is replaced whole, so send its `inline_agents` and `predefined_agents` with it. An update that leaves `multiagent` out keeps it all. An update that changes the type replaces the whole block (§ Declare the roster on the coordinator).
- **Turning it off:** send `workflows: {"type": "disabled"}` in an `agents.update()`; it stays off until an update turns it on again. Don't send `workflows: null`: `null` puts a member back to its default, and the default for `workflows` is enabled.
- **Existing sessions** copy the setting when the session is created; changing the agent later doesn't change them.
- **An agent with `multiagent` set (either type) can't be rostered** by another agent, or listed in another agent's `workflows.predefined_agents`.
- **An agent with a custom tool named `ant__...` accepts only an update that sends `tools` with no `ant__` name** - rename or remove the tool in the update that turns workflows on. A new session is refused with a 400 if its agent (after any overrides), or an agent in its roster or in `workflows.predefined_agents`, has such a tool; existing sessions keep running.
- **Budget:** set a session budget when you create the session to cap its spend, runs included - you can't add one to an existing session (`shared/managed-agents-core.md` § Session budgets). Runs pause when the session reaches the budget, and runs the budget paused resume when you raise or remove it. The amount is in cents: a `max_list_cost.amount` of `"25000"` is $250.00, not $25,000.
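The **Updating** and **Turning it off** rules can be sketched as a recursive merge. This models the documented behavior rather than the server's code: `merge` and `DEFAULTS` are hypothetical, `[]` stands in for the default list of null (both mean no predefined agents), and an object that is replaced whole is returned as sent, without filling in defaults.

```python
import copy


def _member() -> dict:
    # Null (the default) and [] both mean no predefined agents.
    return {"type": "enabled", "predefined_agents": [], "inline_agents": {"type": "enabled"}}


DEFAULTS = {"subagents": _member(), "workflows": _member(), "advisor": {"type": "disabled"}}


def merge(stored: dict, update: dict, defaults: dict = DEFAULTS) -> dict:
    """Hypothetical model of how an update combines with the stored multiagent block."""
    if update["type"] != stored.get("type"):
        return copy.deepcopy(update)            # a different type replaces the object whole
    out = copy.deepcopy(stored)                 # omitted keys keep their stored value
    for key, value in update.items():
        if value is None:
            if key in defaults:
                out[key] = copy.deepcopy(defaults[key])  # null resets the key and all inside it
            else:
                out.pop(key, None)
        elif isinstance(value, dict) and key in defaults:
            out[key] = merge(stored.get(key, {}), value, defaults[key])  # merge level by level
        else:
            out[key] = copy.deepcopy(value)     # lists and scalars replace the stored value
    return out


T = "multiagent_20261001"
stored = {"type": T, "workflows": {"type": "disabled"}}
print(merge(stored, {"type": T, "workflows": None})["workflows"]["type"])  # enabled
```

The example is the trap the rules warn about: `null` turns workflows back on instead of clearing them.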

**Following a run.** You follow a run through its events; you don't see the workflow itself or the agent's calls that start and manage runs. These events appear on the primary thread's stream, and listing the session's events returns them too. They have no webhooks.

| Event | Payload highlights |
|---|---|
| `workflow_run.created` | `workflow_run_id` (starts with `wrun_`), the run's `name` (written by the model, or assigned by the server) and `description` (`null` when the workflow gives none), `phases` (the workflow's declared phases, each with an `id`, a `name` and a `description`); a status event follows |
| `workflow_run.status_running` | `workflow_run_id` - the run is running; sent when the run starts to execute, which can be a while after `created`, and again on each resume after a pause at the budget (a resume after an interrupt might not send it; a run that is idle from the start might get `workflow_run.status_idle` first) |
| `workflow_run.status_idle` | `workflow_run_id` - the run was paused, for example at the session budget (the state's name is `idle`); the event doesn't say why, and a pause after an interrupt might not send it |
| `workflow_run.status_ended` | `workflow_run_id`, `result` (a union on `type`: `{"type": "completed"}`, `{"type": "error", "error": {"type": ..., "message": ...}}`, or `{"type": "stopped"}`) - always the run's last status event |
| `workflow_run.error` | `workflow_run_id` (`null` when no run was created), `error` (`type` and `message`, the same fields as `result.error`) - reports a run's error, or a start the server refused. A start at the limit of open runs (10 by default) is refused with `error.type` `max_workflow_runs_error`, which appears only on this event, with `workflow_run_id` `null`. A run that ends with `result.type: "error"` sends this event first, with the same error, and then `workflow_run.status_ended`; keep tracking the run until `status_ended` arrives |
| `workflow_run.phase_started` | `workflow_run_id`, `workflow_run_phase_id` (today always a phase's `id` in `phases`; the event has no name, so look it up there, and fall back to the id) |
| `workflow_run.phase_ended` | `workflow_run_id`, `workflow_run_phase_id`, `phase_started_id` |
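
The phase events carry no names, so a client has to join them to `workflow_run.created`. A minimal sketch over events as plain dicts: `PhaseTracker` is hypothetical, and it assumes `phase_started_id` holds the `id` of the matching `workflow_run.phase_started` event.

```python
class PhaseTracker:
    """Hypothetical helper: which phases are open, with a label for each."""

    def __init__(self) -> None:
        self.names: dict[tuple[str, str], str] = {}  # (run id, phase id) -> name
        self.open: dict[str, str] = {}  # phase_started event id -> label

    def apply(self, event: dict) -> None:
        kind = event["type"]
        if kind == "workflow_run.created":
            for phase in event["phases"]:
                self.names[event["workflow_run_id"], phase["id"]] = phase["name"]
        elif kind == "workflow_run.phase_started":
            phase_id = event["workflow_run_phase_id"]
            key = (event["workflow_run_id"], phase_id)
            # Fall back to the id when the phase is not in the declared list.
            self.open[event["id"]] = self.names.get(key, phase_id)
        elif kind == "workflow_run.phase_ended":
            # Assumption: phase_started_id is the start event's id.
            self.open.pop(event["phase_started_id"], None)
```

Keying open phases by the start event, not by position in `phases`, lets the tracker hold several open phases and phases that were never declared.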

- **Switch on `result.type` first.** The set of values can grow, so treat an unknown one as a run that ended some other way.
  - `completed`: the workflow finished (not a sign the work passed).
  - `stopped`: the agent stopped the run or the session was archived (the event doesn't say which).
  - `error`: the run couldn't finish. Only this result has `result.error`, with a `type` and a `message` (a short server-written sentence with no content from the run, safe to log); `status_ended` has no top-level `error` field.
- **Then switch on `result.error.type`.** It can gain new values, so treat an unrecognized one as a generic failure (`result.type` is still `"error"`).
  - `timeout_error`: the run's lifetime passed.
  - `program_error`: the workflow failed - its code failed, it let a failure on one of its threads (or in creating one) end the run, or it broke a rule for workflows that is not a limit.
  - `thread_limit_error`: the run went over its thread limit (§ Limits).
  - `unknown_error`: the server couldn't continue the run, the run went over one of the server's further limits on a workflow, or the session terminated on an unrecoverable error.
- **Dependency failures:** a failure of something the session depends on (the model, an MCP server, credentials) comes as `session.error` on the failing thread's stream and doesn't end a run by itself. If it makes one of the run's threads fail and the workflow lets that end the run, the run ends with `program_error`, so `program_error` doesn't say whether the workflow's own code or a dependency failed.
- **Phases:** `phases` lists the phases the workflow declares, and can be empty. Today the list has all of a run's phases and they run one at a time, in the list's order, each at most once, but the API doesn't promise that. Match a phase's end to its start by `phase_started_id`, not by position, and accept more than one open phase, a started phase that isn't in the list, and listed phases that never start, even in a run that completes (nothing is sent for those). What is promised: every phase that starts also ends, and a phase still open when the run ends gets its `phase_ended` before the run's `workflow_run.status_ended` (after the session is archived, neither arrives on the stream: list the session's events to read them). Tell phases apart by `id`, not `name` - names aren't guaranteed unique. Phase events say which phase is open, not whether its work finished; the run's end event says how the run ended.
- **The run's end reaches the agent off the stream.** After `workflow_run.status_ended`, the server sends the agent an *ending notice* and the agent takes a turn on it; that notice is not an event on any stream, so don't wait for an `agent.thread_message_received` from the run.
- **A run's threads:** the server creates session threads for the run as its workflow needs them. You can list, read, and stream each one like any child thread (§ Threads), but you can't send input to it or interrupt it by its ID (to stop a run's threads, ask the agent to stop the run - § Interrupting with runs open).
  - Identity: its `type` is the ordinary `session_thread`. It carries the run's `workflow_run_id`, as does the `session.thread_created` that announces it, so you can group a run's threads. On every other thread, and on the `session.thread_created` that announces it, `workflow_run_id` is `null`.
  - Its `agent`: for an agent listed in `workflows.predefined_agents`, this is that agent's snapshot, as on a roster agent's thread, so only `workflow_run_id` tells it from a delegated thread. For an agent the workflow defines (an inline agent), `agent` has `type: "inline"` and shows the `name`, `description`, and `system` the workflow gave it; its other fields are what that agent runs with (see "What a run's agents get", above); it has no `id`, `version`, or `multiagent`.
  - Results: no event records the thread's result to the workflow. Its `session.thread_status_terminated`, on the primary stream, tells you the thread is done, not whether it returned a result; a run's thread whose status is `idle` can still continue.
  - Events: its lifecycle events (`session.thread_created` and the `session.thread_status_*` events, but not the message events) are cross-posted to the primary thread and its thread webhooks are sent, as for any child thread, so tell a run thread's status events from the primary thread's by `session_thread_id`. A run's threads don't count toward the 25-child-thread limit.
  - Archiving: the server archives each thread no later than the end of its run, and can archive it as soon as it returns its result or the run finishes with it. If a thread is still running or waiting on your client when the server archives it (at the run's end or earlier), the server first stops it, and a call from that thread that still waits on you is void (§ While a run is open). An archived thread has status `terminated`. You don't need to archive a run's threads yourself, and while its run is open you can't (400 with `error.details.error_code: "workflow_run_open"`, unless the server has already archived the thread).
- **No endpoint lists runs.** After a reconnect, list the session's events with `types[]` set to `workflow_run.created` and `workflow_run.status_ended` to find the open ones; add `workflow_run.status_running` and `workflow_run.status_idle` to see which are idle (an open run's newest status event, once it has one, says running or idle; `status_running` doesn't mean a thread is at work, and a run paused after an interrupt might still show as running).
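
Two of these rules can be sketched as plain functions: describing a `result` without failing on new values, and rebuilding the open runs from listed events after a reconnect. The function names and the wording of the descriptions are hypothetical, and the sketch assumes the events are passed oldest first.

```python
from typing import Iterable, Optional

ERROR_REASONS = {
    "timeout_error": "lifetime passed",
    "program_error": "workflow failed",
    "thread_limit_error": "over the thread limit",
    "unknown_error": "server could not continue",
}


def describe_result(result: dict) -> str:
    """Hypothetical: switch on result.type first, then on result.error.type."""
    kind = result["type"]
    if kind == "completed":
        return "finished (not a sign the work passed)"
    if kind == "stopped":
        return "stopped by the agent or by an archive"
    if kind == "error":
        error = result["error"]
        reason = ERROR_REASONS.get(error["type"], "generic failure")
        return f"{reason}: {error['message']}"
    return f"ended some other way ({kind})"  # a result.type added later


def open_runs(events: Iterable[dict]) -> dict[str, Optional[str]]:
    """Hypothetical: open run id -> newest status (None before its first status event)."""
    runs: dict[str, Optional[str]] = {}
    for event in events:  # assumption: oldest first
        kind, run_id = event["type"], event.get("workflow_run_id")
        if kind == "workflow_run.created":
            runs[run_id] = None
        elif kind == "workflow_run.status_ended":
            runs.pop(run_id, None)
        elif kind == "workflow_run.status_running" and run_id in runs:
            runs[run_id] = "running"
        elif kind == "workflow_run.status_idle" and run_id in runs:
            runs[run_id] = "idle"
    return runs
```

`workflow_run.error` has no branch on purpose: it doesn't close a run, and a refused start has no run to track.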

**When the work is done.** The work is done at the first `session.status_idle` with `stop_reason` `end_turn` and no run open. After each run's `workflow_run.status_ended`, the agent takes a turn on the run's ending notice (the notice isn't an event, but the turn's events are), and the session emits no such idle until the agent has read the notice. The agent can start another run in that turn, so check again for open runs.
- **Running and paused runs:** while a run is running, the session stays `running` (no `session.status_idle` except one with `requires_action` when no thread is working and one waits on your client). A paused run doesn't keep the session `running`, so the idle break gate in `shared/managed-agents-client-patterns.md` Pattern 5 can still fire with paused runs open. A run your interrupt paused is still open, so the work isn't done while it's paused.
- **Other stop reasons:** `requires_action`, `budget_reached`, and `retries_exhausted` idles say nothing about the notice.
- **`retries_exhausted`** (the agent gave up on an error) can come before or after the agent read a run's notice, and the idle itself doesn't say which, so don't count it as done. If the session goes `running` again on its own, the agent is taking its turn on a notice: wait for the next idle. Otherwise treat it as a failed agent turn - send a `user.message` to let the agent go on, or read each run's result from its `workflow_run.status_ended`.
- **An idle your own request causes** (an interrupt, for example) doesn't show that the notice was read. If a run ended since the last idle that counted, wait for the next one (after an interrupt, count only an idle that comes after your next `user.message` or `user.define_outcome`); otherwise treat it like any other idle.
- **Archive or termination:** a run ended by the session being archived or terminated gets no notice and no turn; `session.status_terminated` follows instead.
- **Outcomes:** with an outcome defined, no evaluation starts while a run is running; the agent's turn on the run's ending notice can start one.
- **Budget:** a run that ends while the session is paused at its budget gets the agent's turn only after you raise or remove the budget.
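
These rules reduce to a small amount of state. A minimal sketch: `DoneGate` is hypothetical, it assumes you feed it both the events you receive and the `user.*` events you send (in order, as dicts), and an interrupt is the only self-caused idle it models.

```python
class DoneGate:
    """Hypothetical: returns True at the idle that means the work is done."""

    def __init__(self) -> None:
        self.open_runs: set[str] = set()
        self.notice_pending = False  # a run ended since the last idle that counted
        self.interrupted = False  # interrupted, with no user message or outcome sent since

    def feed(self, event: dict) -> bool:
        kind = event["type"]
        if kind == "workflow_run.created":
            self.open_runs.add(event["workflow_run_id"])
        elif kind == "workflow_run.status_ended":
            self.open_runs.discard(event["workflow_run_id"])
            self.notice_pending = True
        elif kind == "user.interrupt":
            self.interrupted = True
        elif kind in ("user.message", "user.define_outcome"):
            self.interrupted = False
        elif kind == "session.status_idle" and event["stop_reason"]["type"] == "end_turn":
            if self.interrupted and self.notice_pending:
                return False  # caused by the interrupt; the notice may be unread
            self.notice_pending = False
            return not self.open_runs
        return False
```

The gate never fires on `retries_exhausted`, `budget_reached`, or `session.status_terminated`; handle those in the code around it.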

**A loop that follows runs.** Open the stream, then send the message (`task`: the text of the request). Track each run from `workflow_run.created` to `workflow_run.status_ended`; a `workflow_run.error` is not the end of a run. Answer a custom tool call whose `evaluated_permission` is `allow` when it arrives (for any other value: `shared/managed-agents-tools.md` § Custom Tools); if the server refuses the answer (a 400), log it and go on. Stop at an idle with `end_turn` when no run is open, or when the session terminates.

The loop below leaves two things to you. It doesn't answer calls that pause for confirmation (`always_ask`, or `auto` with no determination), so a paused call waits indefinitely: add a branch that answers each `agent.tool_use`, `agent.mcp_tool_use` or `agent.custom_tool_use` whose `evaluated_permission` is `ask` (§ Tool permissions and custom tools from subagent threads shows the answer; deny when unattended). Never add one that allows every call, which would turn `always_ask` into always allow. The loop also keeps waiting at every other idle, so handle `budget_reached` and `retries_exhausted` in your own code (see "When the work is done").

```python
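import anthropic

# Assumes `client` (an anthropic.Anthropic()), `session`, and `task` already exist.
open_runs: set[str] = set()  # ids of runs that were created and have not ended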
with client.beta.sessions.events.stream(session.id) as stream:
    client.beta.sessions.events.send(
        session.id,
        events=[{"type": "user.message", "content": [{"type": "text", "text": task}]}],
    )
    for event in stream:
        match event.type:
            case "workflow_run.created":
                open_runs.add(event.workflow_run_id)
            case "workflow_run.status_ended":
                open_runs.discard(event.workflow_run_id)
                print(f"Run {event.workflow_run_id} ended: {event.result.type}")
            case "agent.custom_tool_use" if event.evaluated_permission == "allow":
                # you write call_tool(): run the tool and return its result as text
                result = call_tool(event.name, event.input)
                try:
                    client.beta.sessions.events.send(
                        session.id,
                        events=[{
                            "type": "user.custom_tool_result",
                            "custom_tool_use_id": event.id,
                            "content": [{"type": "text", "text": result}],
                        }],
                    )
                except anthropic.BadRequestError as error:
                    # The server can refuse an answer that comes after it archived the call's thread.
                    print(f"Answer to {event.name} refused: {error.message}")
            case "session.status_idle":
                if not open_runs and event.stop_reason.type == "end_turn":
                    break
                # Any other idle: still waiting. Handle budget_reached and retries_exhausted here.
            case "session.status_terminated":
                break
```

```typescript
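import Anthropic from "@anthropic-ai/sdk";

// Assumes `client` (a new Anthropic()), `session`, and `task` already exist.
const openRuns = new Set<string>(); // ids of runs that were created and have not ended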
const stream = await client.beta.sessions.events.stream(session.id);
await client.beta.sessions.events.send(session.id, {
  events: [{ type: "user.message", content: [{ type: "text", text: task }] }],
});
loop: for await (const event of stream) {
  switch (event.type) {
    case "workflow_run.created":
      openRuns.add(event.workflow_run_id);
      break;
    case "workflow_run.status_ended":
      openRuns.delete(event.workflow_run_id);
      console.log(`Run ${event.workflow_run_id} ended: ${event.result.type}`);
      break;
    case "agent.custom_tool_use": {
      if (event.evaluated_permission !== "allow") break;
      // you write callTool(): run the tool and return its result as text
      const result = await callTool(event.name, event.input);
      try {
        await client.beta.sessions.events.send(session.id, {
          events: [{
            type: "user.custom_tool_result",
            custom_tool_use_id: event.id,
            content: [{ type: "text", text: result }],
          }],
        });
      } catch (error) {
        if (!(error instanceof Anthropic.BadRequestError)) throw error;
        // The server can refuse an answer that comes after it archived the call's thread.
        console.log(`Answer to ${event.name} refused: ${error.message}`);
      }
      break;
    }
    case "session.status_idle":
      if (openRuns.size === 0 && event.stop_reason.type === "end_turn") break loop;
      // Any other idle: still waiting. Handle budget_reached and retries_exhausted here.
      break;
    case "session.status_terminated":
      break loop;
  }
}
```
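
The missing confirmation branch can be kept as a small policy function that denies by default. A minimal sketch: `confirmation_for` and the allowlist are hypothetical, and the reply's shape (`user.tool_confirmation` with `tool_use_id` and `result`) is an assumption to check against § Tool permissions and custom tools from subagent threads, in particular for custom tool calls.

```python
from typing import Optional

TOOL_EVENTS = {"agent.tool_use", "agent.mcp_tool_use", "agent.custom_tool_use"}


def confirmation_for(event: dict, allowed_tools: set[str]) -> Optional[dict]:
    """Hypothetical: the reply to a call paused for confirmation, or None."""
    if event["type"] not in TOOL_EVENTS or event.get("evaluated_permission") != "ask":
        return None  # not a call waiting for confirmation
    # Deny anything not named in the allowlist; an empty allowlist denies every call.
    verdict = "allow" if event["name"] in allowed_tools else "deny"
    # Assumption: event type and field names of the confirmation reply.
    return {"type": "user.tool_confirmation", "tool_use_id": event["id"], "result": verdict}
```

Pass an empty set when no one is watching the session.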

**Reading the workflow the agent wrote.** The API returns the workflow on no stream or endpoint. What you can read is the names and descriptions of the run and its phases (`workflow_run.created`) and what the workflow gave each of its threads (for an agent the workflow defined, the `system` on the thread's `agent`; and its first input, an `agent.thread_message_received` on that thread's own stream). To read the workflow itself, ask the agent. That is a paid turn in the user's session: tell the user so and get their approval first, unless an approval they have already given covers it. Then, when the work is done (above), send this `user.message` yourself (don't build it into their code unless they ask):

```text
Print the workflow that you started the run with, word for word, in one code block. Do not start another run.
```

The agent writes it out again from its own context, so it is the agent's copy, not a record: say so to the user, and check the phase names in it against that run's `workflow_run.created` (which cuts names to 64 characters). After an `agent.thread_context_compacted` on the primary thread it may no longer have the workflow. Never have the agent run the work again to get it: a new run has a new workflow. If you can't get the workflow (for example: the user declines, no run yet, a run is still open, the session is archived, the agent no longer has it, or the names don't match), say so and work from the events and the threads.
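
The phase-name check needs no model call. A minimal sketch: `unmatched_phases` is hypothetical, and it assumes the cut to 64 characters is a plain truncation, so a cut name is still a substring of the printed workflow.

```python
def unmatched_phases(created_event: dict, printed_workflow: str) -> list[str]:
    """Hypothetical: phase names from workflow_run.created missing from the agent's copy."""
    # Assumption: a cut name is a prefix of the full name, so a substring test finds it.
    return [
        phase["name"]
        for phase in created_event["phases"]
        if phase["name"] not in printed_workflow
    ]
```

A non-empty result means the names don't match. An empty result is weak evidence, and none at all when the run declared no phases.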

**Read the workflow before you change anything** when you are helping the user improve the quality, cost or speed of a run that has already happened. This holds even when the events' timings seem to show the cause, or the change you have in mind is in the user's own code: timings show when each phase and thread ran, not what the workflow made them wait for.

If the user's message gives the exact edit (the line to add, the setting to change), make it, say that you haven't read the workflow, and offer to read it. If not, first read what costs no paid turn: the run's phases (`workflow_run.created`) and, for each of its threads, its first input and, for an agent the workflow defined, its `system` (above). They show how the work was split and what each thread was first told, so don't tell the user the events can't show that. If you can't reach the session's events from here, tell the user that these can be read without a paid turn, and how.

Then, before you edit the agent or the user's code, read the workflow that run used. Unless an approval the user has already given covers the paid turn that reading the workflow takes, first tell the user that you haven't read it and ask whether to read it: say that it is a paid turn, and that what the agent prints is its own copy, not a record. Edit nothing until they answer. If the user declines, or you can't get the workflow (the cases above; if a run is still open, wait for it to end first, but don't wait if it is paused, its state is unclear, or it could run for hours), make the change and say in your reply that it is an inference from the run's events and threads, not from its workflow.

Offer to read the workflow too, unasked, after the first run that follows a change to the agent's system prompt, when no thread is created while a phase is open, and when results differ from run to run. Otherwise you don't need it: not to follow a run, nor to report its result or cost.

To apply a change to the user's existing agent, update that agent (`agents.update()`): an update that changes the agent makes a new version under the same ID, new sessions that don't pin a version use it, and sessions already created keep the version they started with (`shared/managed-agents-core.md` § Versioning). A version pinned in the user's code has to be changed to the new version too, and an agent listed in another agent's `subagents.predefined_agents` or `workflows.predefined_agents` stays at its listed version until an update to the agent that lists it sends the list again, naming the new version or no version.

In the workflow, look for:
- a phase that depends on a list that can be empty;
- how the prompts it writes for its agents define words like "passed" or "confirmed";
- values that one phase returns and no later phase uses or checks;
- agents meant to judge independently whose prompts don't keep them from each other's files (a run's threads share the session's container and files).

If a rule must reach every agent, have the system prompt say "state this to every agent word for word", then search the workflow for the rule's words.

**Interrupting with runs open.** A `user.interrupt` with no `session_thread_id`, or naming the primary thread, stops the agent's turn. It ends no run; no event you send ends a run, and an interrupt that names one of a run's threads stops nothing. The session's runs might pause or keep running, and their events might not show which. A paused run's lifetime might keep passing, so the run can end with `timeout_error`.
- **Waiting tool calls:** after the interrupt, a run thread's tool call might still wait on your client. Answer each one. To cancel a call that asks for confirmation, deny it. To cancel an allowed custom tool call, send a result with `is_error` set to `true` and a text in `content` that says why. While the session is `idle` with `requires_action`, a `user.message` returns 400, so answer the calls first (with async tools, it's usually accepted: `shared/managed-agents-async-tools.md`).
- **To stop the runs,** send a `user.message` asking the agent to stop its runs. A stopped run ends with `result.type: "stopped"`. While the session is `idle` with `budget_reached`, a `user.message` returns 400 until you raise or remove the budget.
- **To continue,** send a `user.message` asking the agent to continue its runs. After an interrupt, the runs might wait for this message. If the session is `idle` with `budget_reached`, raise or remove the budget first.
- **Run results:** a run that ends after the interrupt still sends `workflow_run.status_ended`. The agent's turn on its ending notice might not come: send a `user.message`, or read `result` yourself.
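
Clearing the waiting calls after an interrupt can be sketched as follows. `cancel_replies` is hypothetical, `waiting` is assumed to be the tool-use events you have seen and not yet answered, and the `user.tool_confirmation` shape used for a denial is an assumption.

```python
def cancel_replies(waiting: list[dict], reason: str) -> list[dict]:
    """Hypothetical: one cancelling reply per call that still waits on the client."""
    replies = []
    for call in waiting:
        permission = call.get("evaluated_permission")
        if permission == "ask":
            # Assumption: event type and field names of a denial.
            replies.append({
                "type": "user.tool_confirmation",
                "tool_use_id": call["id"],
                "result": "deny",
            })
        elif permission == "allow" and call["type"] == "agent.custom_tool_use":
            # An allowed custom tool call is cancelled with an error result.
            replies.append({
                "type": "user.custom_tool_result",
                "custom_tool_use_id": call["id"],
                "is_error": True,
                "content": [{"type": "text", "text": reason}],
            })
    return replies
```

Sending the replies one per request keeps a 400 on a void call from affecting the others; send the `user.message` that stops or continues the runs afterward.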

**While a run is open:**
- **Session status:** a run that is running keeps the session `running`, even while none of its threads is working, and no `session.status_idle` arrives except one with `requires_action` (no thread working, one waiting on your client); after a run ends it usually stays `running` through the agent's turn on the notice (a `requires_action` or `retries_exhausted` idle can come first, and an interrupt or the budget can hold the notice). An idle run doesn't keep the session `running`, so with every open run idle the session can report `idle` - at the budget (`budget_reached`) or after an interrupt.
- **Archive and delete** might end the work of a run that is still open. While a run is open, the server might refuse either with a 400 (its `error.details.error_code` can be `"workflow_run_open"`), whatever status the session reports, or might accept it and end the run. So don't send either while you still want a run's work. To archive or delete, first ask the agent to stop its runs, or wait for each run's `workflow_run.status_ended` (a paused run might not end by itself - § Interrupting with runs open); then send the request when the session is `idle`. An archive that is accepted ends each run still open with `result.type: "stopped"`; after an archive, a run's `workflow_run.status_ended`, and the `phase_ended` of a phase still open, don't arrive on the stream: list the session's events to read them. After a delete that is accepted, no `workflow_run` event reports the end of the session's runs.
- **Updating the session's `agent`** (`sessions.update()`) returns 400 with `workflow_run_open` while any run is open, paused or not; an interrupt doesn't clear this (it ends no run), so ask the agent to stop its runs, or wait for every run's `workflow_run.status_ended` (a paused run might not end by itself).
- **Tool calls from a run's threads** (a custom tool, a tool confirmation, or a sandbox tool on a self-hosted sandbox) appear on the primary thread's stream. Answer with the `tool_use_id` or `custom_tool_use_id` alone. The event's `session_thread_id` names the run's thread. While the run's other threads are working, the session stays `running` and sends no `session.status_idle`, so don't wait for a `requires_action` idle: act on the tool-use event itself (`agent.tool_use`, `agent.mcp_tool_use`, or `agent.custom_tool_use`) as it arrives. When the run finishes with a thread or ends, a call from that thread that still waits on you is void: the server writes no result for it and can refuse a later tool result with a 400. A tool confirmation that comes too late returns 200, which doesn't mean that the tool ran. After an interrupt the call might still wait on you (§ Interrupting with runs open).
- **Budget:** a run's model requests count toward the session's usage and budget; run events carry no usage figures, but each of the run's threads reports its own `usage`.
  - Pausing: at the budget, every open run pauses and stays open, and each one not already idle gets a `workflow_run.status_idle`. A run that an in-flight model request starts during the pause might get `workflow_run.status_idle` as its first status event, with no `status_running` before it. A run can pause and resume more than once, its `status_running` and `workflow_run.status_idle` events alternating. An interrupt during the pause ends no run, and because the runs are already paused, no second `workflow_run.status_idle` follows.
  - Resuming: raise or remove the budget to resume the runs the budget paused; each then gets a `workflow_run.status_running`, even one that had no thread at work, and the session reports `running` again unless a call waits on your client. Don't count on that resuming a run your interrupt paused; for those, send a `user.message` asking the agent to resume. If the session reports `budget_reached` and nothing paused at the budget is still waiting (no run or thread, and no unread ending notice; a notice your interrupt holds doesn't count), the update starts nothing: the session sends a new `session.status_idle` without `budget_reached`.
  - Finding the cause: `workflow_run.status_idle` doesn't say why the run is idle (the budget, or your interrupt). To tell whether the budget paused it, check the session's `stop_reason` for `budget_reached`; while it reports `requires_action` instead, look for a `session.thread_status_idle` with `stop_reason` `budget_reached` from one of the session's threads, or compare the session's `usage.list_cost` with its budget.
  - Ending while paused: a run that ends while paused gets `status_ended` with no `status_running` before it, so treat its end as the end of the pause too. A pause might not stop a run's lifetime from passing, so a run that stays paused can end with `timeout_error`.
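
The check for whether the budget paused a run can be sketched as a short fallback chain. The function and its parameters are hypothetical; it assumes you have already extracted the `stop_reason` types and converted `usage.list_cost` and the budget to the same unit (cents here).

```python
from typing import Iterable, Optional


def paused_by_budget(
    session_stop: Optional[str],  # the session's stop_reason type, None if not idle
    thread_stops: Iterable[str],  # stop_reason types of the threads that are idle now
    list_cost_cents: int,  # assumption: usage.list_cost converted to cents
    cap_cents: Optional[int],  # None when the session has no budget
) -> bool:
    """Hypothetical: does the budget explain an idle run?"""
    if session_stop == "budget_reached":
        return True
    if session_stop == "requires_action":
        # requires_action hides the budget at the session level, so look further.
        if "budget_reached" in thread_stops:
            return True
        return cap_cents is not None and list_cost_cents >= cap_cents
    return False
```

A `True` result calls for raising or removing the budget; after your own interrupt, a `False` result calls for a `user.message` asking the agent to resume.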

**Limits** (server-set, not configurable):
- **64 threads working at once** in one run today (the run creates no more until one finishes; the API doesn't promise this number).
- **1,000 threads over a run's life** (a run that goes over the server's limit ends with `result.error.type: "thread_limit_error"`; the number of a run's threads might still pass 1,000, so don't treat 1,000 as a hard ceiling).
- **A run lifetime of 24 hours** by default, which a pause might not stop from passing (the agent can give a run a shorter lifetime; your code can't set it; a run that outlives it ends with `result.error.type: "timeout_error"`).
- **10 runs open at once** per session by default, counting idle runs (a start at the limit is refused: the agent's tool call gets an error, no run is created, and a `workflow_run.error` with `workflow_run_id: null` and `error.type: "max_workflow_runs_error"` reports it; no limit on runs over a session's life).
- **Names and descriptions:** run and phase names are cut to 64 characters and descriptions to 256.

The server also limits workflows in other ways. A workflow the server refuses at the start gets a `workflow_run.error` and no run. After the start, going over one of these other limits ends the run with `result.error.type: "unknown_error"`, and a workflow found to break a rule for workflows that is not a limit ends it with `result.error.type: "program_error"`, each after a `workflow_run.error`.

---

## Threads

The session-level event stream is the **primary thread** - it shows the coordinator's trace plus a condensed view of subagent activity (thread status transitions and cross-thread messages, not every subagent tool call). Drill into a specific subagent via the per-thread endpoints:

| Operation | HTTP | SDK (`client.beta.sessions.threads.*`) |
|---|---|---|
| List threads | `GET /v1/sessions/{sid}/threads` | `.list(session_id)` |
| Retrieve one | `GET /v1/sessions/{sid}/threads/{tid}` | `.retrieve(thread_id, session_id=...)` |
| Archive | `POST /v1/sessions/{sid}/threads/{tid}/archive` | `.archive(thread_id, session_id=...)` |
| List thread events | `GET /v1/sessions/{sid}/threads/{tid}/events` | `.events.list(thread_id, session_id=...)` |
| Stream thread events | `GET /v1/sessions/{sid}/threads/{tid}/stream` | `.events.stream(thread_id, session_id=...)` |

Each `SessionThread` carries `id`, `status` (`running` | `idle` | `rescheduling` | `terminated`), `agent`, `parent_thread_id` (null for the primary thread, which is included in the list), `workflow_run_id` (null except on a workflow run's threads - see § Dynamic workflows), `archived_at`, and optional `stats`/`usage`. `agent` takes one of three forms:
- **Snapshot** (the usual case): the resolved agent config - `id`, `name`, `model`, `system`, `tools`, `skills`, `mcp_servers`, `version`.
- **Advisor threads:** the two-field advisor form `{"type": "advisor", "model": ...}` - see § Advisor.
- **Agents that a workflow or the coordinator defines:** the `inline` form - the session agent's config without `id`, `version`, or `multiagent`, and with its own `name`, `description`, and `system`.

Per-thread `usage.list_cost` figures do **not** sum to the session total - the session figure additionally includes session running time and each figure is rounded independently; the session-level `usage.list_cost` is authoritative. **Session status aggregates thread statuses** - if any thread is `running`, `session.status` is `running`. Max **25 child threads** per session, idle ones included until archived (advisor threads are exempt - see § Advisor - and so are a workflow run's threads - see § Dynamic workflows). When draining a per-thread stream, break on `session.thread_status_idle` (and check its `stop_reason` as you would for the session-level idle).
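
These fields are enough to tell thread kinds apart and to estimate how much of the 25-thread limit is left. A minimal sketch over listed threads as dicts: both helpers are hypothetical, and it assumes `archived_at` is null until a thread is archived and that every unarchived delegated thread counts.

```python
MAX_CHILD_THREADS = 25


def thread_kind(thread: dict) -> str:
    """Hypothetical classification of a SessionThread."""
    if thread["parent_thread_id"] is None:
        return "primary"
    if thread["agent"].get("type") == "advisor":
        return "advisor"
    if thread["workflow_run_id"] is not None:
        return "workflow"  # agent alone can't tell: a listed agent shows a normal snapshot
    return "delegated"


def free_child_slots(threads: list[dict]) -> int:
    """Slots left under the limit; primary, advisor, and workflow threads are not counted."""
    # Assumption: every delegated thread counts until archived_at is set.
    used = sum(
        1 for t in threads if thread_kind(t) == "delegated" and t["archived_at"] is None
    )
    return MAX_CHILD_THREADS - used
```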

**A session budget is one shared cap across all threads** - no per-thread caps. Each thread's consumption is priced at its own served model, and threads pause independently (`stop_reason: budget_reached`) as the shared cap is reached; one thread can pause while another finishes its in-flight request. A thread waiting on `requires_action` outranks the cap at the session level. See `shared/managed-agents-core.md` § Session budgets.
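
The cap is a single `max_list_cost.amount`, written as a string of cents. A minimal sketch of the conversion, with a hypothetical `budget_amount` helper; `Decimal` avoids binary floating-point rounding.

```python
from decimal import Decimal


def budget_amount(dollars: str) -> str:
    """Hypothetical: a dollar figure as the string of cents max_list_cost.amount expects."""
    cents = Decimal(dollars) * 100
    if cents != cents.to_integral_value():
        raise ValueError(f"{dollars} is not a whole number of cents")
    return str(int(cents))


print(budget_amount("250.00"))  # 25000
```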

---

## Multiagent events (on the session stream)

| Event | Payload highlights | Meaning |
|---|---|---|
| `session.thread_created` | `session_thread_id`, `agent_name` | A new thread was created. Carries `workflow_run_id`: the run's id for a workflow run's thread, `null` otherwise (§ Dynamic workflows). |
| `session.thread_status_running` | `session_thread_id`, `agent_name` | Thread started activity. |
| `session.thread_status_idle` | `session_thread_id`, `agent_name`, **`stop_reason`** | Thread is awaiting input - or paused at the session's shared budget (`stop_reason: budget_reached`). Inspect `stop_reason` (same shape as `session.status_idle.stop_reason`). |
| `session.thread_status_rescheduled` | `session_thread_id`, `agent_name` | Thread is rescheduling after a retryable error. |
| `session.thread_status_terminated` | `session_thread_id`, `agent_name` | Thread terminated, for example because it was archived or hit an unrecoverable error, or because it was an advisor consultation thread whose consultation ended (see § Advisor). |
| `agent.thread_message_sent` | `to_session_thread_id`, `to_agent_name`, `content` | *This* thread sent a message to another thread. On the primary stream: the coordinator sent a task or follow-up to an agent. |
| `agent.thread_message_received` | `from_session_thread_id`, `from_agent_name`, `content` | A message arrived on *this* thread from another. On the primary stream: an agent sent a report or question to the coordinator. |

> **Direction is relative to the thread whose stream carries the event**, not to the coordinator. The same delegated task is an `agent.thread_message_sent` on the primary stream and an `agent.thread_message_received` on the child's own stream. Reading `_received` as "a subagent finished" is wrong once you're reading a child stream.
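
One way to avoid the mistake is to turn each message event into a `(sender, recipient)` pair using the ID of the thread whose stream you are reading. A minimal sketch; `endpoints` and the thread IDs are hypothetical.

```python
def endpoints(event: dict, stream_thread_id: str) -> tuple[str, str]:
    """Hypothetical: (sender, recipient) thread ids for a cross-thread message event."""
    if event["type"] == "agent.thread_message_sent":
        return stream_thread_id, event["to_session_thread_id"]
    if event["type"] == "agent.thread_message_received":
        return event["from_session_thread_id"], stream_thread_id
    raise ValueError(f"not a thread message: {event['type']}")


# The same delegated task, seen on each stream ("primary" and "child" are placeholder ids).
sent = {"type": "agent.thread_message_sent", "to_session_thread_id": "child"}
received = {"type": "agent.thread_message_received", "from_session_thread_id": "primary"}
print(endpoints(sent, "primary"))  # ('primary', 'child')
print(endpoints(received, "child"))  # ('primary', 'child')
```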

---

## Previewing a subagent's text

Each thread's stream accepts the same `event_deltas[]` parameter as the session-level stream, so you can watch a subagent's text as the model generates it:

```text
GET /v1/sessions/{sid}/threads/{tid}/stream?event_deltas%5B%5D=agent.message
```
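
`%5B%5D` is the percent-encoded `[]`. If you build the request by hand, let the standard library do the encoding; a minimal sketch with a hypothetical `preview_path` helper:

```python
from urllib.parse import quote, urlencode


def preview_path(session_id: str, thread_id: str) -> str:
    """Hypothetical: path of a thread stream with assistant-text previews turned on."""
    query = urlencode({"event_deltas[]": "agent.message"})  # encodes [] as %5B%5D
    sid, tid = quote(session_id, safe=""), quote(thread_id, safe="")
    return f"/v1/sessions/{sid}/threads/{tid}/stream?{query}"
```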

**Previews are thread-scoped.** A child's previews are delivered only on that child's stream and never cross-posted to the session-level stream, whose previews stay scoped to the primary thread. So watching a subagent live means opening its thread stream - the session stream will not show it, no matter what you pass.

> Warning: **Only plain assistant text previews.** A subagent's *reply to its coordinator* rides `agent.thread_message_sent` and is never previewed. A worker that does nothing but report back therefore streams no deltas at all, even with a correct opt-in on the right thread. To get a live preview out of a subagent, its prompt has to make it write the answer as a plain assistant message in its own thread first, and only then report to the coordinator. Run one accumulator per connection, and exit the read loop on `session.thread_status_idle`. Opt-in, accumulate, and reconcile details: `shared/managed-agents-events.md` -> Live previews.

---

## Advisor

The `advisor` member of the `multiagent` block, `{"type": "enabled", "model": "<model id>"}`, gives the session's **primary thread** an advisor: a model it can consult mid-turn for strategic guidance (planning an approach, getting unstuck, reviewing work before finishing). The member has exactly two fields - `type` and `model` - and works with or without a roster; the advisor is never an entry in `subagents.predefined_agents` or `workflows.predefined_agents`.

The advisor is also available as a server tool on the Messages API (`advisor_20260301` - see `shared/tool-use-concepts.md` -> Advisor). The Managed Agents surface differs in configuration and delivery: the member has **no `max_uses`, `max_tokens`, or `caching` fields**, and advice arrives through thread events rather than `advisor_tool_result` blocks.

```python
import anthropic

client = anthropic.Anthropic()  # reads ANTHROPIC_API_KEY from the environment

agent = client.beta.agents.create(
    name="Backend engineer",
    model="claude-sonnet-5-6",
    system="You implement backend features end to end.",
    multiagent={
        "type": "multiagent_20261001",
        "advisor": {"type": "enabled", "model": "claude-opus-5-6"},
        # subagents and workflows are on by default; this agent does the work itself
        "subagents": {"type": "disabled"},
        "workflows": {"type": "disabled"},
    },
)
```

Claude Opus 5.6 is the default advisor choice. It is a redacted advisor: the agent reads its advice server-side, but the client sees `[{"type": "redacted"}]` (see *Plaintext vs redacted delivery* below). A plaintext advisor such as `claude-opus-4-8` gives client-readable advice, but is valid only when the agent's own model is `claude-opus-4-8` or below. Agents on Claude Opus 5 and later, Claude Sonnet 5.5 and later, Claude Fable 5.2, Claude Mythos 5.2, Claude Fable 5.1, or Claude Mythos 5.1 can pair only with redacted advisors, so client-readable advice is not available for them (pairing table: `shared/tool-use-concepts.md`). An agent on Claude Fable 5.2 or Claude Mythos 5.2 accepts only `claude-fable-5-2` or `claude-mythos-5-2` as its advisor, so set the advisor's `model` to one of them when you move the agent to those models.

**Rules:**
- **Reserved name.** An enabled advisor reserves the name `anthropic.advisor` - listing an agent literally named `anthropic.advisor` then returns a 400.
- **Pairing is validated at agent save:** the advisor model must meet a minimum capability bar, and the agent's own model must not be more capable than its advisor (equals can pair). An invalid pairing returns a 400. The valid pairs mirror the Messages advisor tool's executor<->advisor table (`shared/tool-use-concepts.md`).
- **Only the primary thread consults it.** The advisor is not a roster agent: invisible to the coordinator's `list_agents` tool, unreachable via `send_to_agent`, and roster agents cannot consult it.
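
The field and name rules can be checked before you save the agent. A minimal preflight sketch, assuming you already have the rostered agents' names as strings; `advisor_problems` is a hypothetical helper, and it does not attempt model pairing, which the server validates.

```python
RESERVED_NAME = "anthropic.advisor"


def advisor_problems(multiagent: dict, roster_names: list) -> list:
    """Return local config problems for an enabled advisor (hypothetical helper)."""
    advisor = multiagent.get("advisor") or {}
    if advisor.get("type") != "enabled":
        return []  # the checks below apply only to an enabled advisor
    problems = []
    # The member takes exactly `type` and `model` - no max_uses, max_tokens or caching.
    for field in sorted(set(advisor) - {"type", "model"}):
        problems.append(f"unsupported advisor field: {field}")
    if "model" not in advisor:
        problems.append("advisor needs a model")
    if RESERVED_NAME in roster_names:
        problems.append(f"roster uses the reserved name {RESERVED_NAME}")
    return problems


config = {"advisor": {"type": "enabled", "model": "claude-opus-5-6", "max_uses": 3}}
print(advisor_problems(config, ["researcher"]))  # ['unsupported advisor field: max_uses']
```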

**How consultations work.** Each consultation runs as a platform-spawned thread named `anthropic.advisor` that terminates itself when done; the advice is delivered to the primary thread as an `agent.thread_message_received` event. Typical event order (the reserved name appears in `agent_name` on lifecycle events and in `from_agent_name` on the delivery):

1. `session.thread_created`
2. `session.thread_status_running`
3. `agent.thread_message_received` - the advice
4. `session.thread_status_idle` (`stop_reason: end_turn`)
5. `session.thread_status_terminated`

No `agent.tool_use` and no `agent.thread_message_sent` are emitted for a consultation, and **the advice delivery is not guaranteed to precede the advisor thread's idle/terminated events** - don't treat those as "advice already delivered."
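
One way to stay order-independent is to track the thread's end and the advice separately. A sketch for a single consultation, assuming events are plain dicts; `Consultation` is a hypothetical class.

```python
ADVISOR = "anthropic.advisor"


class Consultation:
    """Tracks one consultation without assuming event order (hypothetical helper)."""

    def __init__(self) -> None:
        self.thread_done = False
        self.advice = None  # set only by the delivery event

    def handle(self, event: dict) -> None:
        kind = event["type"]
        if kind == "agent.thread_message_received" and event.get("from_agent_name") == ADVISOR:
            self.advice = event["content"]
        elif kind == "session.thread_status_terminated" and event.get("agent_name") == ADVISOR:
            # Says nothing about whether the advice has arrived yet.
            self.thread_done = True


consultation = Consultation()
consultation.handle({"type": "session.thread_status_terminated", "agent_name": ADVISOR})
print(consultation.thread_done, consultation.advice)  # True None
consultation.handle({
    "type": "agent.thread_message_received",
    "from_agent_name": ADVISOR,
    "content": [{"type": "redacted"}],
})
print(consultation.advice)  # [{'type': 'redacted'}]
```

Don't block until `advice` is set either: an interrupted consultation can end with no advice delivered.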

**Plaintext vs redacted delivery.** Whether your client can read the advice depends on the advisor model, mirroring the Messages advisor tool's result variants. Models that return plaintext there deliver readable text content here. Models that return redacted results deliver `[{"type": "redacted"}]` as the message content on every client surface, while the agent still reads the full advice server-side. Advisor thinking is never surfaced. Clients cannot send `redacted` blocks themselves - an event containing one returns a 400.
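
A client that displays advice has to handle both variants. A minimal sketch, assuming plaintext advice arrives as `{"type": "text", "text": ...}` blocks (that shape is an assumption here); `readable_advice` is a hypothetical helper.

```python
from typing import Optional


def readable_advice(content: list) -> Optional[str]:
    """Return the advice text, or None when the client can't read it (hypothetical helper)."""
    if any(block["type"] == "redacted" for block in content):
        return None  # the agent read it server-side; there is nothing to display
    # Assumption: plaintext advice uses {"type": "text", "text": ...} blocks.
    return "".join(block["text"] for block in content if block["type"] == "text")


print(readable_advice([{"type": "redacted"}]))                          # None
print(readable_advice([{"type": "text", "text": "Add a test first."}]))  # Add a test first.
```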

**Failure and interruption.** A failed consultation - or one abandoned via a `user.interrupt` carrying the advisor thread's `session_thread_id` - never fails the agent's turn: the agent continues after a generic notice. A session-level `user.interrupt` during a consultation halts the whole session as usual (every thread, primary included), terminating the advisor thread with no advice delivered.
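
The two interrupts differ only in `session_thread_id`, so a missing ID turns "abandon the consultation" into "halt the session". A small sketch that keeps them apart; both helper names and the thread ID are hypothetical.

```python
def abandon_consultation(advisor_thread_id: str) -> dict:
    """Interrupt only the advisor thread; the agent's turn continues (hypothetical helper)."""
    if not advisor_thread_id:
        # Refuse an empty ID rather than risk sending a session-wide interrupt.
        raise ValueError("advisor_thread_id is required")
    return {"type": "user.interrupt", "session_thread_id": advisor_thread_id}


def halt_session() -> dict:
    """Interrupt every thread, primary included (hypothetical helper)."""
    return {"type": "user.interrupt"}


event = abandon_consultation("t_advisor")  # placeholder thread ID
```

Send either dict with `client.beta.sessions.events.send(session.id, events=[event])`.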

**Threads, billing, caching.** Advisor threads are **exempt from the 25-child-thread limit**. They appear in the session's thread list with `agent` set to `{"type": "advisor", "model": ...}` (the model you configured) and `parent_thread_id` set to the primary thread. Consultations are billed at the advisor model's rates; their tokens appear in the advisor thread's usage and the session's totals. Advisor-side prompt caching is automatic - nothing to configure.
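
When you count child threads or attribute cost, it helps to separate advisor threads from the rest first. A sketch assuming each thread is a dict and the primary thread has no `parent_thread_id`; `split_child_threads`, the IDs and the non-advisor `agent` value are hypothetical.

```python
def split_child_threads(threads: list) -> tuple:
    """Return (advisor_threads, other_children) from a thread list (hypothetical helper)."""
    advisors, others = [], []
    for thread in threads:
        if thread.get("parent_thread_id") is None:
            continue  # assumption: only the primary thread has no parent
        if (thread.get("agent") or {}).get("type") == "advisor":
            advisors.append(thread)  # exempt from the 25-child-thread limit
        else:
            others.append(thread)
    return advisors, others


threads = [  # placeholder data
    {"id": "t0", "parent_thread_id": None},
    {"id": "t1", "parent_thread_id": "t0", "agent": {"type": "advisor", "model": "claude-opus-5-6"}},
    {"id": "t2", "parent_thread_id": "t0", "agent": {"type": "stand_in"}},
]
advisors, others = split_child_threads(threads)
print(len(advisors), len(others))  # 1 1
```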

**Removing the advisor** depends on the agent's `multiagent` type:
- **`multiagent_20261001`:** update the agent with `multiagent: {"type": "multiagent_20261001", "advisor": {"type": "disabled"}}`. An update that leaves `advisor` out keeps the advisor.
- **The older `coordinator` type:** send its `multiagent` block again, still of that type, without the advisor entry in its `agents` list - or `"multiagent": null` if the advisor was its only entry. Don't send it the `multiagent_20261001` block above: a change of type replaces the whole block, so its `agents` list is dropped and `subagents` and `workflows` take their defaults, which are on. To move it to the newer type, see § Declare the roster on the coordinator -> Moving off the `coordinator` type.
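
A sketch that picks the right `multiagent` value for the update. It assumes the advisor entry in a `coordinator` block's `agents` list is a dict with `"type": "advisor"`; check that against your agent's stored block. `multiagent_without_advisor` is a hypothetical helper.

```python
from typing import Optional


def multiagent_without_advisor(current: dict) -> Optional[dict]:
    """Return the `multiagent` value that removes the advisor (hypothetical helper)."""
    if current["type"] == "multiagent_20261001":
        # Leaving `advisor` out would keep it, so disable it explicitly.
        return {"type": "multiagent_20261001", "advisor": {"type": "disabled"}}
    if current["type"] == "coordinator":
        # Assumption: the advisor entry is a dict with "type": "advisor".
        remaining = [
            entry for entry in current["agents"]
            if not (isinstance(entry, dict) and entry.get("type") == "advisor")
        ]
        # Keep the type unchanged; None stands for "multiagent": null.
        return {**current, "agents": remaining} if remaining else None
    raise ValueError(f"unknown multiagent type: {current['type']}")


only_advisor = {"type": "coordinator", "agents": [{"type": "advisor", "model": "claude-opus-5-6"}]}
print(multiagent_without_advisor(only_advisor))  # None
```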

---

## Tool permissions and custom tools from subagent threads

When a subagent needs your client - to approve a paused tool call (`always_ask`, or `auto` with no determination) or to supply a custom tool result - the request is **cross-posted to the primary thread** with `session_thread_id` identifying the originating thread, so you only need to watch the session stream. Reply with `user.tool_confirmation` (`tool_use_id`) or `user.custom_tool_result` (`custom_tool_use_id`); the server routes by that id, so you do not send `session_thread_id` back. With async tools, answer each call when its own event arrives, not from an idle event (`shared/managed-agents-async-tools.md`).

```python
# in the stream loop, for each tool-use event
# confirmed: the set of IDs you have already confirmed in this session
if event.evaluated_permission == "ask" and event.id not in confirmed:
    confirmation = {
        "type": "user.tool_confirmation",
        "tool_use_id": event.id,
        # you write approve(): ask a person or apply your own rule; deny when unattended
        "result": "allow" if approve(event) else "deny",
    }
    client.beta.sessions.events.send(session.id, events=[confirmation])
    confirmed.add(event.id)
```

Send `user.custom_tool_result` the same way, when `shared/managed-agents-tools.md` § Custom Tools says to run the call. A workflow run's threads cross-post their calls too; answer those as each event arrives, without waiting for a `requires_action` idle (§ Dynamic workflows -> While a run is open).
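
A sketch of the custom-tool reply, assuming the call event's `id` is the value for `custom_tool_use_id` and the result is a list of text blocks under `content` (confirm both in § Custom Tools). `custom_tool_reply` and `run_tool` are hypothetical.

```python
from typing import Callable, Optional


def custom_tool_reply(event: dict, run_tool: Callable[[dict], str], answered: set) -> Optional[dict]:
    """Run a custom tool call once and build its reply (hypothetical helper)."""
    if event["id"] in answered:
        return None  # already handled in this session; don't run the tool twice
    output = run_tool(event)
    answered.add(event["id"])
    # No session_thread_id: the server routes by custom_tool_use_id.
    return {
        "type": "user.custom_tool_result",
        "custom_tool_use_id": event["id"],  # assumption: the call event's id
        "content": [{"type": "text", "text": output}],  # assumption: result shape
    }


answered = set()
call = {"id": "e1", "session_thread_id": "t2"}  # placeholder call from a subagent thread
reply = custom_tool_reply(call, lambda e: "done", answered)
repeat = custom_tool_reply(call, lambda e: "done", answered)
print(reply["custom_tool_use_id"], repeat)  # e1 None
```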

**`auto` in multiagent sessions.** Only what you send on the primary thread counts as your intent under `auto`: the text of your `user.message` events and the description in a `user.define_outcome` event. Nothing in a subagent's thread does (your client posts no messages there, and the coordinator's messages to the subagent don't count). The server can still read other text in the session, and it can influence a decision, even toward allowing a call. A call the server denies under `auto` is **not** cross-posted - its event and the error tool result appear only on the subagent's own thread stream, and the subagent keeps running.

---

## Interrupting and archiving threads

- **`user.interrupt` without `session_thread_id` interrupts every non-archived thread in the session, including the primary** - it is not a primary-only stop. Pass `session_thread_id` to target one thread. With dynamic workflows on, § Dynamic workflows -> Interrupting with runs open says what it does to open runs and their threads; an interrupt naming the primary thread does the same.
- **Against a child thread blocked on `requires_action`** (for a workflow run's thread, see § Dynamic workflows -> Interrupting with runs open), the interrupt closes each pending tool call with an *error* tool result (`"Tool execution was interrupted before completion. Please retry."`) and re-emits `session.thread_status_idle` with `stop_reason: end_turn` directly - the model is not sampled. Against a thread idle with `end_turn` or `budget_reached`, the interrupt is a no-op; naming a terminated thread returns a 400.
- **One idle session where the interrupt is not a no-op:** a session on a self-hosted environment whose worker failed the claimed work item (e.g. a memory-store mount error) sits `idle`, and a `user.interrupt` re-queues that work so the next worker claim retries it (`shared/managed-agents-self-hosted-sandboxes.md` § Memory stores -> Troubleshooting).
- **Archive requires the thread to be idle, and `requires_action` counts as idle** - a thread parked on a pending tool call can be archived directly. Only a *running* thread must be interrupted first. A workflow run's thread is the exception: it can't be archived while its run is open.
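
The rules above can be sketched as two lookups. The status strings are assumed from the `session.thread_status_*` event names, and both helpers are hypothetical. `interrupt_effect` covers an ordinary child thread only, not a workflow run's thread or the self-hosted case.

```python
from typing import Optional


def interrupt_effect(status: str, stop_reason: Optional[str] = None) -> str:
    """What a targeted user.interrupt does to an ordinary child thread (hypothetical helper)."""
    if status == "terminated":
        return "400"
    if status == "running":
        return "interrupts"
    if stop_reason == "requires_action":
        return "closes pending calls with error results"  # the model is not sampled
    if stop_reason in ("end_turn", "budget_reached"):
        return "no-op"
    raise ValueError("case not covered by the rules above")


def archive_step(status: str, in_open_run: bool) -> str:
    """What to do next to archive a thread (hypothetical helper)."""
    if in_open_run:
        return "wait for the run to close"
    if status == "idle":
        return "archive"  # includes idle on requires_action
    if status == "running":
        return "interrupt first"
    raise ValueError("case not covered by the rules above")


print(interrupt_effect("idle", "end_turn"))  # no-op
print(archive_step("running", False))        # interrupt first
```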

---

## Pitfalls

- **Don't put the roster on `sessions.create()` or in `tools[]`.** `multiagent` is a top-level agent field; update the coordinator, then start a session that references it.
- **Don't assume shared context.** Threads share the filesystem but not conversation history or tools. If the coordinator needs a subagent to act on something, it must say so in the delegated message (or write it to disk).
- **Depth > 1 is a validation error.** Rostering an agent that itself has `multiagent` set (either type, even with workflows disabled) fails the create or update - only the session's coordinator delegates.
- **Know what is on by default.** On the `multiagent_20261001` type, both `workflows` and `subagents` are enabled by default.
  - `workflows` is enabled when you create the agent or switch it to this type without `workflows` or with `workflows: null`, and when an update sends `workflows: null`. Write it out explicitly anyway. When the user has said not to use workflows or asked to keep the agent's cost down, set `workflows: {"type": "disabled"}`; later updates that leave `workflows` out keep it off.
  - `subagents` comes with its `inline_agents` enabled, so the agent can delegate to agents it defines itself. To keep a roster and stop that, set `subagents.inline_agents` to `{"type": "disabled"}` (`subagents: {"type": "disabled"}` turns the roster off as well). When workflows are on, do the same under `workflows` and list the workers in `workflows.predefined_agents` (§ Declare the roster on the coordinator).
- **Don't turn on dynamic workflows without a system-prompt line saying when to start a run, and don't make that line unconditional.** The setting gives the agent the ability; the line tells it when to use it. Keep runs to the tasks that need them, because every agent in a run uses tokens. Leave workflows off for simple agents.
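
A sketch of a `multiagent` block that spells out the defaults and limits delegation to a fixed roster. It assumes `{"type": "enabled"}` is the enabled form for `subagents` and `workflows`, and passes roster entries through unchanged (their shape is in § Declare the roster on the coordinator). `fixed_roster` and the worker entry are hypothetical.

```python
def fixed_roster(workers: list, use_workflows: bool) -> dict:
    """Build a block that delegates only to the listed workers (hypothetical helper)."""

    def roster() -> dict:
        return {
            "type": "enabled",  # assumption: the enabled form
            "predefined_agents": list(workers),
            "inline_agents": {"type": "disabled"},  # no agents the coordinator defines itself
        }

    return {
        "type": "multiagent_20261001",
        "subagents": roster(),
        # Written out either way: leaving it off at create time turns workflows on.
        "workflows": roster() if use_workflows else {"type": "disabled"},
    }


block = fixed_roster(["worker_placeholder"], use_workflows=False)
print(block["workflows"])  # {'type': 'disabled'}
```

With `use_workflows=True`, also add the conditional `system` prompt line that says when to start a run.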

For per-language bindings beyond Python, fetch `https://platform.claude.com/docs/en/managed-agents/multiagent-orchestration.md` (see `shared/live-sources.md`).
