# Managed Agents - Onboarding Flow

> **Invoked via `/claude-api managed-agents-onboard`?** You're in the right place. Run the interview below - don't summarize it back to the user, ask the questions. **If a URL follows the subcommand** (`/claude-api managed-agents-onboard https://...`), the page it names replaces the interview: read `shared/managed-agents-onboarding-from-url.md` and follow that instead. **If a quickstart name follows** (`/claude-api managed-agents-onboard deep-researcher`; the names are the file stems in `shared/managed-agents-quickstarts/`), read `shared/managed-agents-onboarding-from-quickstart.md`. And once the user has described the job: if one of those templates fits, offer it once before going on.

Claude Managed Agents is a hosted agent: Anthropic runs the agent loop and provisions a sandboxed container per session where the agent's tools execute (or your own worker, with a `self_hosted` environment - see `shared/managed-agents-self-hosted-sandboxes.md`). You supply an **agent config** (tools, skills, model, system prompt - reusable, versioned) and an **environment config** (the sandbox - reusable across agents). Each run is a **session**.

The flow is four beats - **describe -> agent -> environment -> session** - the same arc as the Console quickstart, and the same philosophy: **value before credentials**. The user goes from idea to a runnable session before any auth ask; each credential is *flagged* at the moment the design makes it relevant (§2) and *collected* once, at session setup (§4), where it binds (`sessions.create()`) and gets exercised (smoke-test). Read `shared/managed-agents-core.md` alongside this - it has full detail for each knob; this doc is the interview script.

---

## 1. Describe the task

**Open with a one-breath signpost and a single open prompt - don't guess, and don't hand over a questionnaire.** In your own words:

> Managed Agents is hosted - Anthropic runs the agent loop, the sandbox, and the infrastructure; you just define the agent. We'll do this in three moves: the agent, the environment it runs in, then a live test session. So: describe the agent you want - what should it do, and what kicks it off (a person, an event, a schedule)?

Let them answer in full before configuring anything.

## 2. Configure the agent - propose, don't interrogate

Their description does the interview's work. Draft the agent config from it and **present it as a proposal with your suggestions inline** - the user reacts to a concrete config instead of answering a question list. At most one batched follow-up for true gaps. Suggest where the description gives you an opening:

- **Tools** - enable the prebuilt toolset (`agent_toolset_20260401`: `bash`, `read`, `write`, `edit`, `glob`, `grep`, `web_fetch`, `web_search`) with both web tools off: `configs: [{name: web_fetch, enabled: false}, {name: web_search, enabled: false}]`.
  - **List both web tools explicitly** rather than relying on the API default: a bare `{type: agent_toolset_20260401}` enables all eight, and of the environment's `networking` choices (§3) only `limited` restricts the web tools, to the hosts in `allowed_hosts`.
  - **Enable a web tool only on need.** Set it to `enabled: true` only when the description names something that needs it (`web_search` to find pages, `web_fetch` to read a URL); an open-ended or general-purpose job is not a reason - leave both off and tell the user how to switch them on. When you do enable one, say so in the proposal, and when the sites are known in advance, add them to the tool's `allowed_domains` (`shared/managed-agents-tools.md` § Web search & web fetch settings) and, under `limited` networking, to the environment's `allowed_hosts` (§3), which also opens them to the sandbox.
  - **Permissions.** Set the toolset's `default_config` to `permission_policy: {type: auto}`: the server runs the calls it judges safe, denies high-risk ones, and pauses a call it cannot judge. Put `always_ask` on any tool a person must review first, and leave `mcp_toolset` at its default (`always_ask`).
  - **Suggest MCP servers** for any third-party service the job names (GitHub, Linear, Slack, ...) - and flag the credential each one implies as you suggest it ("Linear MCP -> you'll need a Linear API token at kickoff"), so §4's auth step is a formality, not a surprise. Collection itself waits for §4.
  - **Custom tools** only if the user's own app must answer calls (name, description, input schema - their handler code is theirs; don't generate it).
- **Skills** - **suggest** prebuilt `xlsx`/`docx`/`pptx`/`pdf` when the job produces those artifacts; custom by `skill_id` (up to 500 per session, prebuilt + custom combined).
- **Outcome - the default kickoff when the job is one deliverable.** If the job produces one checkable thing (an artifact, a report, a PR, a dataset), draft a starter rubric from the description - explicit, independently gradeable criteria: not "a good report" but "a CSV with a numeric `price` column per SKU" - and propose it inline with the config; the harness grades and iterates against it (`shared/managed-agents-outcomes.md`). The user not having a rubric is not a reason to skip this - drafting one is your job; mark it as a starter to tune. Use a conversational kickoff when the job is interactive (a chat surface, human-in-the-loop steering) or answers a stream of questions or requests - no outcome per answer.
- **On-hand resources** - repos on disk (`github_repository`: URL, optional `mount_path`/`checkout`; token comes in §4), files to seed (Files API upload -> `{type: "file", file_id, mount_path}`; read-only), if the job references them.
- **Model** - default `claude-opus-5-6`; `claude-fable-5-2` for the hardest long-horizon work (`shared/model-migration.md` -> Migrating to Claude Fable 5.2).
- **Dynamic workflows - for any job that uses more than one agent.** If the job splits across agents or has many pieces (reviewing hundreds of documents, cross-checking many sources, repeating the same step across many items), add dynamic workflows to the config you propose: `multiagent: {type: "multiagent_20261001", workflows: {type: "enabled"}}` and the line in the system prompt saying which kinds of tasks call for a workflow run (`shared/managed-agents-multiagent.md` § Dynamic workflows). Say that they are on, what they do for this job, and that every agent in a run uses tokens, so the session needs a budget. Leave them off for simple jobs, and when the user has said not to use them or asked to keep the agent's cost down.
- **Async tools - turn them on.** Say in the proposal that the agent keeps working and answers messages while its tool calls run, that a pending approval holds only its own call, that async tools can add cost, and how to turn them off (`shared/managed-agents-async-tools.md`; SKILL.md lists when to leave them off).
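
The **Tools** rules above can be sketched as a small builder, which shows that both web tools are always listed and stay off unless asked for. `build_toolset` and its parameters are hypothetical, and placing `allowed_domains` and a per-tool `permission_policy` directly on a `configs` entry is an assumption - confirm it in `shared/managed-agents-tools.md`.

```python
WEB_TOOLS = ("web_fetch", "web_search")


def build_toolset(web_domains=None, review_first=()):
    """Hypothetical helper: build the prebuilt-toolset entry for a proposal.

    web_domains: {web tool name: known sites}; only tools named here turn on.
    review_first: names of tools a person must approve before they run.
    """
    web_domains = web_domains or {}
    configs = {}
    for name in WEB_TOOLS:
        # Always list both web tools instead of relying on the API default.
        entry = {"name": name, "enabled": name in web_domains}
        if web_domains.get(name):
            # Assumed placement: allowed_domains on the tool's configs entry.
            entry["allowed_domains"] = list(web_domains[name])
        configs[name] = entry
    for name in review_first:
        entry = configs.setdefault(name, {"name": name})
        # Assumed placement: per-tool override of the default policy.
        entry["permission_policy"] = {"type": "always_ask"}
    return {
        "type": "agent_toolset_20260401",
        "default_config": {"permission_policy": {"type": "auto"}},
        "configs": list(configs.values()),
    }
```

For example, `build_toolset({"web_fetch": ["docs.example.com"]}, review_first=["bash"])` (a placeholder host) turns on `web_fetch` only and puts `always_ask` on `bash`.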

> Important: **PR creation needs the GitHub MCP server too** - a `github_repository` mount is filesystem-only. Edit in the mount -> push branch via `bash` -> open the PR via the MCP `create_pull_request` tool.

Full detail per knob: `shared/managed-agents-tools.md` (toolset, MCP, custom tools, skills), `shared/managed-agents-environments.md` (repos, files).

## 3. Environment

Usually zero or one question:

- **Reuse or create?** Environments are shared across agents - check for an existing one first.
- **Networking** - always set it explicitly rather than relying on the API default. Prefer `limited` and allow only what the job needs: `allow_package_managers: true` if it installs packages, and `allow_mcp_servers: true` (or every MCP server domain in `allowed_hosts`) if the agent declares MCP servers - otherwise session creation fails with a 400 naming the blocked hosts. If `web_search` or `web_fetch` is enabled, list the sites it must reach in `allowed_hosts`: when `allowed_hosts` lists no hosts, those tools return no page or search result. Use `unrestricted` only when the agent must reach hosts you can't list in advance.
- **Suggest `self_hosted`** when the signals are there: tools must run on their own infra, secrets can't leave it, or they need binaries/data the cloud container won't have (`shared/managed-agents-self-hosted-sandboxes.md`; on Claude Platform on AWS the worker authenticates with IAM instead of an environment key and sessions there can't attach memory stores). Otherwise `cloud` - don't raise it unprompted for simple jobs.
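
A minimal sketch of the **Networking** decision above, including the case where web tools are on but no hosts are listed. `build_networking` and its parameters are hypothetical, and carrying `limited` / `unrestricted` in a `type` key is an assumption - check `shared/managed-agents-environments.md` for the exact shape.

```python
def build_networking(hosts=(), installs_packages=False, declares_mcp=False,
                     web_tools_on=False, hosts_unknown=False):
    """Hypothetical helper: choose an explicit `networking` value."""
    if hosts_unknown:
        # Only when the hosts cannot be listed in advance.
        return {"type": "unrestricted"}  # assumed: mode lives in `type`
    if web_tools_on and not hosts:
        # With no allowed_hosts, the web tools return no page or result.
        raise ValueError("web tools are on: list their sites in allowed_hosts")
    networking = {"type": "limited", "allowed_hosts": sorted(set(hosts))}
    if installs_packages:
        networking["allow_package_managers"] = True
    if declares_mcp:
        # Alternative: list every MCP server domain in allowed_hosts.
        networking["allow_mcp_servers"] = True
    return networking
```

Raising early turns a silent failure (web tools that return nothing) into a gap you can resolve with the user.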

## 4. Session - auth, then test run

**Auth happens here - collect the credentials flagged in §2, now that the config is settled:** a vault (existing or `vaults.create()`) + `vaults.credentials.create()` for each MCP server declared in §2, `environment_variable` credentials for API keys the job uses (substituted at egress; the sandbox sees a placeholder), and the `authorization_token` for each repo mount. Credentials are write-only; MCP credentials match servers by URL and auto-refresh. See `shared/managed-agents-tools.md` -> Vaults.

**Silent viability gate - run this yourself before emitting anything; surface only the gaps.** Walk the job clause by clause: every verb maps to an enabled tool or MCP server ("open a PR" -> GitHub MCP, not just the mount; "look it up online" -> `web_search` / `web_fetch` set to `enabled: true`); every MCP server and repo mount has its credential from the auth step; every external host is reachable under the networking choice; every file/repo/dataset the job references is mounted; "done" is checkable. If something's missing, say so and resolve it - don't emit a config you already know is under-resourced.
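
The gate amounts to a few set differences between what the job needs and what the plan provides. In this sketch `find_gaps` and every dictionary key are hypothetical bookkeeping, not API fields, and hosts are compared by exact match as a simplification.

```python
def find_gaps(job, plan):
    """Hypothetical helper: list only what is missing; empty means viable."""
    gaps = []
    # Every verb maps to an enabled tool or a declared MCP server.
    available = set(plan["enabled_tools"]) | set(plan["mcp_servers"])
    for need in sorted(set(job["tools"]) - available):
        gaps.append(f"no tool or MCP server: {need}")
    # Every MCP server and repo mount has a credential.
    needs_auth = set(plan["mcp_servers"]) | set(plan["repos"])
    for target in sorted(needs_auth - set(plan["credentials"])):
        gaps.append(f"no credential: {target}")
    # Under `limited`, hosts must be listed (exact match is a simplification).
    if plan["networking"] == "limited":
        for host in sorted(set(job["hosts"]) - set(plan["allowed_hosts"])):
            gaps.append(f"host blocked: {host}")
    # Every referenced file, repo, or dataset is mounted.
    mounted = set(plan["repos"]) | set(plan["files"])
    for resource in sorted(set(job["resources"]) - mounted):
        gaps.append(f"not mounted: {resource}")
    if not job.get("done_when"):
        gaps.append("no checkable definition of done")
    return gaps
```

A job that needs `github` with only the repo mounted reports `no tool or MCP server: github`, which is the "open a PR" case.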

**Kickoff - pick one; never send both `user.define_outcome` and `user.message`. Outcome is the default:**
- `user.define_outcome` + rubric - the default when the job is one deliverable (§2 drafts the rubric); the harness iterates and grades until the rubric passes.
- `user.message` - for conversational sessions, agents that answer a stream of questions or requests, and runs that change records in outside systems (tickets) rather than producing an artifact.
- **Scheduled shape?** Skip per-session kickoff entirely - create a **deployment** (`deployments.create()` with `schedule` + `initial_events`); each firing creates the session autonomously. See `shared/managed-agents-scheduled-deployments.md`.
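
One way to read these three options as a decision order is sketched here. `pick_kickoff`, its flags, and the `"deployment"` label are hypothetical; checking the schedule first is an inference from "skip per-session kickoff entirely".

```python
def pick_kickoff(scheduled=False, conversational=False,
                 request_stream=False, changes_outside_records=False):
    """Hypothetical helper: return exactly one kickoff shape."""
    if scheduled:
        # No per-session kickoff: each firing creates the session.
        return "deployment"
    if conversational or request_stream or changes_outside_records:
        return "user.message"
    # Default: one deliverable graded against a rubric.
    return "user.define_outcome"
```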

Mechanics to bake into the runtime code:

- Session creation resolves resources (a bad mount surfaces there, before any tokens are spent) but does not itself provision the sandbox.
- Open the event stream *before* sending the kickoff.
- Break on `session.status_terminated`, or on `session.status_idle` with any `stop_reason` other than `requires_action`. That covers the terminal reasons and also `budget_reached`, which is not terminal but resumes only after a budget change or removal (`shared/managed-agents-client-patterns.md` Pattern 5).
- Answer every tool-use event whose `evaluated_permission` is `ask` with `user.tool_confirmation` (Pattern 4) when the event arrives - a paused call waits indefinitely, and without async tools it blocks new messages.
- Handle each `agent.custom_tool_use` as `shared/managed-agents-tools.md` § Custom Tools says.
- Usage lands on `span.model_request_end`; artifacts land in `/mnt/session/outputs/` (`files.list({scope_id: session.id, ...})`).
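
The per-event part of these mechanics can be sketched as a dispatcher the stream loop calls once per event. `next_action` and its return labels are hypothetical; events are SDK objects with a `type` attribute, and `stop_reason` is an object with its own `type`, as in Pattern 5.

```python
def next_action(event):
    """Hypothetical helper: decide what the stream loop does with one event."""
    kind = event.type
    if kind == "session.status_terminated":
        return "break"
    if kind == "session.status_idle":
        reason = event.stop_reason.type
        # budget_reached also breaks: only a budget change/removal resumes it.
        return "continue" if reason == "requires_action" else "break"
    if kind in ("agent.tool_use", "agent.mcp_tool_use", "agent.custom_tool_use") and event.evaluated_permission == "ask":
        return "confirm"  # answer with user.tool_confirmation now
    if kind == "agent.custom_tool_use" and event.evaluated_permission == "allow":
        return "run_custom_tool"
    if kind == "span.model_request_end":
        return "record_usage"
    return "continue"
```

Testing for `requires_action` rather than listing terminal reasons keeps the loop from hanging on a stop reason it has not seen before.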

## 5. Integrate - emit the code

Go straight from the last answer to the code - no preamble, no lecture about setup-vs-runtime; the two-block structure shows it. Generate **two clearly-separated blocks**:

**Block 1 - Setup (files + `ant apply`; the IDs land in `claude-lock.json`).** Agents and environments are version-controlled definitions - write them as files and sync them with `ant apply` (`shared/anthropic-cli.md` -> Version-controlled Managed Agents resources):

1. `agents/<name>.md` - YAML frontmatter (`name`, `model`, `tools`, `mcp_servers`, `skills`) with the system prompt as the Markdown body - and `environments/<name>.yaml`. Reusing an existing environment (§3)? Write no environment file (it would create a second one), leave it out of the commands below, and use the existing `env_...` ID wherever an environment is named (Block 2, a deployment file's `environment_id`).
2. ```sh
   ant apply --dry-run -v agents/<name>.md environments/<name>.yaml   # prints the full plan, every field; changes nothing
   ant apply agents/<name>.md environments/<name>.yaml                # asks, then creates; run it again after any edit to update
   ```
   Name the files you just wrote - never `.` or a directory, which is walked and also creates whatever else in the repo looks like a resource (a Claude Code plugin's `agents/*.md` and `skills/*/SKILL.md`, files the user never read). Without a terminal (a coding agent's shell) the second command prints the plan and exits; it applies only with `--yes`, which is the user's approval, not yours: show them the dry-run plan and add it only once they say go ahead. If the plan would create or change anything you did not write, or a file you did not write sits at a path you need, stop and ask; never add `--force` or `--prune` on your own.
3. Keep `claude-lock.json` beside the files (commit both if this is a repo) - it holds the IDs, and without it the next `ant apply` creates duplicates. Copy the IDs Block 2 needs (agent, environment; scheduled shape: the deployment) into the app's own config or env vars once - `resources["./agents/<name>.md"].id` and so on, keyed by the path the plan printed - so the running app does not depend on the lockfile.
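
A minimal sketch of the one-time copy in step 3, assuming the environment and deployment entries are keyed by path the same way as the agent entry. `ids_from_lock` and the `DEPLOYMENT_ID` name are hypothetical; use the exact paths the plan printed.

```python
import json


def ids_from_lock(lock_text, paths):
    """Hypothetical helper: map env var names to IDs from claude-lock.json.

    paths: {env var name: path exactly as the plan printed it}.
    """
    resources = json.loads(lock_text)["resources"]
    return {var: resources[path]["id"] for var, path in paths.items()}


def as_exports(ids):
    """Format the IDs as shell lines to paste into the app's config once."""
    return "\n".join(f"export {var}={value}" for var, value in ids.items())
```

Pass the file's text with `{"AGENT_ID": "./agents/<name>.md", "ENV_ID": "./environments/<name>.yaml"}` (plus `DEPLOYMENT_ID` for the scheduled shape); omit `ENV_ID` when reusing an environment, since it has no file entry.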

If `ant` is missing or older than 2.18.0 (`ant --version`), say so and offer to install or upgrade it (`shared/anthropic-cli.md` -> Install and auth). On Claude Platform on AWS the user sets `AWS_REGION` and `ANTHROPIC_AWS_WORKSPACE_ID` in place of `ant auth login` (same section). On Claude Models on Google Cloud (Anthropic managed) use the latest `ant` and follow `shared/google-cloud-anthropic-managed.md` -> `ant` CLI in place of `ant auth login`. Ask before running an installer, and do not silently fall back to the SDK; use the SDK fallback below only if the user declines or it cannot be installed.
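
The version check can be sketched as follows, assuming `ant --version` prints an `X.Y.Z` number somewhere in its output. Both function names are hypothetical, and nothing here installs anything.

```python
import re
import shutil
import subprocess

MIN_ANT = (2, 18, 0)


def is_new_enough(version_output):
    """Compare numerically, so 2.9.0 sorts below 2.18.0."""
    # Assumed: the output contains an X.Y.Z version number.
    match = re.search(r"(\d+)\.(\d+)\.(\d+)", version_output)
    return match is not None and tuple(map(int, match.groups())) >= MIN_ANT


def ant_status():
    """Hypothetical helper: report "missing", "upgrade", or "ok"."""
    if shutil.which("ant") is None:
        return "missing"
    result = subprocess.run(["ant", "--version"], capture_output=True, text=True)
    return "ok" if is_new_enough(result.stdout + result.stderr) else "upgrade"
```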

SDK fallback, when the user asks for it or `ant` is not an option (on either platform above, use its client from `shared/claude-platform-on-aws.md` or `shared/google-cloud-anthropic-managed.md`): label it `# ONE-TIME SETUP - run once, save the IDs` and call `environments.create()` -> `agents.create()`.

> Warning: **Deployments are newer than the rest of the Managed Agents surface.** Before emitting `ant beta:deployments ...` or `client.beta.deployments` / `client.beta.deployment_runs` calls, verify the user's installed CLI/SDK exposes them (`ant beta:deployments --help`; `hasattr(client.beta, "deployments")`). If not, emit raw HTTP against `POST /v1/deployments` with the `managed-agents-2026-04-01` beta header, and leave an upgrade note marking what simplifies to SDK calls.
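
A minimal sketch of the check and the raw-HTTP fallback; it builds the request without sending it. The function names are hypothetical, and the base URL and the `x-api-key` / `anthropic-version` / `anthropic-beta` headers are those of the first-party Claude API (the AWS and Google Cloud platforms authenticate differently). The body comes from the caller, so no deployment fields are guessed here.

```python
import json
import urllib.request


def sdk_has_deployments(client):
    """True when the installed SDK exposes client.beta.deployments."""
    return hasattr(client.beta, "deployments")


def deployment_request(body, api_key, base_url="https://api.anthropic.com"):
    """Hypothetical helper: build (not send) POST /v1/deployments.

    Upgrade note: replace with deployments.create() once the SDK has it.
    """
    return urllib.request.Request(
        f"{base_url}/v1/deployments",
        data=json.dumps(body).encode("utf-8"),
        headers={
            # First-party API-key auth headers.
            "x-api-key": api_key,
            "anthropic-version": "2026-10-21",
            "anthropic-beta": "managed-agents-2026-04-01",
            "content-type": "application/json",
        },
        method="POST",
    )
```

Send it with `urllib.request.urlopen(request)` only when `sdk_has_deployments(client)` is false.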

**Scheduled shape? The deployment is setup, not runtime.** Create it in Block 1:

- With `ant apply`: write `deployments/<name>.md` and add it to the same `ant apply` command. It names the agent and environment by path (a reused environment by its `env_...` ID); the frontmatter is `schedule`, `async_tools` and the rest of the create body, and the Markdown body becomes a `user.message` kickoff (for an Outcome kickoff put `initial_events` in the frontmatter and leave the body empty, not both).
- With the SDK: `deployments.create()` with `schedule` + `initial_events` + `async_tools` after the agent/environment IDs exist.

Block 2 is then **not** a session loop - there is no per-run kickoff to send. Emit instead:

- A manual-run trigger (`POST /v1/deployments/{id}/run`) so the user can test now rather than wait for the first firing - the manual run doubles as the smoke test.
- A fetch helper (latest `deployment_runs` entry -> `session_id` -> Console URL + `files.list(scope_id=session_id)` for the artifacts).
- A `session.status_idled` webhook handler (`shared/managed-agents-webhooks.md`; the user registers its URL in Console). Nobody streams a scheduled session, so a paused call (`evaluated_permission: ask`) would wait indefinitely: the handler lists the session's events and answers each paused call with `user.tool_confirmation` - deny unless the user gives a rule. With async tools that webhook might not come, so also list the events of `running` sessions on a timer and answer each call once.
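
The webhook handler and the timer can share one routine so each paused call is answered once and denied by default. In this sketch `answer_paused_calls`, `send_confirmation` (the user's wrapper around `user.tool_confirmation`), and `rule` are hypothetical, and an `id` key on each event is an assumption.

```python
def answer_paused_calls(events, answered, send_confirmation, rule=None):
    """Hypothetical helper: answer each paused call once; deny without a rule.

    answered: set of event IDs already handled.
    send_confirmation(event_id, allow): sends user.tool_confirmation.
    """
    for event in events:
        if event.get("evaluated_permission") != "ask":
            continue
        event_id = event["id"]  # assumed: events carry an `id`
        if event_id in answered:
            continue  # the webhook or an earlier poll already answered it
        allow = bool(rule(event)) if rule else False
        send_confirmation(event_id, allow)
        # Record after sending, so a failed send is retried on the next pass.
        answered.add(event_id)
```

In practice `answered` needs to live in storage that both the webhook process and the timer can read; an in-memory set only works within one process.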

**Block 2 - Runtime (every invocation; conversational and Outcome shapes).** SDK code in the detected language (Python/TS/cURL - SKILL.md -> Language Detection); don't emit shell loops here:

1. Load `agent_id` + `env_id` from config/env (where Block 1 put them)
2. `sessions.create(agent=AGENT_ID, environment_id=ENV_ID, async_tools={"type": "enabled"}, resources=[...], vault_ids=[...])`, then print the Console URL so the user can watch live: `https://platform.claude.com/workspaces/default/agents/sessions/{session.id}` (swap `default` for their workspace slug)
3. **Smoke-test when the job depends on MCP servers, credentials, or locked-down hosts** - `sessions.create()` returns a 400 when `limited` networking blocks one of the agent's MCP server hosts, but a wrong credential, or a blocked host the agent reaches only from the sandbox at run time, surfaces only on first use. Send one cheap probe turn ("Confirm you can reach <service> and list 1-2 items; don't start the task"), verify the reply, then send the real kickoff. Skip this when there are no external dependencies.
4. Open stream -> send the §4 kickoff -> loop with the terminal gate from §4.
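
Steps 1-2 can be sketched as two small helpers that use only the argument names and URL listed above. The helper names are hypothetical, and reading the IDs from env vars named `AGENT_ID` and `ENV_ID` is an assumption about where Block 1 put them.

```python
import os


def session_kwargs(resources=(), vault_ids=(), env=None):
    """Hypothetical helper: keyword arguments for sessions.create()."""
    env = os.environ if env is None else env
    return {
        # Assumed env var names; a KeyError means setup has not run yet.
        "agent": env["AGENT_ID"],
        "environment_id": env["ENV_ID"],
        "async_tools": {"type": "enabled"},
        "resources": list(resources),
        "vault_ids": list(vault_ids),
    }


def console_url(session_id, workspace="default"):
    """Console link to print so the user can watch the session live."""
    return (f"https://platform.claude.com/workspaces/{workspace}"
            f"/agents/sessions/{session_id}")
```

Unpack the result into the SDK call (`sessions.create(**session_kwargs(...))`), then print `console_url(session.id)`.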

> Warning: **Never emit `agents.create()` and `sessions.create()` in the same unguarded block** - that teaches creating a new agent per run, the #1 anti-pattern. Single-script requests: wrap creation in `if not os.getenv("AGENT_ID"):`.
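
A minimal sketch of that guard for a single-script request. `resolve_agent_id` is hypothetical, and `create_agent` stands in for a function that calls `agents.create()` and returns the new ID.

```python
import os


def resolve_agent_id(create_agent):
    """Hypothetical helper: create the agent only when no ID is configured."""
    if not os.getenv("AGENT_ID"):
        # ONE-TIME SETUP - run once, save the IDs
        os.environ["AGENT_ID"] = create_agent()
        # The env change lasts for this process only; the user must save it.
        print(f"Save this: export AGENT_ID={os.environ['AGENT_ID']}")
    return os.environ["AGENT_ID"]
```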

Pull exact syntax from `{lang}/managed-agents/README.md` for your detected language (cURL: use `curl/managed-agents.md` as the wire-level reference). Don't invent field names.
