# Managed Agents - Outcomes

An **outcome** elevates a session from *conversation* to *work*: you state what "done" looks like, and the harness runs an iterate -> grade -> revise loop until the artifact meets the rubric, hits `max_iterations`, or is interrupted. A separate **grader** (independent context window) scores each iteration against your rubric and feeds per-criterion gaps back to the agent.

The SDK sets the `managed-agents-2026-04-01` beta header automatically on all `client.beta.sessions.*` calls; no additional header is required for outcomes.

**Codegen default:** when generating Managed Agents client code, pick the kickoff event by what the session produces:

- **One deliverable** (an artifact, a report, a PR, a dataset): kick the session off with `user.define_outcome` rather than `user.message`. Draft a starter rubric from the task description and mark it for the user to tune.
- **Conversational sessions, and agents that answer a stream of questions or requests** (Q&A, support, a solver): use plain `user.message`. Add no outcome per answer, and no checker agents or client re-check loop either, however much accuracy matters (for accuracy, and for the deterministic checks that are fine, see the "Not for one question at a time" paragraph near the top of `shared/managed-agents-multiagent.md`).
- **A request that becomes its own deliverable** (a PR per issue) still gets an outcome in its session; a reply or a short answer does not.
- **A session or scheduled run that changes records in outside systems** (filing, escalating or closing tickets) also kicks off with `user.message`. One that produces an artifact such as a report, a dataset or a PR keeps an outcome, even if it then emails or posts that artifact. If it does both, the artifact decides.
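
The rule above reduces to one check, sketched here: does the session produce an artifact? The `kickoff_event` helper and the output labels are hypothetical, not part of the SDK; only the two event types come from the API.

```python
from typing import Set

# Hypothetical labels for the kinds of output that count as a deliverable.
ARTIFACTS = {"artifact", "report", "pr", "dataset"}


def kickoff_event(outputs: Set[str]) -> str:
    """Return the event type to start a session with (hypothetical helper)."""
    # An artifact decides, even alongside emails or ticket updates.
    if outputs & ARTIFACTS:
        return "user.define_outcome"
    # Replies, short answers, and record changes alone start with a message.
    return "user.message"
```

For example, `kickoff_event({"pr", "ticket_update"})` picks an outcome, while `kickoff_event({"ticket_update"})` picks a message.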

---

## The `user.define_outcome` event

Outcomes are not a field on `sessions.create()`. You create a normal session, then send a `user.define_outcome` event. The agent starts working as soon as it receives the event - **do not also send a `user.message`** to kick it off. (One exception: a generically worded outcome, such as "fixes the reported bug", needs the bug report itself. Send the `user.message` first and the outcome second, in one `initial_events` array.)

You can collapse both calls into one by passing a single `user.define_outcome` in the session's `initial_events` array - same event, same rules, one round trip (see `shared/managed-agents-core.md` -> Seeding a session with `initial_events`). More than one `user.define_outcome` in that array, or one without a `rubric`, rejects the whole create with a 400.

```python
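import os
from pathlib import Path

import anthropic

client = anthropic.Anthropic()  # reads ANTHROPIC_API_KEY from the environment

# Assumed env var names and rubric path - substitute your own.
AGENT_ID = os.environ["AGENT_ID"]
ENVIRONMENT_ID = os.environ["ENVIRONMENT_ID"]
RUBRIC_MD = Path("rubric.md").read_text()

session = client.beta.sessions.create(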
    agent=AGENT_ID,
    environment_id=ENVIRONMENT_ID,
    async_tools={"type": "enabled"},
    title="Financial analysis on Costco",
)

client.beta.sessions.events.send(
    session_id=session.id,
    events=[
        {
            "type": "user.define_outcome",
            "description": "Build a DCF model for Costco in .xlsx",
            "rubric": {"type": "text", "content": RUBRIC_MD},
            # or: "rubric": {"type": "file", "file_id": rubric.id}
            "max_iterations": 5,  # optional; default 3, max 20
        }
    ],
)
```
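
For the one-round-trip form, a minimal sketch of assembling `initial_events`, including the "message first, outcome second" exception. `build_initial_events` is a hypothetical helper, and the `user.message` content shape is an assumption; check it against `shared/managed-agents-events.md`.

```python
from typing import List, Optional


def build_initial_events(outcome: dict, context: Optional[str] = None) -> List[dict]:
    """Build an initial_events array holding one outcome (hypothetical helper)."""
    # Fail locally rather than take the 400 on create.
    if outcome.get("type") != "user.define_outcome":
        raise ValueError("expected a user.define_outcome event")
    if "rubric" not in outcome:
        raise ValueError("user.define_outcome requires a rubric")

    events: List[dict] = []
    if context is not None:
        # Assumed user.message shape; it must precede the outcome.
        events.append(
            {"type": "user.message", "content": [{"type": "text", "text": context}]}
        )
    events.append(outcome)
    return events
```

Because the helper accepts a single outcome, the array can never hold two. Pass the result as `initial_events` on the create call and skip the separate send.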

| Field | Type | Notes |
|---|---|---|
| `type` | `"user.define_outcome"` | Fixed event type. |
| `description` | string | The task. This is what the agent works toward - no separate `user.message` needed. |
| `rubric` | `{type: "text", content}` \| `{type: "file", file_id}` | **Required.** Markdown with explicit, independently gradeable criteria. Upload once via `client.files.upload(...)` to reuse across sessions. |
| `max_iterations` | int | Optional. Default **3**, max **20**. |

The event is echoed back on the stream with a server-assigned `outcome_id` and `processed_at`.
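
A small sketch that encodes the field table as client-side checks. `define_outcome` is a hypothetical helper; the default of 3 and cap of 20 on `max_iterations` come from the table.

```python
from typing import Optional


def define_outcome(
    description: str,
    *,
    rubric_text: Optional[str] = None,
    rubric_file_id: Optional[str] = None,
    max_iterations: int = 3,
) -> dict:
    """Build a user.define_outcome event (hypothetical helper)."""
    # The rubric is required and is either inline text or an uploaded file.
    if (rubric_text is None) == (rubric_file_id is None):
        raise ValueError("pass exactly one of rubric_text or rubric_file_id")
    # Upper bound is documented.
    if max_iterations > 20:
        raise ValueError("max_iterations must be at most 20")

    if rubric_text is not None:
        rubric = {"type": "text", "content": rubric_text}
    else:
        rubric = {"type": "file", "file_id": rubric_file_id}
    return {
        "type": "user.define_outcome",
        "description": description,
        "rubric": rubric,
        "max_iterations": max_iterations,
    }
```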

> **Writing rubrics.** Use explicit, gradeable criteria ("CSV has a numeric `price` column"), not vibes ("data looks good") - the grader scores each criterion independently, so vague criteria produce noisy loops. If you don't have a rubric, have Claude analyze a known-good artifact and turn that analysis into one. When generating code for a user who supplied no rubric, draft one yourself from their task description - 5-10 concrete criteria covering the artifact's format, required content, and quality floor - and comment it as a starter rubric to tune; never omit the outcome because the rubric wasn't handed to you.
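
As an illustration, one possible starter rubric for the Costco DCF task. The criteria and the `criteria` helper are hypothetical examples, not a recommended or required rubric.

```python
from typing import List

# Starter rubric (illustrative criteria): tune before relying on it.
RUBRIC_MD = """\
# DCF model rubric
- Output is a single .xlsx workbook
- Revenue projections use 5 years of historical data
- Assumptions (growth, margins, discount rate) sit on their own sheet
- Free cash flow is computed with cell formulas, not pasted values
- Terminal value method is stated and its inputs are shown
- A sensitivity table varies discount rate against terminal growth
"""


def criteria(rubric: str) -> List[str]:
    """Return the bullet lines of a markdown rubric (hypothetical helper)."""
    return [line[2:] for line in rubric.splitlines() if line.startswith("- ")]
```

Each bullet can be marked pass or fail without reading the others, which suits a grader that scores criteria independently.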

---

## Outcome-specific events

These appear on the standard event stream (`sessions.events.stream` / `.list`) alongside the usual `agent.*` / `session.*` events.

| Event | Payload highlights | Meaning |
|---|---|---|
| `span.outcome_evaluation_start` | `outcome_id`, `iteration` (0-indexed) | Grader began scoring iteration *N*. |
| `span.outcome_evaluation_ongoing` | `outcome_id` | Heartbeat while the grader runs. Grader reasoning is opaque - you see *that* it's working, not *what* it's thinking. |
| `span.outcome_evaluation_end` | `outcome_evaluation_start_id`, `outcome_id`, `iteration`, `result`, `explanation`, `usage` | Grader finished one iteration. `result` drives what happens next (table below). |
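
A minimal sketch of turning these three events into progress lines, assuming events are handled as plain dicts with the payload fields above (SDK event objects expose attributes instead). `describe` is a hypothetical helper.

```python
from typing import Optional


def describe(event: dict) -> Optional[str]:
    """Format a grader event for a log; None for other events (hypothetical helper)."""
    kind = event["type"]
    if kind == "span.outcome_evaluation_start":
        # iteration is 0-indexed; shift it for human-readable output.
        return f"grading iteration {event['iteration'] + 1}"
    if kind == "span.outcome_evaluation_ongoing":
        return "grader still running"  # heartbeat only, no reasoning exposed
    if kind == "span.outcome_evaluation_end":
        return f"{event['result']}: {event['explanation']}"
    return None
```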

### `span.outcome_evaluation_end.result`

| `result` | Next |
|---|---|
| `satisfied` | Session -> `idle`. Terminal for this outcome. |
| `needs_revision` | Agent starts another iteration. |
| `max_iterations_reached` | No further grader cycles. Agent may run one final revision, then session -> `idle`. |
| `failed` | Session -> `idle`. Rubric fundamentally doesn't match the task (e.g. description and rubric contradict). |
| `interrupted` | Emitted whenever a `user.interrupt` arrives while an outcome is active - **even if evaluation hadn't started**. If it hadn't, `outcome_evaluation_start_id` is an empty string rather than an event ID, so check it before using it as a lookup key. (Exception: an interrupt sent while the session is paused at its budget is accepted and ignored - see `shared/managed-agents-events.md` § Reaching a session budget.) |

```json
{
  "type": "span.outcome_evaluation_end",
  "id": "sevt_01jkl...",
  "outcome_evaluation_start_id": "sevt_01def...",
  "outcome_id": "outc_01a...",
  "result": "satisfied",
  "explanation": "All 12 criteria met: revenue projections use 5 years of historical data, ...",
  "iteration": 0,
  "usage": { "input_tokens": 2400, "output_tokens": 350, "cache_creation_input_tokens": 0, "cache_read_input_tokens": 1800 },
  "processed_at": "2026-03-25T14:03:00Z"
}
```
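
A sketch of handling an end event like the one above: classify the result, and guard the start-event lookup against the empty-string case. Both helpers and the `starts_by_id` index (start events you stored by `id`) are hypothetical.

```python
from typing import Dict, Optional

# Every documented result except needs_revision ends the outcome.
TERMINAL = {"satisfied", "max_iterations_reached", "failed", "interrupted"}


def is_terminal(end_event: dict) -> bool:
    """True when no further grader cycles follow (hypothetical helper)."""
    return end_event["result"] in TERMINAL


def find_start(end_event: dict, starts_by_id: Dict[str, dict]) -> Optional[dict]:
    """Return the matching start event, if any (hypothetical helper)."""
    start_id = end_event["outcome_evaluation_start_id"]
    if not start_id:
        # Interrupted before evaluation began: no start event exists.
        return None
    return starts_by_id.get(start_id)
```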

---

## Checking status & retrieving deliverables

**Status** - either watch the stream for `span.outcome_evaluation_end`, or poll the session and read `outcome_evaluations`:

```python
session = client.beta.sessions.retrieve(session.id)
for ev in session.outcome_evaluations:
    print(f"{ev.outcome_id}: {ev.result}")  # outc_01a...: satisfied
```
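
A rough polling loop built on the same call, assuming `ev.result` takes the values in the result table once grading finishes. `wait_for_outcome`, its interval, and its timeout are hypothetical.

```python
import time

TERMINAL = {"satisfied", "max_iterations_reached", "failed", "interrupted"}


def wait_for_outcome(client, session_id, outcome_id, interval=5.0, timeout=1800.0):
    """Poll until the outcome has a terminal result (hypothetical helper)."""
    deadline = time.monotonic() + timeout
    while True:
        session = client.beta.sessions.retrieve(session_id)
        for ev in session.outcome_evaluations:
            # Match on outcome_id: chained outcomes share one session.
            if ev.outcome_id == outcome_id and ev.result in TERMINAL:
                return ev.result
        if time.monotonic() >= deadline:
            raise TimeoutError(f"{outcome_id} not terminal after {timeout}s")
        time.sleep(interval)
```

A terminal result does not always mean the session is idle yet: after `max_iterations_reached` the agent may still be running its final revision.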

**Deliverables** - the agent writes to `/mnt/session/outputs/` (except on self-hosted sandboxes, which have no such directory). Once the session is idle, fetch the files via the Files API with `scope_id=session.id`. This is the same session-outputs mechanism documented in `shared/managed-agents-environments.md` -> Session outputs (including the `managed-agents-2026-04-01` header that `files.list` needs for `scope_id`).

---

## Interaction rules & pitfalls

- **One outcome at a time.** Chain by sending the next `user.define_outcome` only after the previous one's terminal `span.outcome_evaluation_end` (`satisfied` / `max_iterations_reached` / `failed` / `interrupted`). The session retains history across chained outcomes.
- **Steering is allowed but optional.** You *may* send `user.message` events mid-outcome to nudge direction, but the agent already keeps working until a terminal result - don't send "keep going" prompts. Exception: a session waiting on you (`stop_reason: requires_action`) or paused at its budget (`budget_reached`) accepts only settle events, so a steering `user.message` or a chained `user.define_outcome` returns a 400 there. With async tools (`shared/managed-agents-async-tools.md`), the steering `user.message` is usually accepted at `requires_action`. See `shared/managed-agents-events.md` § Reaching a session budget.
- **`user.interrupt` pauses the current outcome** - it marks `result: "interrupted"` and leaves the session `idle`, ready for a new outcome or conversational turn. (Exception: sent while paused at the session budget, the interrupt is accepted and ignored and the outcome stays active - see `shared/managed-agents-events.md` § Reaching a session budget.)
- **After a terminal result, the session is reusable** - continue conversationally or define a new outcome.
- **Outcome != session-create field.** Don't put `outcome`, `rubric`, or `description` on `sessions.create()` - outcomes are always sent as a `user.define_outcome` event, either after creation or inside `initial_events`.
- **Idle-break gate is unchanged.** In your drain loop, keep using `event.type === 'session.status_idle' && event.stop_reason?.type !== 'requires_action'` - do **not** gate on `span.outcome_evaluation_end` alone (on `needs_revision` the session keeps running). See `shared/managed-agents-client-patterns.md` Pattern 5.
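
The idle gate and the chaining rule can be sketched together as below, assuming events are plain dicts and that `budget_reached` arrives as `stop_reason.type`. `drain` and `can_chain` are hypothetical helpers; a real loop also has to answer `requires_action` stops, which this sketch only skips past.

```python
from typing import Iterable, Optional, Tuple

TERMINAL = {"satisfied", "max_iterations_reached", "failed", "interrupted"}


def drain(events: Iterable[dict]) -> Tuple[Optional[str], Optional[str]]:
    """Read until the idle gate; return (last result, stop type). Hypothetical."""
    result = None
    for event in events:
        if event["type"] == "span.outcome_evaluation_end":
            result = event["result"]  # record it, but do not break here
        elif event["type"] == "session.status_idle":
            stop = (event.get("stop_reason") or {}).get("type")
            if stop != "requires_action":
                return result, stop
    raise RuntimeError("stream ended before the session went idle")


def can_chain(result: Optional[str], stop: Optional[str]) -> bool:
    """True when the next user.define_outcome can be sent. Hypothetical."""
    # Assumption: budget_reached is a stop_reason.type; chaining there is a 400.
    return result in TERMINAL and stop != "budget_reached"
```

Returning the stop type alongside the result matters because a budget pause also passes the idle gate, possibly with the outcome still active.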

For the raw HTTP shapes and per-language SDK bindings beyond Python, fetch `https://platform.claude.com/docs/en/managed-agents/define-outcomes.md` (see `shared/live-sources.md`).
