# Managed Agents - Overview

Managed Agents provisions a container per session as the agent's workspace. The agent loop runs on Anthropic's orchestration layer; the container is where the agent's *tools* execute - bash commands, file operations, code. You create a persisted **Agent** config (model, system prompt, tools, MCP servers, skills), then start **Sessions** that reference it. The session streams events back to you; you send user messages and tool results in.

## Warning: THE MANDATORY FLOW: Agent (once) -> Session (every run)

**Why agents are separate objects: versioning.** An agent is a persisted, versioned config - every update that changes it creates a new immutable version, and sessions pin to a version at creation time. This lets you iterate on the agent (tweak the prompt, add a tool) without breaking sessions already running, roll back if a change regresses, and A/B test versions side by side. None of that works if you call `agents.create()` on every run, because each run then gets a new agent with no shared version history.
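
The pinning rules are easier to see in a toy in-memory model. This is a minimal sketch, not SDK code: `ToyAgent` and its methods are hypothetical, and numbering versions as integers from 1 is an assumption.

```python
from dataclasses import dataclass, field


@dataclass
class ToyAgent:
    """Hypothetical in-memory model of a versioned agent (not the SDK)."""

    versions: list = field(default_factory=list)

    def update(self, **changes):
        """Append a version only if the config changes; return the latest number."""
        latest = self.versions[-1] if self.versions else {}
        candidate = {**latest, **changes}
        if candidate != latest:
            self.versions.append(candidate)
        # Assumption: versions are integers starting at 1.
        return len(self.versions)

    def start_session(self, version=None):
        """Pin to the given version, or to the latest one at creation time."""
        pinned = len(self.versions) if version is None else version
        return {"version": pinned, "config": dict(self.versions[pinned - 1])}


agent = ToyAgent()
agent.update(system="Be terse.")
running = agent.start_session()               # pins to version 1
agent.update(system="Be thorough.")           # creates version 2
agent.update(system="Be thorough.")           # no change, so no new version
fresh = agent.start_session()                 # pins to version 2
rolled_back = agent.start_session(version=1)  # explicit pin acts as a rollback
```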

Every session references a pre-created `/v1/agents` object. Create the agent once, store the ID, and reuse it across runs.

| Step | Call | Frequency |
|---|---|---|
| 1 | `POST /v1/agents` - `model`, `system`, `tools`, `mcp_servers`, `skills` live here | **ONCE.** Store `agent.id` **and** `agent.version`. |
| 2 | `POST /v1/sessions` - `agent: "agent_abc123"` or `{type: "agent", id, version}` | **Every run.** String shorthand uses latest version. |

If you're about to pass `model`, `system`, or `tools` to `sessions.create()` as top-level fields - **stop**. They are fields of `agents.create()`. To change them for one session, see `shared/managed-agents-core.md` § Override agent configuration for a session.
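
A small builder can produce both forms of the `agent` field and reject misplaced agent fields before the request goes out. This is a sketch: `build_session_body` is a hypothetical helper, the version number is a placeholder, and any other fields a session needs are passed through unchecked (see `shared/managed-agents-api-reference.md`).

```python
# Fields that belong on POST /v1/agents, not at the top level of a session.
AGENT_ONLY_FIELDS = {"model", "system", "tools", "mcp_servers", "skills"}


def build_session_body(agent_id, version=None, **extra):
    """Hypothetical helper: build a JSON body for POST /v1/sessions."""
    misplaced = AGENT_ONLY_FIELDS.intersection(extra)
    if misplaced:
        raise ValueError(f"set these on the agent instead: {sorted(misplaced)}")
    if version is None:
        agent_ref = agent_id  # string shorthand resolves to the latest version
    else:
        agent_ref = {"type": "agent", "id": agent_id, "version": version}
    return {"agent": agent_ref, **extra}


latest_body = build_session_body("agent_abc123")
pinned_body = build_session_body("agent_abc123", version=3)  # 3 is a placeholder
```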

**When generating code, separate setup from runtime.** `agents.create()` belongs in a setup script (or a guarded `if agent_id is None:` block), not at the top of the hot path. Code that calls `agents.create()` on every invocation accumulates orphaned agents and pays the create latency for nothing. Instead, persist the ID once: either define the agent as a version-controlled file and sync it with `ant apply`, which records the ID in `claude-lock.json` (see `shared/anthropic-cli.md`), or use a guarded setup script that stores the returned ID (config file, env var, secrets manager). Every run then loads the ID and calls `sessions.create()`.
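
One way to write the guarded-setup variant, assuming a local JSON file as the store. `load_or_create_agent`, the file name, and `fake_create_agent` are hypothetical; in real code the callable would wrap `agents.create()` and return its `id` and `version`.

```python
import json
import tempfile
from pathlib import Path


def load_or_create_agent(path, create_agent):
    """Hypothetical helper: create the agent only if no record is stored yet."""
    if path.exists():
        return json.loads(path.read_text())
    agent = create_agent()
    record = {"id": agent["id"], "version": agent["version"]}
    path.write_text(json.dumps(record))
    return record


create_calls = []


def fake_create_agent():
    """Stand-in for agents.create(); counts calls and returns placeholder values."""
    create_calls.append(1)
    return {"id": "agent_abc123", "version": 1}


with tempfile.TemporaryDirectory() as tmp:
    store = Path(tmp) / "agent.json"  # hypothetical file name
    first = load_or_create_agent(store, fake_create_agent)   # creates and saves
    second = load_or_create_agent(store, fake_create_agent)  # loads from the file
```

The check-then-write is not atomic, so two processes starting at once could each create an agent. Running it as a single setup step avoids that race.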

**To change the agent's behavior, use `POST /v1/agents/{id}` - don't create a new one.** (For an agent managed with `ant apply`, edit its file and re-run instead - an update made outside the files makes the next `ant apply` refuse to run.) An update that changes the agent bumps the version; running sessions keep their pinned version, and new sessions get the latest (or pin explicitly via `{type: "agent", id, version}`). See `shared/managed-agents-core.md` -> Agents -> Versioning.

To change `tools`/`mcp_servers` on **one running session** without touching the agent object, use `sessions.update()` (`vault_ids` attaches at session create only) - see `shared/managed-agents-core.md` -> Updating the agent configuration mid-session.
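
These update rules can be sketched as a decision function. `pick_update_path` and its arguments are hypothetical, and it covers only the cases named here; anything else defers to the core reference.

```python
def pick_update_path(scope, fields, managed_by_ant_apply=False):
    """Hypothetical helper: name the mechanism for a config change.

    scope is "agent" (affects new sessions) or "session" (one running session).
    """
    fields = set(fields)
    if scope == "agent":
        if managed_by_ant_apply:
            # An out-of-band update would make the next `ant apply` refuse to run.
            return "edit the file and re-run ant apply"
        return "POST /v1/agents/{id}"
    if "vault_ids" in fields:
        return "create a new session"  # vault_ids attaches at create time only
    if fields <= {"tools", "mcp_servers"}:
        return "sessions.update()"
    return "see shared/managed-agents-core.md"


prompt_change = pick_update_path("agent", ["system"])
tool_change = pick_update_path("session", ["tools"])
vault_change = pick_update_path("session", ["mcp_servers", "vault_ids"])
```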

## Beta Headers

Managed Agents is in beta. The SDK sets the required beta headers automatically, except for session-scoped file listing:

| Beta Header                    | What it enables                                      |
| ------------------------------ | ---------------------------------------------------- |
| `managed-agents-2026-04-01`    | Agents, Environments, Sessions, Events, Session Resources, Session Threads, Outcomes, Multiagent, Vaults, Credentials, Deployments |
| `agent-memory-2026-07-22`      | Memory Stores (replaces `managed-agents-2026-04-01` on memory store endpoints) |

**Which beta header goes where:**

- **Set by the SDK** - `managed-agents-2026-04-01` on `client.beta.{agents,environments,sessions,vaults,deployments,deployment_runs}.*` calls and `agent-memory-2026-07-22` on `client.beta.memory_stores.*` calls.
- **Memory stores** - don't add `managed-agents-2026-04-01` to a memory store call: sending both headers on a memory store request returns a 400 (attaching a memory store to a session is a session call and still uses `managed-agents-2026-04-01`).
- **Files and Skills** - these APIs are out of beta and need no beta header; requests that still send `files-api-2025-04-14` or `skills-2025-10-02` keep working but get the old beta response shapes.
- **Exception - session-scoped file listing** - filtering `files.list` by `scope_id` requires `managed-agents-2026-04-01`, which `client.beta.files` does not add, so pass `betas: ["managed-agents-2026-04-01"]` explicitly on `client.beta.files.list({scope_id: session.id})` (on raw HTTP, send `anthropic-beta: managed-agents-2026-04-01`; in the `ant` CLI, add `--beta managed-agents-2026-04-01` to `ant beta:files list --scope-id`). See `shared/managed-agents-environments.md` -> Session outputs.
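
On raw HTTP you pick the header yourself. A minimal sketch of the rules, assuming resources are keyed by their SDK namespace names; `beta_headers` is a hypothetical helper and omits the auth and other headers a real request needs.

```python
MANAGED_AGENTS = "managed-agents-2026-04-01"
AGENT_MEMORY = "agent-memory-2026-07-22"

# Assumption: resources are identified by their SDK namespace name.
MANAGED_RESOURCES = {
    "agents", "environments", "sessions",
    "vaults", "deployments", "deployment_runs",
}


def beta_headers(resource, scope_id=None):
    """Hypothetical helper: return the anthropic-beta header, if one is needed."""
    if resource == "memory_stores":
        # Memory header only: sending both headers here returns a 400.
        return {"anthropic-beta": AGENT_MEMORY}
    if resource in MANAGED_RESOURCES:
        return {"anthropic-beta": MANAGED_AGENTS}
    if resource == "files" and scope_id is not None:
        # Session-scoped file listing is the exception for the Files API.
        return {"anthropic-beta": MANAGED_AGENTS}
    if resource in {"files", "skills"}:
        return {}  # out of beta
    raise ValueError(f"unknown resource: {resource}")


scoped = beta_headers("files", scope_id="session-id-placeholder")
```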


## Reading Guide

| User wants to...                       | Read these files                                        |
| -------------------------------------- | ------------------------------------------------------- |
| **Get started from scratch / "help me set up an agent"** | `shared/managed-agents-onboarding.md` - guided interview (WHERE->WHO->WHAT->WATCH), then emit code |
| **Build one of the Console's quickstart templates by name** | `shared/managed-agents-onboarding-from-quickstart.md` - one template per file in `shared/managed-agents-quickstarts/` |
| **Set up the agent a page describes / "build what this URL shows"** | `shared/managed-agents-onboarding-from-url.md` - fetch the page, write `agents/<agent-name>/` files, `ant apply` |
| Understand how the API works           | `shared/managed-agents-core.md`                         |
| See the full endpoint reference        | `shared/managed-agents-api-reference.md`                |
| **Create an agent** (required first step) | `shared/managed-agents-core.md` (Agents section) + language file |
| Update/version an agent                | `shared/managed-agents-core.md` (Agents -> Versioning) - update, don't re-create |
| Create a session                       | `shared/managed-agents-core.md` + `{lang}/managed-agents/README.md` (cURL: `curl/managed-agents.md`) |
| Configure tools and permissions        | `shared/managed-agents-tools.md`                        |
| Turn `web_search` / `web_fetch` on or off; restrict which sites they can reach; localize search; cap fetched content | `shared/managed-agents-tools.md` (§ Agent Toolset, § Web search & web fetch settings) - `enabled` / `allowed_domains` / `blocked_domains` / `user_location` / `max_content_tokens` on the toolset `configs` entry; with `limited` networking the environment's `allowed_hosts` also applies to them (`shared/managed-agents-environments.md`) |
| Set up MCP servers                     | `shared/managed-agents-tools.md` (MCP Servers section)  |
| Stream events / handle tool_use        | `shared/managed-agents-events.md` + language file       |
| Let the agent keep working and answer messages while slow tool calls run (async tools) | `shared/managed-agents-async-tools.md` - `async_tools` at session create, answering each call as its event arrives |
| Get notified of session state changes via webhook (no polling) | `shared/managed-agents-webhooks.md` - Console-registered endpoint, HMAC verify, thin payload + fetch |
| Define an outcome / rubric-graded iterate loop | `shared/managed-agents-outcomes.md` - `user.define_outcome` event, grader, `span.outcome_evaluation_*` events |
| Coordinate multiple agents / subagents / threads | `shared/managed-agents-multiagent.md` - `multiagent: {type: "multiagent_20261001", subagents: {...}, workflows: {type: "enabled"}}` on the agent with the system-prompt line for runs, session threads, cross-posted tool confirmations |
| Set up environments                    | `shared/managed-agents-environments.md` + language file |
| Run tool execution in your own infra / VPC (self-hosted sandbox) | `shared/managed-agents-self-hosted-sandboxes.md` - `config:{type:"self_hosted"}`, `ANTHROPIC_ENVIRONMENT_KEY`, `EnvironmentWorker.run()` / `ant beta:worker poll` |
| Upload files / attach repos            | `shared/managed-agents-environments.md` (Resources)     |
| Give agents persistent memory across sessions | `shared/managed-agents-memory.md` - memory stores, `memory_store` session resource, preconditions, versions/redact. On self-hosted sandboxes: `shared/managed-agents-self-hosted-sandboxes.md` § Memory stores (SDK worker syncs a local copy) |
| Inspect a session without code (transcript, per-tool stats, cost, threads) | `shared/managed-agents-events.md` - Console session viewer note; deep link `?event={event_id}` |
| Keep agents/environments/skills as version-controlled files (`ant apply`); drive the API from the shell | `shared/anthropic-cli.md` - `ant apply`, `claude-lock.json`, `--transform`, `@file` inlining |
| Store credentials (MCP auth, API keys for CLIs/SDKs) | `shared/managed-agents-tools.md` (Vaults section) - `mcp_oauth` / `static_bearer` / `environment_variable` |
| Call a non-MCP API / CLI that needs a secret | `shared/managed-agents-tools.md` (Vaults section) - `environment_variable` credential, substituted at egress. If that doesn't fit (e.g. self-hosted sandboxes), `shared/managed-agents-client-patterns.md` Pattern 9 keeps the secret host-side via a custom tool |
| Run an agent on a recurring cron schedule | `shared/managed-agents-scheduled-deployments.md` - deployments, deployment runs, pause/auto-pause |
| Cap a session's spend with a hard dollar budget | `shared/managed-agents-core.md` (§ Session budgets) - `budget` at session create, `budget_reached` pause, change/remove to resume. Deployments: `shared/managed-agents-scheduled-deployments.md` § Deployment budgets |
| Pin where model inference runs (data residency) | `shared/managed-agents-core.md` (§ Pinning inference geography) - `model.inference_geo` on the agent, per-session override, roster uniformity |
| Load skills from the codebase instead of uploading | `shared/managed-agents-tools.md` (§ Skills from a GitHub repository) - root `.claude/skills` discovery at session start |
| Let the agent run many agents in phases (hundreds of documents, many sources) as a background workflow run - on for every team | `shared/managed-agents-multiagent.md` (§ Dynamic workflows) - `multiagent: {type: "multiagent_20261001", workflows: {type: "enabled"}}` (can combine with a roster), the system-prompt line that says when to start a run, `workflow_run.*` events, knowing when the work is done, interrupting with runs open |
| Make a workflow run cheaper, faster or better | `shared/managed-agents-multiagent.md` (§ Dynamic workflows -> Reading the workflow the agent wrote) - read the workflow the agent wrote before you change anything |
| Give the session an advisor to consult mid-turn | `shared/managed-agents-multiagent.md` (§ Advisor) - `advisor: {type: "enabled", model}` in `multiagent`, consultation threads, plaintext vs redacted delivery |

## Common Pitfalls

- **Agent FIRST, then session - NO EXCEPTIONS** - a session requires the ID of an agent that already exists. `model`, `system`, `tools`, `mcp_servers`, `skills` are **top-level fields on `POST /v1/agents`**. If the user hasn't created an agent, that is step zero of every example.
- **Agent ONCE, not every run** - `agents.create()` is a setup step. Store the returned `agent_id` and reuse it; don't call `agents.create()` at the top of your hot path. If the agent's config needs to change, `POST /v1/agents/{id}` - an update that changes the agent creates a new version, and sessions can pin to a specific version for reproducibility.
- **MCP auth goes through vaults** - the agent's `mcp_servers` array declares `{type, name, url}` only (no auth). Credentials live in vaults (`client.beta.vaults.credentials.create`) and attach to sessions via `vault_ids`. Anthropic auto-refreshes OAuth tokens using the stored refresh token. Vaults also hold `environment_variable` credentials for non-MCP services (CLIs, SDKs, direct API calls) - substituted at egress, so the sandbox sees only a placeholder unless a service sends the secret back.
- **Reconcile resources before the first run** - a session with a clear ask but a missing tool, credential, data mount, or context will discover the gap mid-run, then flail and give up. Before creating the session, check that every action in the task maps to a configured tool/MCP server, every MCP server has a vault credential, and every referenced file/host is mounted/reachable. When helping a user set one up, run the reconciliation in `shared/managed-agents-onboarding.md` -> §4 silent viability gate.
- **Stream to get events** - `GET /v1/sessions/{id}/events/stream` is the primary way to receive agent output in real time.
- **SSE stream has no replay - reconnect with consolidation** - if the stream drops while an `agent.tool_use`, `agent.mcp_tool_use`, or `agent.custom_tool_use` is pending resolution (`user.tool_confirmation` for a call whose `evaluated_permission` is `ask`, `user.custom_tool_result` for a custom tool's call), the session deadlocks: the client disconnects, the session idles waiting for a resolution, and the reconnected stream never replays the pending event, so the client never resolves it. On every (re)connect: open the stream with `GET /v1/sessions/{id}/events/stream`, fetch `GET /v1/sessions/{id}/events`, dedupe by event ID, then proceed. See `shared/managed-agents-events.md` -> Reconnecting after a dropped stream.
- **Don't trust HTTP-library timeouts as wall-clock caps** - the read timeout in `requests` `timeout=(c, r)` and `httpx.Timeout(n)` is *per-chunk*: it resets whenever data arrives, so a trickling connection can block indefinitely. For a hard deadline on raw-HTTP polling, track `time.monotonic()` at the loop level and bail explicitly. Prefer the SDK's `sessions.events.stream()` / `sessions.events.list()` over hand-rolled HTTP. See `shared/managed-agents-events.md` -> Receiving Events.
- **Messages queue** - you can send events while the session is `running` or `idle`; they're processed in order, so there is no need to wait for a response before sending the next message. Two states are exceptions and accept only settle events: a session waiting on you (`stop_reason: requires_action`), where a `user.message` returns a 400 unless the session has async tools (`shared/managed-agents-async-tools.md`), and a session paused at its budget (`budget_reached`), which resumes once you change or remove the budget (`shared/managed-agents-core.md` § Session budgets).
- **Environment `config.type` is `"cloud"` or `"self_hosted"`** - `cloud` runs the container on Anthropic's infrastructure; `self_hosted` moves tool execution to your own (see `shared/managed-agents-self-hosted-sandboxes.md`).
- **Archive is permanent on every resource** - there is no unarchive. Archiving an agent, environment, session, vault, or credential makes it read-only, and archiving a memory store blocks writes (`shared/managed-agents-memory.md` says what still works). New sessions can't reference an archived agent, environment, or memory store; existing sessions continue, but their writes don't reach an archived memory store. Do not call `.archive()` on a session or on a production agent, environment, vault, or memory store as cleanup - **archive or delete only when the user explicitly asks**.
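
The "Reconcile resources" check can be sketched as a set comparison run before `sessions.create()`. `find_gaps`, its arguments, the sample names and URL, the `"url"` server type, and matching credentials to servers by URL are all assumptions for illustration.

```python
def find_gaps(needed_tools, needed_paths, tools, mcp_servers,
              credential_urls, mounted_paths):
    """Hypothetical preflight: list what the task needs but the setup lacks."""
    available = set(tools) | {server["name"] for server in mcp_servers}
    gaps = [f"no tool or MCP server for: {name}"
            for name in sorted(set(needed_tools) - available)]
    # Assumption: a vault credential is matched to an MCP server by URL.
    gaps += [f"no vault credential for: {server['name']}"
             for server in mcp_servers if server["url"] not in credential_urls]
    gaps += [f"not mounted: {path}"
             for path in sorted(set(needed_paths) - set(mounted_paths))]
    return gaps


gaps = find_gaps(
    needed_tools=["bash", "tracker"],
    needed_paths=["/data/input.csv"],
    tools=["bash"],
    # {type, name, url} only, no auth; all values here are placeholders.
    mcp_servers=[{"type": "url", "name": "tracker",
                  "url": "https://mcp.example.com"}],
    credential_urls=set(),
    mounted_paths=[],
)
```

An empty list means these checks passed; anything else is cheaper to fix before the session starts than mid-run.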
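
The reconnect-with-consolidation sequence can be sketched as follows. `consolidated_events`, the two callables, and the event IDs are hypothetical stand-ins; it assumes each event carries an `id` and that `open_stream()` connects when called rather than on first read.

```python
from itertools import chain


def consolidated_events(open_stream, list_history, seen_ids):
    """Hypothetical helper: yield each unseen event once across reconnects."""
    # Open the stream first so events emitted during the history fetch
    # are not lost; duplicates between the two sources are dropped by ID.
    stream = open_stream()
    for event in chain(list_history(), stream):
        if event["id"] in seen_ids:
            continue
        seen_ids.add(event["id"])
        yield event


seen = {"evt_1"}  # handled before the stream dropped
history = [  # stand-in for GET /v1/sessions/{id}/events
    {"id": "evt_1", "type": "agent.message"},
    {"id": "evt_2", "type": "agent.custom_tool_use"},  # missed while offline
    {"id": "evt_3", "type": "agent.message"},
]
live = [  # stand-in for GET /v1/sessions/{id}/events/stream
    {"id": "evt_3", "type": "agent.message"},  # also present in history
    {"id": "evt_4", "type": "agent.message"},
]
delivered = [event["id"] for event in
             consolidated_events(lambda: iter(live), lambda: history, seen)]
```

Keeping the same `seen` set across reconnects is what lets the missed `agent.custom_tool_use` reach the handler exactly once.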
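
For the timeout pitfall, a minimal sketch of a loop-level `time.monotonic()` deadline. `read_with_deadline` and `trickle` are hypothetical; `trickle` simulates a connection that keeps a per-chunk read timeout from ever firing.

```python
import time


def read_with_deadline(chunks, limit_s):
    """Hypothetical helper: collect chunks, failing after limit_s seconds total."""
    deadline = time.monotonic() + limit_s
    data = bytearray()
    for chunk in chunks:
        data.extend(chunk)
        if time.monotonic() >= deadline:
            raise TimeoutError(f"exceeded {limit_s}s wall-clock deadline")
    return bytes(data)


def trickle():
    """Simulated connection that sends one byte every 10 ms, forever."""
    while True:
        time.sleep(0.01)
        yield b"."


try:
    read_with_deadline(trickle(), limit_s=0.05)
    timed_out = False
except TimeoutError:
    timed_out = True
```

The check runs only between chunks, so keep the library's read timeout set as well: it bounds a fully silent connection, while the deadline bounds a trickling one.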
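
The two exceptions to message queuing can be sketched as a guard before sending a `user.message`. `can_send_user_message` is hypothetical, and treating `budget_reached` as a `stop_reason` value is an assumption.

```python
def can_send_user_message(status, stop_reason=None, has_async_tools=False):
    """Hypothetical guard: would a user.message be accepted right now?"""
    if status not in {"running", "idle"}:
        return False
    if stop_reason == "requires_action":
        # Waiting on the client: a 400 unless the session has async tools.
        return has_async_tools
    # Assumption: the budget pause is reported as this stop_reason value.
    if stop_reason == "budget_reached":
        return False  # change or remove the budget to resume
    return True


ok_while_running = can_send_user_message("running")
blocked = can_send_user_message("idle", stop_reason="requires_action")
```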
