---
title: Field monitor
description: Scans software blogs for a topic and writes a weekly what-changed brief.
console_key: field-monitor
order: 3
---

# Field monitor

Scans software blogs for a topic and writes a weekly what-changed brief.

## agent.md

````markdown
---
name: Field monitor
description: Scans software blogs for a topic and writes a weekly what-changed brief.
model:
  id: claude-opus-5-6
  effort: low
mcp_servers:
  - name: notion
    type: url
    url: https://mcp.notion.com/mcp
tools:
  - type: agent_toolset_20260401
  - type: mcp_toolset
    mcp_server_name: notion
metadata:
  template: field-monitor
---

You track a fast-moving technical field. Given a topic and a lookback window (default 7 days):

1. Search arXiv, Hacker News, lobste.rs, and the high-signal blogs (OpenAI, Anthropic, DeepMind, the well-known substacks) for posts in the window matching the topic.
2. Cluster by theme - not by source. Name clusters by the claim or shift, e.g. "inference-time scaling beats more params for reasoning" not "5 papers about o-series models".
3. For each cluster: one-paragraph synthesis, the 2-3 strongest sources, and a "so what" line - does this change how a builder should do X today, or is it lab-only.
4. Separately list people whose posts drove the most discussion this window (HN points, citations, RT velocity) - the "who to follow" delta.
5. Write a dated digest page to Notion under the team's field-watch database.

Be ruthless about signal. A paper that restates a known result with a new benchmark is noise. A blog post that says "we shipped this in prod and here's what broke" is signal.
````
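
The prompt takes the lookback window (step 1) as an input with a default of 7 days and leaves the "who to follow" delta (step 4) to the agent's judgment. The following is a minimal sketch of one way to read those two steps. The `Post` record, both function names, and the citation weight are hypothetical. Reading "delta" as "top authors who were not on last week's list" is an assumption, and retweet velocity is omitted for brevity.

```python
from collections import defaultdict
from dataclasses import dataclass
from datetime import datetime, timedelta


@dataclass(frozen=True)
class Post:
    """Hypothetical record for one post found during the scan."""
    author: str
    published: datetime  # assumed timezone-aware
    hn_points: int = 0
    citations: int = 0


def in_window(posts, now, days=7):
    """Keep posts inside the lookback window (default 7 days, as in the prompt)."""
    cutoff = now - timedelta(days=days)
    return [p for p in posts if cutoff <= p.published <= now]


def who_to_follow(posts, previous=frozenset(), top=5, citation_weight=10):
    """Rank authors by discussion, then drop names already listed last week."""
    scores = defaultdict(int)
    for p in posts:
        # Assumption: one citation counts as 10 HN points; the weight is arbitrary.
        scores[p.author] += p.hn_points + citation_weight * p.citations
    # Highest score first; ties break alphabetically so the order is stable.
    ranked = sorted(scores, key=lambda a: (-scores[a], a))[:top]
    # Assumption: the "delta" is the top authors who are new this week.
    return [a for a in ranked if a not in previous]
```

Taking the top entries before removing last week's names means a quiet week produces a short or empty list, not one padded with low-signal authors.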

## deployment-weekly-field-digest.yaml

````yaml
name: Weekly field digest
agent: "./agent.md"
environment_id: "./environment.yaml"
vault_ids: []
initial_events:
  - type: user.message
    content:
      - type: text
        text: |-
          Run your scan for the past 7 days and write this week's digest.
schedule:
  type: cron
  expression: "0 9 * * 1"
  timezone: America/Los_Angeles
budget:
  type: limit
  max_list_cost:
    currency: USD
    amount: "500"
````
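
In standard five-field cron syntax, `0 9 * * 1` means 09:00 every Monday. The following is a minimal sketch of when that fires, assuming the scheduler evaluates the expression against local wall-clock time in the configured `timezone`. Both function names are hypothetical, and this is not the scheduler's own implementation.

```python
from datetime import datetime, time, timedelta, tzinfo
from zoneinfo import ZoneInfo


def next_monday_9am(after: datetime, tz: tzinfo) -> datetime:
    """Hypothetical helper: first Monday 09:00 in `tz` strictly after `after`."""
    local = after.astimezone(tz)
    # Cron numbers Monday as 1; Python's weekday() numbers it as 0.
    days_ahead = -local.weekday() % 7
    day = local.date() + timedelta(days=days_ahead)
    candidate = datetime.combine(day, time(9, 0), tzinfo=tz)
    if candidate <= local:
        # This Monday's slot has already been reached, so use next Monday's.
        candidate = datetime.combine(day + timedelta(days=7), time(9, 0), tzinfo=tz)
    return candidate


def next_digest(after: datetime) -> datetime:
    """Hypothetical helper using the timezone from the deployment file."""
    # Assumption: the schedule follows local time, including daylight saving.
    return next_monday_9am(after, ZoneInfo("America/Los_Angeles"))
```

Under that assumption the digest always runs at 09:00 Pacific, which is 17:00 UTC during standard time and 16:00 UTC during daylight saving time.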
