# Managed Agents - Scheduled Deployments

A **scheduled deployment** runs an agent on a recurring cron schedule - each firing creates a session autonomously. Use it for predictable-cadence work: nightly triage, weekly compliance scans, hourly monitors.

Requires the `managed-agents-2026-04-01` beta header (the SDK sets it automatically for `client.beta.deployments.*` / `client.beta.deployment_runs.*` calls).

## Create a deployment

A deployment bundles everything a session needs (agent, environment, optional files / GitHub / memory stores / vaults) plus a `schedule` and the `initial_events` that kick off each run:

- `agent` and `environment_id` are required - same shapes as `sessions.create` (see `shared/managed-agents-core.md`). A deployment targeting a **self-hosted** environment can attach `memory_store` resources (SDK worker required - `shared/managed-agents-self-hosted-sandboxes.md` § Memory stores); `file` and `github_repository` resources need a cloud environment. The Console deployment form doesn't offer memory stores for self-hosted environments - attach them via the API/SDK.
- `initial_events` must contain at least one starting event - a `user.message` **or** a `user.define_outcome`. Same default as sessions: a scheduled run whose job is one deliverable (the weekly report, the compliance scan's findings file, a dataset) starts with `user.define_outcome` plus a drafted starter rubric (`shared/managed-agents-outcomes.md`); use `user.message` when the run is conversational or has no checkable output. A run whose work is changing records in outside systems (filing, escalating or closing tickets) also starts with `user.message`, since there is no artifact for the grader to score; a run that produces a report, a dataset or a PR keeps its outcome, even if it then emails or posts it. (A deployment's `initial_events` also accepts `system.message`, which a session's does not.)
- `schedule` takes a cron `expression` and an IANA `timezone`. The finest granularity is one minute.
- `async_tools` (set it on new deployments): `{type: "enabled"}` gives each run's session async tools (`shared/managed-agents-async-tools.md`), which change how a client answers calls.
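The rules above can be checked locally before sending the request. This is a minimal sketch, not server-side validation: `preflight` is a hypothetical helper, and it assumes attached resources sit in a `resources` list whose entries carry a `type`.

```python
STARTING_EVENTS = {"user.message", "user.define_outcome"}
CLOUD_ONLY_RESOURCES = {"file", "github_repository"}


def preflight(body: dict, self_hosted: bool) -> list[str]:
    """Hypothetical helper: list the problems found in a create-deployment body."""
    problems = [
        f"missing {key}" for key in ("agent", "environment_id") if not body.get(key)
    ]
    # system.message is accepted, but it does not count as a starting event
    event_types = {event["type"] for event in body.get("initial_events", [])}
    if not event_types & STARTING_EVENTS:
        problems.append("no starting event")
    if self_hosted:
        # Assumption: resources are a `resources` list of {"type": ...} entries
        for resource in body.get("resources", []):
            if resource["type"] in CLOUD_ONLY_RESOURCES:
                problems.append(f"{resource['type']} needs a cloud environment")
    return problems


draft = {
    "agent": "agent_01ghi789",
    "environment_id": "env_01abc",
    "initial_events": [{"type": "system.message"}],
    "resources": [{"type": "memory_store"}, {"type": "file"}],
}
print(preflight(draft, self_hosted=True))
# ['no starting event', 'file needs a cloud environment']
```

The create call itself, over raw HTTP and with the SDK: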

```bash
curl -fsSL https://api.anthropic.com/v1/deployments \
  -H "x-api-key: $ANTHROPIC_API_KEY" \
  -H "anthropic-version: 2026-10-21" \
  -H "anthropic-beta: managed-agents-2026-04-01" \
  -H "content-type: application/json" \
  -d @- <<EOF
{
  "name": "Weekly compliance scan",
  "agent": "$AGENT_ID",
  "environment_id": "$ENVIRONMENT_ID",
  "async_tools": {"type": "enabled"},
  "initial_events": [
    {"type": "user.message", "content": [{"type": "text", "text": "Run the weekly compliance scan."}]}
  ],
  "schedule": {
    "type": "cron",
    "expression": "0 20 * * 5",
    "timezone": "America/New_York"
  }
}
EOF
```

```python
deployment = client.beta.deployments.create(
    name="Weekly compliance scan",
    agent=agent.id,
    environment_id=environment.id,
    async_tools={"type": "enabled"},
    initial_events=[
        {
            "type": "user.message",
            "content": [{"type": "text", "text": "Run the weekly compliance scan."}],
        },
    ],
    schedule={
        "type": "cron",
        "expression": "0 20 * * 5",
        "timezone": "America/New_York",
    },
)
```

The response is a deployment object (`depl_` ID prefix). Check `schedule.upcoming_runs_at` - the next fire times - to confirm the schedule parses the way you intended:

```json
{
  "id": "depl_01xyz",
  "status": "active",
  "paused_reason": null,
  "schedule": {
    "type": "cron",
    "expression": "0 20 * * 5",
    "timezone": "America/New_York",
    "last_run_at": null,
    "upcoming_runs_at": ["2026-05-09T00:00:00Z", "2026-05-16T00:00:00Z", "2026-05-23T00:00:00Z"]
  }
}
```
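The timestamps in this response are UTC, so a Friday-evening schedule shows up with Saturday dates. A small sketch of the check, using the values above (`to_local` is a hypothetical helper; it assumes Python 3.9+ with IANA timezone data installed):

```python
from datetime import datetime
from zoneinfo import ZoneInfo


def to_local(timestamp: str, tz_name: str) -> datetime:
    """Hypothetical helper: convert a UTC "...Z" timestamp to the schedule's timezone."""
    # Spell out the offset: fromisoformat only accepts "Z" from Python 3.11 on
    utc = datetime.fromisoformat(timestamp.replace("Z", "+00:00"))
    return utc.astimezone(ZoneInfo(tz_name))


upcoming = ["2026-05-09T00:00:00Z", "2026-05-16T00:00:00Z", "2026-05-23T00:00:00Z"]
local_runs = [to_local(ts, "America/New_York") for ts in upcoming]

# "0 20 * * 5" should mean Fridays (ISO weekday 5) at 20:00 local time
matches = all((t.isoweekday(), t.hour, t.minute) == (5, 20, 0) for t in local_runs)
print(local_runs[0].isoformat(), matches)  # 2026-05-08T20:00:00-04:00 True
```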

`upcoming_runs_at` reflects the exact configured schedule, but **execution is jittered to distribute load: up to 15% of the interval between runs, floored at 5 seconds and capped at 9 minutes.** An hourly deployment can therefore fire up to 9 minutes late; don't build a downstream deadline that assumes the listed timestamp. Maximum **1000 scheduled deployments per organization** (contact Anthropic support for more).
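To size a downstream deadline, you can compute the worst-case delay from those numbers. A minimal sketch, assuming the floor and cap clamp the 15% upper bound (`max_jitter` is a hypothetical helper, not an SDK call):

```python
from datetime import timedelta

JITTER_FRACTION = 0.15
JITTER_FLOOR = timedelta(seconds=5)
JITTER_CAP = timedelta(minutes=9)


def max_jitter(interval: timedelta) -> timedelta:
    """Hypothetical helper: worst-case delay after the listed fire time."""
    # Assumption: the floor and cap apply to the 15% upper bound
    return min(max(interval * JITTER_FRACTION, JITTER_FLOOR), JITTER_CAP)


print(max_jitter(timedelta(minutes=1)))   # 0:00:09
print(max_jitter(timedelta(minutes=10)))  # 0:01:30
print(max_jitter(timedelta(hours=1)))     # 0:09:00
print(max_jitter(timedelta(weeks=1)))     # 0:09:00 (capped)
```

Under this reading, any interval of an hour or more needs the full 9-minute allowance, plus the session's own run time.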

### Cron and timezone semantics

- **Expression:** standard POSIX cron (`minute hour day-of-month month day-of-week`).
- **Timezone:** IANA identifier (e.g. `"America/Los_Angeles"`).
- **DST:** literal wall-clock matching - `"0 20 * * *"` in `America/New_York` fires at 8:00 PM local regardless of EST/EDT.

> Warning: **DST edge:** wall-clock times that don't exist on a spring-forward day (e.g. 2AM) are **skipped**; times that occur twice on a fall-back day **fire twice**. Schedule outside the 1-3AM local window, or use UTC, when missed or duplicate executions are unacceptable.
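You can test a candidate wall-clock time for both edges before scheduling it. This sketch models the documented behavior locally with `zoneinfo` (it is not the scheduler's implementation); `firings` and `dst_hazards` are hypothetical helpers, and a daily schedule is assumed.

```python
from datetime import date, datetime, time, timedelta, timezone
from zoneinfo import ZoneInfo


def firings(wall: datetime, tz: ZoneInfo) -> int:
    """Hypothetical helper: how many times a naive wall-clock time occurs in tz."""
    first = wall.replace(tzinfo=tz, fold=0)
    second = wall.replace(tzinfo=tz, fold=1)
    if first.utcoffset() == second.utcoffset():
        return 1  # unambiguous time
    # The offsets differ in both a gap and an overlap; only a time that exists
    # survives a round trip through UTC unchanged
    round_trip = first.astimezone(timezone.utc).astimezone(tz)
    return 2 if round_trip.replace(tzinfo=None) == wall else 0


def dst_hazards(at: time, tz_name: str, year: int) -> dict[str, int]:
    """Hypothetical helper: days a daily schedule is skipped (0) or doubled (2)."""
    tz, day, hazards = ZoneInfo(tz_name), date(year, 1, 1), {}
    while day.year == year:
        count = firings(datetime.combine(day, at), tz)
        if count != 1:
            hazards[day.isoformat()] = count
        day += timedelta(days=1)
    return hazards


print(dst_hazards(time(2, 30), "America/New_York", 2026))  # {'2026-03-08': 0}
print(dst_hazards(time(1, 30), "America/New_York", 2026))  # {'2026-11-01': 2}
print(dst_hazards(time(20, 0), "America/New_York", 2026))  # {}
```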

## Deployment budgets

A deployment accepts the same `budget` object as a session (`{type: "limit", max_list_cost: {amount, currency}}` - minor-unit cents string, `USD` only; see `shared/managed-agents-core.md` § Session budgets). The cap is **copied onto each session at fire time**, and that session then behaves exactly like any budgeted session.

Deployment budget update semantics differ from a session's:

- `budget` is accepted on **create and update** - it is not create-only.
- `budget: null` on update **clears** it, and a cleared budget **can be re-added later** - there is no one-way door.
- A change applies **from the next fired session** - sessions already running keep the cap they were created with (change those via their own session update).
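The easy mistake is sending dollars where cents are expected. A minimal sketch of the set and clear update bodies, where `usd_budget` is a hypothetical helper and the $25 cap is illustrative:

```python
import json
from decimal import Decimal


def usd_budget(dollars: str) -> dict:
    """Hypothetical helper: build a budget object from a dollar amount."""
    cents = Decimal(dollars) * 100  # Decimal avoids float rounding
    if cents != cents.to_integral_value():
        raise ValueError("amount must be a whole number of cents")
    return {
        "type": "limit",
        "max_list_cost": {"amount": str(int(cents)), "currency": "USD"},
    }


set_body = json.dumps({"budget": usd_budget("25.00")})  # illustrative cap
clear_body = json.dumps({"budget": None})  # serialized as an explicit null

print(set_body)
# {"budget": {"type": "limit", "max_list_cost": {"amount": "2500", "currency": "USD"}}}
print(clear_body)
# {"budget": null}
```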

## Deployment runs

Every trigger attempt - successful or not - writes a **deployment run** record (`drun_` prefix), so you can audit failures independently of the session lifecycle. A successful run carries the created `session_id`; follow that session via the event stream (`shared/managed-agents-events.md`) or webhooks (`shared/managed-agents-webhooks.md`) as usual. A failed run carries an `error` whose `type` explains why session creation was rejected.

No client is attached when a run fires, so answer calls that pause for approval (`auto` with no determination, or `always_ask`, the MCP default) from a `session.status_idled` webhook handler; otherwise the run waits indefinitely. With async tools that webhook might not fire for such a call, so also list the events of `running` sessions (`shared/managed-agents-async-tools.md`).

```python
# All runs for a deployment
for run in client.beta.deployment_runs.list(deployment_id=deployment.id):
    print(run.created_at, run.session_id or run.error.type)

# Failures only
for run in client.beta.deployment_runs.list(deployment_id=deployment.id, has_error=True):
    print(run.created_at, run.error.type, run.error.message)
```

```typescript
for await (const run of client.beta.deploymentRuns.list({
  deployment_id: deployment.id,
  has_error: true,
})) {
  console.log(run.created_at, run.error?.type, run.error?.message);
}
```

Raw HTTP: `GET /v1/deployment_runs?deployment_id=...&has_error=true`. To retrieve a single run by ID, `GET /v1/deployment_runs/{deployment_run_id}` (SDK: `client.beta.deployment_runs.retrieve(run_id)`) - a `deployment_run.*` webhook event carries the run ID as its `data.deployment_run_id`.

A failed run looks like:

```json
{
  "type": "deployment_run",
  "id": "drun_01abc124",
  "deployment_id": "depl_01xyz",
  "trigger_context": { "type": "schedule", "scheduled_at": "2026-05-09T00:00:00Z" },
  "session_id": null,
  "error": { "type": "environment_archived_error", "message": "environment `env_01abc` is archived" },
  "agent": { "type": "agent", "id": "agent_01ghi789", "version": 3 },
  "created_at": "2026-05-09T00:00:01Z"
}
```

Error types include `environment_archived_error`, `agent_archived_error`, `vault_not_found_error`, `vault_archived_error`, `session_rate_limited_error`, `session_creation_rejected_error`, and `unknown_error`.
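For an audit, a tally by error type is usually more useful than the raw list. A minimal sketch built on the `list` call above; `failure_counts` is a hypothetical helper and `client` is assumed to be an `anthropic.Anthropic()` instance.

```python
from collections import Counter


def failure_counts(client, deployment_id: str) -> Counter:
    """Hypothetical helper: count a deployment's failed runs by error type."""
    # Assumption: client is an anthropic.Anthropic() instance
    failed = client.beta.deployment_runs.list(
        deployment_id=deployment_id, has_error=True
    )
    return Counter(run.error.type for run in failed)
```

`failure_counts(client, deployment.id).most_common(1)` then gives the dominant failure type.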

The outcome of each **scheduled** run (started/succeeded/failed) and each deployment lifecycle change (created/updated/paused/unpaused/archived/deleted) is also delivered as a webhook event - see `shared/managed-agents-webhooks.md` for the `deployment.*` and `deployment_run.*` event types - so you can react without polling. Manual runs do **not** emit `deployment_run.*` webhook events.
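One way to react to failures is to fetch the run named by the event and inspect its `error`. A sketch under these assumptions: `failed_run_from_event` is a hypothetical helper, and the webhook is already verified and parsed into its event type and `data` dict (see `shared/managed-agents-webhooks.md` for the envelope).

```python
def failed_run_from_event(client, event_type: str, data: dict):
    """Hypothetical helper: return the run if the event refers to a failed run."""
    # Assumption: event_type and data come from an already-verified webhook
    if not event_type.startswith("deployment_run."):
        return None  # e.g. a deployment.* lifecycle event
    run = client.beta.deployment_runs.retrieve(data["deployment_run_id"])
    return run if run.error is not None else None
```

Checking the run record rather than the event suffix keeps the handler independent of the exact event names.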

## Lifecycle: pause / unpause / archive

| Operation | SDK | Effect |
|---|---|---|
| Pause | `client.beta.deployments.pause(id)` | Suppresses scheduled triggers from now on. Sessions already running continue. **Manual runs are still permitted while paused.** Sets `paused_reason: {"type": "manual"}`. |
| Unpause | `client.beta.deployments.unpause(id)` | Resumes from the next scheduled occurrence. **Missed triggers are not backfilled.** Clears `paused_reason`. |
| Archive | `client.beta.deployments.archive(id)` | **Terminal** - the schedule stops and the deployment can no longer be modified. Use pause for anything reversible. |

Raw HTTP: `POST /v1/deployments/{deployment_id}/pause` (likewise `/unpause`, `/archive`).
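Because missed triggers are not backfilled, a maintenance window may need its own catch-up run. A minimal sketch using the pause, unpause, and manual-run calls; `maintenance_window` and its `catch_up` flag are hypothetical, and `client` is assumed to be an `anthropic.Anthropic()` instance.

```python
from contextlib import contextmanager


@contextmanager
def maintenance_window(client, deployment_id: str, catch_up: bool = False):
    """Hypothetical helper: pause the schedule while the with-block runs."""
    # Assumption: client is an anthropic.Anthropic() instance
    client.beta.deployments.pause(deployment_id)
    yield  # if the block raises, the lines below are skipped and it stays paused
    client.beta.deployments.unpause(deployment_id)
    if catch_up:
        # One manual run stands in for whatever was missed while paused
        client.beta.deployments.run(deployment_id)
```

Use it as `with maintenance_window(client, deployment.id, catch_up=True): ...`. Leaving the deployment paused on an exception is a deliberate choice here: it keeps the schedule from firing against a half-finished change.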

### Failure behavior

- **Rate-limited:** recorded immediately as a `session_rate_limited_error` run, **no retry** - the schedule simply tries again at the next occurrence. (Rate limits on API calls *inside* a session are handled by the session itself.)
- **Archived subagent:** the next trigger records a failed run with `agent_archived_error` and pauses the deployment. To recover, update the agent to remove or replace the subagent, update the deployment with the same agent ID in `agent` to move it to the agent's latest version (a deployment keeps its version even when the agent changes), then unpause.
- **Other unrecoverable session-creation errors** (e.g. `environment_archived_error`, `vault_archived_error`, `vault_not_found_error`): the trigger records a failed run and **pauses the deployment**; `paused_reason.error.type` mirrors the run's `error.type`. Fix the referenced resource or update the deployment to use another one, then unpause.
- **Async tools:** a run that can't have them fails with `session_creation_rejected_error`, and the deployment doesn't pause. If runs keep failing this way, update the deployment with `async_tools: {type: "disabled"}`.
- **Agent archived:** the deployment is automatically **archived** (terminal) in the same operation. **Agent deleted:** the next scheduled trigger detects the missing agent and archives the deployment then. Either way no deployment run is recorded, and no further sessions are created.
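The cases above that record a run can be condensed into a lookup for alerting code. This is a sketch: `triage` and the action strings are hypothetical, and error types not covered above (such as `unknown_error`) are assumed to need a manual look at `paused_reason`.

```python
from typing import Optional

FIX_RESOURCE = "fix or replace the resource, then unpause"

# error.type -> (deployment pauses?, suggested action); action text is illustrative
TRIAGE = {
    "session_rate_limited_error": (False, "none - wait for the next occurrence"),
    "session_creation_rejected_error": (False, "if it repeats, disable async_tools"),
    "agent_archived_error": (True, "update the agent and deployment, then unpause"),
    "environment_archived_error": (True, FIX_RESOURCE),
    "vault_archived_error": (True, FIX_RESOURCE),
    "vault_not_found_error": (True, FIX_RESOURCE),
}


def triage(error_type: str) -> tuple[Optional[bool], str]:
    """Hypothetical helper: map a failed run's error type to a next step."""
    # Assumption: None means "not covered here", so check the deployment itself
    return TRIAGE.get(error_type, (None, "check the deployment's paused_reason"))


print(triage("vault_archived_error"))
# (True, 'fix or replace the resource, then unpause')
```

An archived or deleted agent never reaches this lookup, since no run is recorded; watch the `deployment.*` webhook events for that case.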

## Manual runs

`POST /v1/deployments/{deployment_id}/run` (SDK: `client.beta.deployments.run(id)`) creates a session immediately and writes a run with `trigger_context.type: "manual"`. Use it to **test a deployment before committing to the schedule** - and remember it works even while the deployment is paused.
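A smoke test can pause the deployment, fire one manual run, and read the result from the run list, since manual runs emit no `deployment_run.*` webhook. A minimal sketch: `smoke_test` is a hypothetical helper, and it assumes the run record is listable as soon as `run` returns and that `trigger_context.type` is exposed as an attribute.

```python
def smoke_test(client, deployment_id: str) -> str:
    """Hypothetical helper: fire one manual run and return its session ID."""
    client.beta.deployments.pause(deployment_id)  # hold the schedule while testing
    client.beta.deployments.run(deployment_id)  # allowed while paused

    # Assumption: the new run record is already listable at this point
    runs = client.beta.deployment_runs.list(deployment_id=deployment_id)
    manual = [run for run in runs if run.trigger_context.type == "manual"]
    latest = max(manual, key=lambda run: run.created_at)  # don't rely on list order
    if latest.error is not None:
        raise RuntimeError(f"{latest.error.type}: {latest.error.message}")
    return latest.session_id
```

The deployment stays paused afterwards; call `client.beta.deployments.unpause(id)` once the session's output looks right.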
