# Managed Agents - Self-Hosted Sandboxes

With `config.type: "self_hosted"`, the **agent loop stays on Anthropic's orchestration layer** but **tool execution moves to infrastructure you control** - bash, file ops, and code run inside your container, so filesystem contents and the sandbox's network egress never leave your environment. (`web_search` / `web_fetch` are the exception: they run on Anthropic's servers in both environment types - turn them off or restrict them with `allowed_domains` / `blocked_domains` in the agent toolset, `shared/managed-agents-tools.md` § Agent Toolset and § Web search & web fetch settings.) Tool inputs/outputs still flow to Anthropic's control plane so the model can see results; the agent's skills and the contents of any attached memory stores are stored by Anthropic and copied into your sandbox for the session (memory changes sync back - see § Memory stores). Contrast with `config.type: "cloud"`, where Anthropic runs the container. Connectivity is **outbound-only**: your worker long-polls Anthropic's work queue; Anthropic never dials into your network.

## Flow

```
1. Create environment:      config: {type: "self_hosted"}        -> env_...
2. Generate environment key (Console, on the environment page)   -> sk-ant-oat01-...  as ANTHROPIC_ENVIRONMENT_KEY
3. Run a worker:            EnvironmentWorker.run()  or  ant beta:worker poll
4. Sessions reference       environment_id=env_... exactly as for cloud
```

## Create the environment

```python
import anthropic

client = anthropic.Anthropic()

environment = client.beta.environments.create(
    name="self-hosted", config={"type": "self_hosted"}
)
```

`{"type": "self_hosted"}` is the entire config - there are no pool, capacity, or networking sub-fields; you control those on your side.

## Run a worker - SDK (primary path)

`EnvironmentWorker` wraps the poll -> dispatch -> tool-execute loop. `.run()` is the always-on loop; it runs until cancelled. `.handle_item()` / `.handleItem()` / `.HandleItem()` services **one already-claimed** work item without polling. Omitted arguments fall back as follows: IDs to `ANTHROPIC_WORK_ID` / `ANTHROPIC_ENVIRONMENT_ID` / `ANTHROPIC_SESSION_ID`, the key to the worker's own `environment_key` and then `ANTHROPIC_ENVIRONMENT_KEY`, and the per-session secret to `ANTHROPIC_WORK_SECRET`. Inside an `ant beta:worker poll --on-work` container it therefore needs no arguments, provided your spawn script forwards the IDs and the secret (see § Container orchestration). It ignores (and force-stops) non-session work items itself. There is no `run_one()`; claiming is done by `.run()` or by the mid-level poller (below).
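
The fallback order can be sketched as a plain function, which is handy when debugging a container that picked up the wrong value. `resolve_item_args` is a hypothetical name, not SDK code:

```python
import os
from typing import Mapping, Optional


def resolve_item_args(
    explicit: Mapping[str, str],
    worker_key: Optional[str] = None,
    env: Mapping[str, str] = os.environ,
) -> dict:
    """Hypothetical helper modeling the documented handle_item() fallback order."""

    def first(*candidates: Optional[str]) -> Optional[str]:
        return next((c for c in candidates if c is not None), None)

    return {
        "work_id": first(explicit.get("work_id"), env.get("ANTHROPIC_WORK_ID")),
        "environment_id": first(
            explicit.get("environment_id"), env.get("ANTHROPIC_ENVIRONMENT_ID")
        ),
        "session_id": first(explicit.get("session_id"), env.get("ANTHROPIC_SESSION_ID")),
        # The key has one extra step: the worker's own key wins over the env var.
        "environment_key": first(
            explicit.get("environment_key"),
            worker_key,
            env.get("ANTHROPIC_ENVIRONMENT_KEY"),
        ),
        "work_secret": first(explicit.get("work_secret"), env.get("ANTHROPIC_WORK_SECRET")),
    }
```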

**Python - always-on:**

```python
import asyncio
import contextlib
import os
import signal
from anthropic import AsyncAnthropic
from anthropic.lib.environments import EnvironmentWorker


async def main() -> None:
    environment_key = os.environ["ANTHROPIC_ENVIRONMENT_KEY"]
    environment_id = os.environ["ANTHROPIC_ENVIRONMENT_ID"]
    async with AsyncAnthropic(auth_token=environment_key) as client:
        worker = EnvironmentWorker(
            client,
            environment_id=environment_id,
            environment_key=environment_key,
            workdir="/workspace",
        )
        task = asyncio.create_task(worker.run())
        # Cancel the task (don't kill the process): the worker stops its in-flight
        # work item and uploads changed memory files before exiting.
        loop = asyncio.get_running_loop()
        for signum in (signal.SIGINT, signal.SIGTERM):
            loop.add_signal_handler(signum, task.cancel)
        with contextlib.suppress(asyncio.CancelledError):
            await task


asyncio.run(main())
```

**TypeScript - always-on:**

```typescript
import Anthropic from "@anthropic-ai/sdk";
import { EnvironmentWorker } from "@anthropic-ai/sdk/helpers/beta/environments";

const environmentKey = process.env.ANTHROPIC_ENVIRONMENT_KEY!;
const environmentId = process.env.ANTHROPIC_ENVIRONMENT_ID!;
const client = new Anthropic({ authToken: environmentKey });
const ctrl = new AbortController();
process.once("SIGTERM", () => ctrl.abort());
process.once("SIGINT", () => ctrl.abort());

await new EnvironmentWorker({
  client,
  environmentId,
  environmentKey,
  workdir: "/workspace",
  signal: ctrl.signal
}).run();
```

**Customizing tools.** `EnvironmentWorker` runs the built-in toolset by default. To add or replace tools, build an `AgentToolContext(workdir=, client=, session_id=)`, pass it as `env` to `beta_agent_toolset(env)` / `betaAgentToolset(env)`, and hand the resulting tools to the lower-level `tool_runner()`. Before you set `auto` or `always_ask` on a custom tool, upgrade the SDK that serves it (`shared/managed-agents-tools.md` § Custom Tools). Skills attached to the agent are downloaded into `{workdir}/skills/<name>/` before tool calls begin (`AgentToolContext` handles this when given `client` and `session_id`). The CLI and SDK mark downloaded skill files executable automatically; if you implement skills download yourself, you must set those permissions yourself.

> **Runtime deps:** the SDK helpers require `/bin/bash` at that exact path (`PATH` is not consulted). The TypeScript SDK additionally requires `unzip` and `tar` on `PATH` and Node.js 22+; Python and Go use their standard libraries for archive extraction. Memory stores also need a POSIX host (Linux or macOS - not Windows, because the worker opens memory files with `O_NOFOLLOW`) with a writable `/mnt/memory` - see § Memory stores.

**File-tool confinement.** `AgentToolContext` confines `read`/`write`/`edit`/`glob`/`grep` to the working directory plus `allowed_roots` (`allowedRoots` / `AllowedRoots`); `write` and `edit` also refuse paths under `read_only_roots` (`readOnlyRoots` / `ReadOnlyRoots`). `EnvironmentWorker` adds the session's memory store directories to these lists itself. This is a guardrail for the file tools only - it does **not** constrain `bash`. The old `unrestricted_paths` option is no longer accepted (passing it raises an error); add directories to `allowed_roots` instead.
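
A minimal sketch of that rule, useful if a custom tool of yours should honor the same roots. `file_tool_allowed` is a hypothetical name, and resolving `..` and symlinks before comparing is this sketch's own choice, not a description of the SDK's internals (Python 3.9+):

```python
from pathlib import Path
from typing import Iterable


def file_tool_allowed(
    path: str,
    *,
    workdir: str,
    allowed_roots: Iterable[str] = (),
    read_only_roots: Iterable[str] = (),
    write: bool = False,
) -> bool:
    """Hypothetical helper: may a file tool touch `path`?"""
    # Relative paths are taken from workdir; an absolute `path` replaces it.
    # Resolve `..` and symlinks first so neither can escape a root.
    target = (Path(workdir) / path).resolve()

    def under(roots: Iterable[str]) -> bool:
        return any(target.is_relative_to(Path(root).resolve()) for root in roots)

    if not under([workdir, *allowed_roots]):
        return False
    # Read-only roots block write/edit but still allow read/glob/grep.
    return not (write and under(read_only_roots))
```

A read-only directory outside the working directory must appear in both lists: `allowed_roots` makes it reachable, `read_only_roots` blocks writes to it.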

## Run a worker - `ant` CLI (fixed tools)

The `ant` CLI ships a worker with the fixed built-in toolset (`bash`, `read`, `write`, `edit`, `glob`, `grep`). Install per `shared/anthropic-cli.md`, then:

```sh
export ANTHROPIC_ENVIRONMENT_KEY=sk-ant-oat01-...
ant beta:worker poll --environment-id env_... --workdir /workspace
```

- `--workdir` is the directory tools operate in (default `.`); tool calls are sandboxed to it.
- `--environment-key` overrides the env var.
- `--on-work <script>` runs your script per work item (e.g. to spin a fresh container per session - see Container orchestration below).
- `--unrestricted-paths`, `--max-idle` (default `60s`), `--log-format` - see `ant beta:worker poll --help`.
- Flags fall back to env vars (`ANTHROPIC_ENVIRONMENT_ID`, `ANTHROPIC_ENVIRONMENT_KEY`).
- Exits cleanly on SIGTERM/SIGINT after draining in-flight work.
- **Fixed toolset** - for custom tools, use the SDK worker above.
- **Does not mount memory stores.** A session that attaches one still runs, but the agent finds nothing at the store's `/mnt/memory/<store-name>/` directory and nothing syncs back. To combine the CLI poller with memory stores, keep `ant beta:worker poll --on-work` on the host and run the **SDK** worker (`EnvironmentWorker.handle_item()`) inside the per-session sandbox - see § Memory stores -> Sandbox-per-session.

Inside an `--on-work` container, run `ant beta:worker run --workdir <dir>` as the entrypoint (or the SDK worker, if the session needs memory stores).

## Webhook-driven wake (instead of always-on)

Register a webhook for `session.status_run_started` (see `shared/managed-agents-webhooks.md`), verify the delivery, then **drain** the queue with the poller and hand each claimed item to `handle_item()`. Poller options: `drain=True` stops when the queue is empty; `block_ms=None` is non-blocking; `auto_stop=False` because `handle_item` force-stops the item itself. **Don't `await` the drain inside the HTTP handler** - a session run can outlive the webhook delivery timeout. Acknowledge the delivery, run the drain as a background task (`asyncio.create_task` / a detached promise / a goroutine off `context.Background()`), and keep the process alive until it finishes:

```python
import asyncio
import os
import anthropic

environment_key = os.environ["ANTHROPIC_ENVIRONMENT_KEY"]
environment_id = os.environ["ANTHROPIC_ENVIRONMENT_ID"]
client = anthropic.AsyncAnthropic(
    auth_token=environment_key,
)  # reads ANTHROPIC_WEBHOOK_SIGNING_KEY from env for webhooks.unwrap()

# The event loop holds only weak references to tasks, so keep strong ones here.
background_tasks: set[asyncio.Task] = set()


async def handle(raw: bytes, headers: dict[str, str]) -> dict:
    event = client.beta.webhooks.unwrap(raw.decode(), headers=headers)
    if event.data.type != "session.status_run_started":
        return {"status": "ignored"}
    task = asyncio.create_task(drain())
    background_tasks.add(task)
    task.add_done_callback(background_tasks.discard)  # drop the reference once done
    return {"status": "accepted"}


async def drain() -> None:
    async for work in client.beta.environments.work.poller(
        environment_id=environment_id,
        environment_key=environment_key,
        block_ms=None,
        reclaim_older_than_ms=2000,
        drain=True,
        auto_stop=False,
    ):
        await client.beta.environments.work.worker(workdir="/workspace").handle_item(
            work_id=work.id,
            environment_id=environment_id,
            session_id=work.data.id,
            environment_key=environment_key,
            work_secret=work.secret,  # lets the worker mount the session's memory stores
        )
```

TypeScript: same shape with `client.beta.webhooks.unwrap(body, {headers})`, `client.beta.environments.work.poller({environmentId, environmentKey, blockMs: null, reclaimOlderThanMs: 2000, drain: true, autoStop: false})`, and `client.beta.environments.work.worker({workdir}).handleItem({workId, environmentId, sessionId, environmentKey, workSecret: work.secret})`.

Go: no `RunOne` convenience either - `environments.NewWorkPoller(ctx, client, environments.WorkPollerOptions{EnvironmentID, EnvironmentKey, BlockMs: param.Null[int64](), ReclaimOlderThanMs: param.NewOpt[int64](2000), Drain: true, AutoStop: param.NewOpt(false)})`, then `worker.HandleItem(ctx, environments.HandleItemOptions{WorkID: item.ID, EnvironmentID: item.EnvironmentID, SessionID: item.Data.ID, EnvironmentKey, WorkSecret: item.Secret})` per `poller.Next()` item, in a goroutine off `context.Background()`.

Always pass the work item's `secret` through, or sessions with memory stores fail at claim time. `handle_item` skips non-session work items itself, so the drain loop needs no `work.data.type` check.

## Container orchestration (mid-level)

`EnvironmentWorker.run()` polls and executes tools in the same process. To run each session in its **own** container, use the mid-level poller in a thin orchestrator:

- Python: `client.beta.environments.work.poller(environment_id=, environment_key=, drain=, block_ms=, reclaim_older_than_ms=, auto_stop=)`.
- TypeScript: `new WorkPoller({client, environmentId, environmentKey, autoStop})` from `@anthropic-ai/sdk/helpers/beta/environments`.
- Go: `environments.NewWorkPoller(ctx, client, environments.WorkPollerOptions{EnvironmentID, EnvironmentKey, BlockMs, ReclaimOlderThanMs, Drain, AutoStop: param.NewOpt(false)})` with `poller.Next()` / `poller.Current()` / `poller.Err()`.

`block_ms` is 1-999 (or `None` for non-blocking); `reclaim_older_than_ms` re-claims items leased to a dead worker; `drain` stops once the queue is empty; `auto_stop` posts a stop signal after the iterator exits (set `False` when the launched container owns the stop call).

For each yielded `work` item, start a fresh container whose entrypoint runs `ant beta:worker run` or `EnvironmentWorker(...).handle_item()` (the latter is required if the session attaches memory stores), with these env vars injected:

| Env var | Value |
|---|---|
| `ANTHROPIC_SESSION_ID` | `work.data.id` |
| `ANTHROPIC_WORK_ID` | `work.id` |
| `ANTHROPIC_ENVIRONMENT_ID` | `work.environment_id` |
| `ANTHROPIC_BASE_URL` | pass through |
| `ANTHROPIC_WORK_SECRET` | `work.secret` - the per-session credential the in-container worker authenticates with, including for memory stores. `ant beta:worker poll --on-work` does **not** set it for the spawned script; read it from the work-item JSON on stdin (`jq -r '.secret // empty'`) and pass it in. Pass it only into the sandbox serving that session; never log it. |

Do **not** pass `ANTHROPIC_ENVIRONMENT_KEY` into the container: it gives access to every session in the environment. The worker runs on the secret alone (minimum versions: `ant` CLI 1.32.0, Python SDK 1.5.0, TypeScript SDK 0.125.0, Go SDK 1.72.0). If the worker fails with an error asking for the environment key, check the version and the secret instead of supplying the key.

Skip items where `work.data.type != "session"` when you dispatch containers yourself (`handle_item` does this check for you).
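
The dispatch step can be sketched as a function from one work item to a container launch. This assumes Docker, a work item already parsed into a dict whose keys mirror the attributes in the table, and a hypothetical `plan_container` helper; the image name is whatever you built:

```python
from typing import Optional


def plan_container(
    work: dict, image: str, base_url: Optional[str] = None
) -> Optional[tuple[list[str], dict[str, str]]]:
    """Hypothetical helper: return (argv, env) for a session item, else None."""
    if work["data"]["type"] != "session":
        return None  # non-session items get no container
    env = {
        "ANTHROPIC_SESSION_ID": work["data"]["id"],
        "ANTHROPIC_WORK_ID": work["id"],
        "ANTHROPIC_ENVIRONMENT_ID": work["environment_id"],
    }
    if base_url:
        env["ANTHROPIC_BASE_URL"] = base_url
    if work.get("secret"):
        env["ANTHROPIC_WORK_SECRET"] = work["secret"]
    argv = ["docker", "run", "--rm"]
    for name in env:
        # `-e NAME` with no value makes docker copy it from its own environment,
        # so the secret never appears in argv or a process listing.
        argv += ["-e", name]
    return argv + [image], env
```

Launch with `subprocess.Popen(argv, env={**os.environ, **env})`. Only the names listed with `-e` are forwarded, so an `ANTHROPIC_ENVIRONMENT_KEY` set on the orchestrator stays out of the container.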

## Memory stores

Sessions on a self-hosted environment attach memory stores exactly like cloud sessions - `resources=[{"type": "memory_store", "memory_store_id": ..., "access": ...}]` at session create, up to 8 per session (see `shared/managed-agents-memory.md`). The difference is *who materializes them*: on cloud, Anthropic mounts a live FUSE filesystem; on self-hosted, the **SDK worker** (`EnvironmentWorker`, or its `handle_item()` / `handleItem()` / `HandleItem()`) downloads a working copy and syncs it. Requires the Python, TypeScript, or Go SDK; the `ant` CLI worker and the C#/Java/PHP/Ruby/Rust SDKs don't mount stores. Not available on Claude Platform on AWS or Claude Models on Google Cloud (Anthropic managed).

**What the worker does** when it claims a work item whose session has stores attached:

1. Downloads each store to its mount path under `/mnt/memory/` - derived from the store's name, not a settable field (e.g. `/mnt/memory/user-preferences/` for a store named "User Preferences"); the same path cloud sessions use, and the session's system prompt describes it to the agent. Authenticates with the work item's per-session `secret`.
2. Adds those directories to the file tools' `allowed_roots`, and `access: "read_only"` stores to `read_only_roots`, so the agent uses the ordinary `read`/`write`/`edit`/`glob`/`grep` tools on memories.
3. Reconciles after tool calls, at most once per sync interval (default 15 s): remote changes are written to disk, files the agent changed are uploaded.
4. On session end: runs a final sync, flushes pending uploads for up to 30 s, and removes the directories. A worker that is *cancelled* mid-session skips the final sync but still uploads changed files and removes the directories; a worker that is *killed* runs no teardown at all.
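
Step 3 is a throttle rather than a timer: a tool call triggers a reconcile only if a full interval has passed since the last one. A minimal model of that behavior - `SyncThrottle` is a hypothetical name:

```python
import time
from typing import Callable


class SyncThrottle:
    """Hypothetical model of 'after tool calls, at most once per interval'."""

    def __init__(
        self,
        sync: Callable[[], None],
        interval_s: float = 15.0,
        clock: Callable[[], float] = time.monotonic,
    ) -> None:
        self._sync = sync
        self._interval_s = interval_s
        self._clock = clock
        self._last = clock()

    def after_tool_call(self) -> bool:
        """Run a sync if one is due; return whether it ran."""
        now = self._clock()
        if now - self._last < self._interval_s:
            return False
        self._sync()
        self._last = now
        return True
```

Under this model, with the default interval and the throttle created at 0 s, tool calls finishing at 1, 5, 15, 16, and 31 s trigger syncs only at 15 and 31 s.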

The store on Anthropic's side remains the source of truth - memory versions, redaction, and Console viewing/editing work as for cloud sessions, and the agent's memory reads/writes appear in the event stream as ordinary tool events. Because sync is interval-based, a change written by one self-hosted session is visible to another running session only after both have synced (typically well under a minute); cloud sessions see each other's changes almost immediately. Each store directory holds a marker file `.anthropic-memory-store` - leave it alone; the worker won't sync a directory whose marker is missing or altered.

**Prepare the host.** POSIX (Linux/macOS) only; a case-sensitive filesystem is recommended. Before starting the worker:

```bash
sudo mkdir -p /mnt/memory && sudo chown "$USER" /mnt/memory
```

Do **not** create the per-store directories yourself - the worker creates each store's directory when a session starts, **refuses the work item if something already exists at that path**, and removes it at session end. Two rules follow: (a) two sessions can't mount the same store on one host simultaneously (they need the same path) - give each session its own sandbox; (b) stop workers gracefully. `EnvironmentWorker` installs no signal handlers: wire SIGTERM/SIGINT to cancellation yourself (abort the `signal` in TypeScript, cancel the context in Go, cancel the task running `run()` / `handle_item()` in Python), send SIGTERM, and allow >= 30 s before any hard kill. If a worker is killed before teardown, remove the leftover directory under `/mnt/memory/` before the next session that attaches that store - unsynced edits in it are lost.
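
A startup check can surface these host problems before a session trips over them. A minimal sketch with a hypothetical `memory_preflight` helper; it assumes no worker is running on the host (otherwise a live store looks like a leftover) and only reports, since deleting a leftover discards its unsynced edits:

```python
import os
from pathlib import Path


def memory_preflight(root: str = "/mnt/memory") -> list[str]:
    """Hypothetical helper: list problems to fix before starting the worker."""
    problems = []
    if not hasattr(os, "O_NOFOLLOW"):
        problems.append("not a POSIX host: O_NOFOLLOW is unavailable")
    # Creating a subdirectory needs both write and search permission on root.
    if not (os.path.isdir(root) and os.access(root, os.W_OK | os.X_OK)):
        problems.append(f"{root} is missing or not writable")
        return problems
    # Assumption: no worker is running, so any entry here is left over and
    # would make the worker refuse a store that maps to the same path.
    problems += [f"leftover: {entry}" for entry in sorted(Path(root).iterdir())]
    return problems
```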

**Sandbox-per-session** (the pattern from § Container orchestration) satisfies rule (a) automatically. Keep `ant beta:worker poll --on-work` (or the SDK poller) on the host; build the per-session image around the SDK worker instead of `ant beta:worker run` - its entrypoint constructs `EnvironmentWorker` and calls `handle_item()`, which reads the session/work/environment IDs from the `ANTHROPIC_*` vars and the per-session secret from `ANTHROPIC_WORK_SECRET` (or pass `work_secret=` / `workSecret` / `WorkSecret` explicitly). `--on-work` does not set `ANTHROPIC_WORK_SECRET` for the spawn script, so read it from the work-item JSON on stdin:

```bash
#!/bin/bash
# spawn.sh - called once per claimed work item; the work item arrives as JSON on stdin
ANTHROPIC_WORK_SECRET="$(jq -r '.secret // empty')"
export ANTHROPIC_WORK_SECRET
exec docker run --rm \
  -e ANTHROPIC_SESSION_ID -e ANTHROPIC_WORK_ID -e ANTHROPIC_ENVIRONMENT_ID \
  -e ANTHROPIC_BASE_URL -e ANTHROPIC_WORK_SECRET \
  my-sdk-worker-image
```

The per-session entrypoint is a few lines. `handle_item()` needs no arguments because it reads the forwarded `ANTHROPIC_*` vars, including `ANTHROPIC_WORK_SECRET`; wire signals to cancellation so a stopped container still uploads:

```python
import asyncio, contextlib, signal
from anthropic import AsyncAnthropic
from anthropic.lib.environments import EnvironmentWorker


async def main() -> None:
    async with AsyncAnthropic() as client:  # no credential here: the worker uses the work secret
        task = asyncio.create_task(EnvironmentWorker(client, workdir="/workspace").handle_item())
        loop = asyncio.get_running_loop()
        for signum in (signal.SIGINT, signal.SIGTERM):
            loop.add_signal_handler(signum, task.cancel)
        with contextlib.suppress(asyncio.CancelledError):
            await task


asyncio.run(main())
```

TypeScript: `new EnvironmentWorker({ client, workdir: "/workspace", signal: controller.signal }).handleItem()` with `process.once("SIGTERM"/"SIGINT", () => controller.abort())`. Go: `signal.NotifyContext(ctx, os.Interrupt, syscall.SIGTERM)` then `environments.NewEnvironmentWorker(client, environments.EnvironmentWorkerOptions{Workdir: "/workspace"}).HandleItem(ctx, environments.HandleItemOptions{})`.

The image needs a writable `/mnt/memory`; the memory directories need **not** be bind-mounted to the host - the worker uploads before the sandbox exits, and a discarded sandbox leaves nothing to clean up. Stop a container early with a signal the entrypoint turns into cancellation, not a kill, so that upload still runs.
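
If your orchestrator launches the worker as a child process, the "signal first, kill late" rule can be sketched as follows. `stop_gracefully` is a hypothetical name; use a grace period of 60 s, or 210 s for a Python worker:

```python
import subprocess


def stop_gracefully(proc: subprocess.Popen, grace_s: float = 210.0) -> bool:
    """Hypothetical helper: True if the process exited within the grace period."""
    proc.terminate()  # SIGTERM on POSIX; the entrypoint turns it into cancellation
    try:
        proc.wait(timeout=grace_s)  # time to end a tool call and upload changed files
        return True
    except subprocess.TimeoutExpired:
        proc.kill()  # SIGKILL: no teardown runs, unsynced edits are lost
        proc.wait()
        return False
```

For a Docker container, use `docker stop -t 60 <container>` (`-t 210` for a Python worker) instead: the default grace period for Linux containers is 10 s, shorter than the flush window.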

**Configure sync** - two `EnvironmentWorker` options (constructor or `client.beta.environments.work.worker()` factory in Python; the options object in TypeScript; `environments.EnvironmentWorkerOptions` in Go):

| Option | Python / TypeScript / Go | Behavior |
|---|---|---|
| Sync interval | `memory_sync_interval` (seconds) / `memorySyncIntervalMs` (ms) / `MemorySyncInterval` (duration) | Default 15 s, minimum 5 s. Shorter narrows the stale window at the cost of more memory-store requests. `None` / `null` / negative duration **disables memory support entirely** - stores are neither downloaded nor synced, and a session with stores attached runs without them even though its system prompt still describes them. Only disable on workers whose sessions never attach stores. While enabled, a work item that arrives without a `secret` for a session with stores **fails** rather than running memory-less. |
| Delete propagation | `memory_sync_deletions` / `memorySyncDeletions` / `MemorySyncDeletions` | `"enabled"` (default - deletes from the store once a later sync confirms the file is still gone), `"log_only"` (same checks, only logs what it would delete - use to audit before trusting `enabled`), `"disabled"` (never deletes from the store). Go: `environments.MemorySyncDeletionsEnabled` (zero value) / `LogOnly` / `Disabled`. Uploads/downloads are unaffected. |

For example, sync every 10 s and only *log* would-be deletes: Python `EnvironmentWorker(client, environment_id=..., environment_key=..., workdir="/workspace", memory_sync_interval=10, memory_sync_deletions="log_only")`; TypeScript `new EnvironmentWorker({ client, environmentId, environmentKey, workdir: "/workspace", memorySyncIntervalMs: 10_000, memorySyncDeletions: "log_only" })`; Go `environments.EnvironmentWorkerOptions{..., MemorySyncInterval: 10 * time.Second, MemorySyncDeletions: environments.MemorySyncDeletionsLogOnly}`.
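
The `enabled` and `log_only` modes share one two-step check: a file missing at one sync is only a candidate, and a later sync must confirm it is still gone. A minimal model with a hypothetical `DeletionTracker`:

```python
import logging

log = logging.getLogger("memory-sync")


class DeletionTracker:
    """Hypothetical model of the memory_sync_deletions modes."""

    def __init__(self, mode: str = "enabled") -> None:
        if mode not in ("enabled", "log_only", "disabled"):
            raise ValueError(f"unknown mode: {mode}")
        self._mode = mode
        self._pending: set[str] = set()  # paths seen missing at the previous sync

    def on_sync(self, in_store: set[str], on_disk: set[str]) -> set[str]:
        """Return the paths to delete from the store at this sync."""
        missing = in_store - on_disk
        # Confirmed once a later sync finds the file still gone.
        confirmed = missing & self._pending
        self._pending = missing
        if self._mode == "log_only":
            for path in sorted(confirmed):
                log.info("would delete %s", path)
        return confirmed if self._mode == "enabled" else set()
```

In this model, a file that disappears and is recreated before the confirming sync is never deleted from the store.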

**Read-only stores and conflicts.** For `access: "read_only"`, `write`/`edit` refuse changes under the directory (the only memory errors that reach the agent, as tool errors) and nothing uploads; the memory-store endpoints also reject writes made with the session's `secret`. `bash` edits aren't blocked locally - they never sync and the next remote change overwrites them. Conflicts resolve **in favor of the store**: if the agent changes a file that also changed remotely since the last sync, the worker keeps the store's version at the next sync, overwrites the local file, and logs a warning - `write`/`edit` still succeed and no error reaches the agent; it can re-read and re-apply.
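
These rules amount to a per-file three-way comparison of the last-synced, local, and remote contents. A sketch under that reading - `reconcile` and its action names are hypothetical, and deletions are out of scope:

```python
def reconcile(base: bytes, local: bytes, remote: bytes, read_only: bool = False) -> str:
    """Hypothetical model: choose the action for one file at sync time.

    base is the content at the last sync, local is on disk, remote is in the store.
    """
    if local == remote:
        return "in_sync"
    if remote != base:
        # The store changed, so the store wins and the local file is overwritten.
        conflict = local != base
        return "download_and_warn" if conflict else "download"
    # Only the local copy changed; a read-only store never uploads it.
    return "leave_local" if read_only else "upload"
```

`leave_local` is the `bash`-edit case: the modified copy stays on disk, unsynced, until the next remote change replaces it.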

**Troubleshooting.** Mount and background-sync failures are *logged*, not reported to the session. If a store can't be mounted at claim time the worker fails the work item - the session emits no error event and sits `idle` (`requires_action` stop reason).

| Log line / symptom | Cause | Fix |
|---|---|---|
| `the work item carried no sessions token` (Go: `ErrSessionMemoryNoToken`), work item fails | The per-session `secret` didn't reach the worker - memory on self-hosted isn't enabled for your org, or your spawn script didn't forward it | Forward `ANTHROPIC_WORK_SECRET` into the sandbox. If the in-process worker (poll + run in one process) still logs this, contact support |
| `something already exists at the memory store's path` | Leftover directory from a killed worker | Remove the named directory (unsynced edits are lost) |
| `cannot create the memory store's folder` + `the worker host must make this mount path writable` | Worker user can't create dirs under `/mnt/memory` | `mkdir -p /mnt/memory && chown <worker-user> /mnt/memory` |
| Session `idle` with `requires_action`, no error event, shortly after a claim | Worker failed the work item on a mount error above | Fix the host, then send `user.interrupt` - the work is re-queued and the next claim retries the mount |

## Monitoring & control

**Tracing tool calls (OpenTelemetry).** The API emits no tool spans for tools your sandbox runs; the SDK environment worker (Python, TypeScript, Go) emits them in its own process under one `anthropic.environment.work` span per work item, once a tracer provider is registered there and the sandbox can reach your backend. Setup and span attributes: `shared/opentelemetry.md` -> Tracing a Managed Agents self-hosted sandbox.

**Queue stats and stop.** The calls in the table below are **control-plane** calls - authenticate with `x-api-key` (not the environment key) and send the `managed-agents-2026-04-01` beta header. **Call them from outside the worker host** - setting `ANTHROPIC_API_KEY` on the worker host exposes an organization-scoped credential to agent tool calls.

| SDK (`client.beta.environments.work.*`) | REST | CLI | Returns |
|---|---|---|---|
| `stats(environment_id)` | `GET /v1/environments/{id}/work/stats` | `ant beta:environments:work stats` | `{type:"work_queue_stats", depth, pending, oldest_queued_at, workers_polling}` |
| `stop(work_id, environment_id=)` | `POST /v1/environments/{id}/work/{work_id}/stop` | `ant beta:environments:work stop` | `work.state` |
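
A minimal sketch of a health check against the stats endpoint using only the standard library. Both function names are hypothetical:

```python
import urllib.request


def stats_request(
    environment_id: str,
    api_key: str,
    base_url: str = "https://api.anthropic.com",  # default API host
) -> urllib.request.Request:
    """Hypothetical helper: build (but don't send) the stats GET request."""
    return urllib.request.Request(
        f"{base_url}/v1/environments/{environment_id}/work/stats",
        headers={
            "x-api-key": api_key,  # org API key, never the environment key
            "anthropic-version": "2026-10-21",
            "anthropic-beta": "managed-agents-2026-04-01",
        },
    )


def looks_stalled(stats: dict) -> bool:
    """Hypothetical check: work is waiting and no worker is polling for it."""
    # `depth` counts items waiting to be claimed.
    return stats["depth"] > 0 and stats["workers_polling"] == 0
```

Send it with `json.load(urllib.request.urlopen(req))` from a monitoring host. With webhook-driven wake, zero polling workers is normal between drains, so alert only when the condition persists.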

## What changes vs `cloud`

| Concern | `cloud` | `self_hosted` |
|---|---|---|
| Container lifecycle, hardening, networking | Anthropic | **You** - run non-root, read-only rootfs, drop caps; egress is whatever your VPC/firewall allows - except `web_search` / `web_fetch`, which run on Anthropic's servers either way (turn them off or restrict them per tool with `allowed_domains` / `blocked_domains`) |
| `file` / `github_repository` resource mounting | Anthropic mounts into the container | **You** - pass pointers via `sessions.create(metadata={...})` and have your orchestrator fetch/clone before dispatch |
| `memory_store` resources | Mounted by Anthropic at `/mnt/memory/<name>/` (live FUSE mount) | **Supported via the SDK worker** (Python / TypeScript / Go `EnvironmentWorker`), which downloads each store to `/mnt/memory/<store-name>/` and syncs on an interval - see § Memory stores. Not mounted by the `ant` CLI worker; not available in the C#, Java, PHP, Ruby, or Rust SDKs. `memory_store` is the **only** resource type self-hosted environments accept - `file` / `github_repository` are still rejected with the 400 message "Environment env_... is a self-hosted environment. `resources` are not supported with self-hosted environments." (deployments targeting a self-hosted environment follow the same rule; the Console deployment form doesn't offer memory stores for them - use the API/SDK). |
| Vault `environment_variable` credentials | Supported (substituted at Anthropic-managed egress) | **Not yet supported** - egress is yours, so there's nowhere to substitute the secret. Use MCP credentials or a host-side custom tool (`shared/managed-agents-client-patterns.md` Pattern 9) |
| Built-in tools | Via `agent_toolset_20260401` | Supplied by your worker (`EnvironmentWorker` default / `beta_agent_toolset(env)` / `ant` CLI fixed set) |
| Skills download | Automatic | `EnvironmentWorker` / `AgentToolContext` fetch into `{workdir}/skills/` (needs `client` + `session_id`) |
| Claude Platform on AWS | Supported | Supported - the worker authenticates with AWS IAM (SigV4) or an AWS-Console-generated API key (Console-generated environment keys don't work against the AWS endpoint); attach the `AnthropicSelfHostedEnvironmentAccess` managed policy to the worker's principal. **Memory stores cannot be attached** to sessions on self-hosted environments there (rejected at session create); cloud environments attach them as usual. |
| Claude Models on Google Cloud (Anthropic managed) | Supported | Supported, with a worker you write yourself: the pre-built workers (`ant beta:worker` and the Python, TypeScript and Go SDK helpers) don't support this platform, so call the Environments Work endpoints (`https://platform.claude.com/docs/en/api/beta/environments/work.md`) directly. The worker authenticates with Google Cloud credentials and needs `roles/claude.user` on the project (`roles/claude.admin` also works but adds organization-level access). The role covers every workspace in the project, so give each team that needs separate access its own project, which also means its own Anthropic organization. Console-generated environment keys don't work. **Memory stores aren't supported** on sessions on self-hosted environments there; cloud environments attach them as usual. |
| SDK worker helpers | All SDKs | **Python, TypeScript, Go only** (`EnvironmentWorker` / poller not in Java, Ruby, PHP, C#, or Rust) - use one of those three or the `ant` CLI, except on Claude Models on Google Cloud (Anthropic managed); see the row above |
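
Since `github_repository` resources are rejected, the orchestrator clones from pointers you put in session `metadata`. A minimal sketch - the `repo_url` / `repo_ref` keys, the host allowlist, and `clone_argv` are hypothetical conventions you would define yourself:

```python
from typing import Mapping, Optional
from urllib.parse import urlsplit

ALLOWED_HOSTS = {"github.com"}  # hypothetical policy: hosts you are willing to clone from


def clone_argv(metadata: Mapping[str, str], dest: str) -> Optional[list[str]]:
    """Hypothetical helper: build a `git clone` command from session metadata."""
    url = metadata.get("repo_url")  # hypothetical key
    if not url:
        return None  # this session needs no repository
    parts = urlsplit(url)
    if parts.scheme != "https" or parts.hostname not in ALLOWED_HOSTS:
        raise ValueError(f"refusing to clone from {parts.hostname!r}")
    argv = ["git", "clone", "--depth", "1"]
    if metadata.get("repo_ref"):  # hypothetical key: a branch or tag name
        argv += ["--branch", metadata["repo_ref"]]
    # `--` stops git from parsing the URL or destination as options.
    return argv + ["--", url, dest]
```

Run it with `subprocess.run(argv, check=True)` before dispatch, and keep clone credentials on the orchestrator rather than in `metadata`.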

## Credentials

| Credential | Format | Scope |
|---|---|---|
| `ANTHROPIC_ENVIRONMENT_KEY` | `sk-ant-oat01-...` | One environment's work queue. Generate in Console ("Generate environment key"). Pass as `auth_token=` / `authToken` on the client **and** as `environment_key=` / `environmentKey` on `EnvironmentWorker`. Store in a secrets manager; rotate on exposure. |
| `ANTHROPIC_WEBHOOK_SIGNING_KEY` | `whsec_...` | Webhook signature verification (if using webhook-driven wake). The SDK reads this env var automatically for `client.beta.webhooks.unwrap()`. |
| Work-item `secret` (`ANTHROPIC_WORK_SECRET`) | per-session, issued by Anthropic on the claimed work item | Posts that session's events and reads/writes the memory stores attached to it. You don't generate it; the in-process worker picks it up from the work item, and in the sandbox-per-session pattern you forward it into the sandbox yourself (or pass `work_secret=` / `workSecret` / `WorkSecret` explicitly). Pass it only into the sandbox serving that session, never in images, shared volumes, or logs. |
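
To keep these credentials out of your own logs, a handler-level filter is one backstop. A minimal sketch with a hypothetical `RedactSecrets` class: the two prefixes come from the table, and the work secret is matched by literal value because no prefix is given for it:

```python
import logging
import re
from typing import Iterable


class RedactSecrets(logging.Filter):
    """Hypothetical filter: scrub known credentials from log messages."""

    PREFIXED = re.compile(r"(sk-ant-oat01-|whsec_)\S+")

    def __init__(self, literals: Iterable[str] = ()) -> None:
        super().__init__()
        self._literals = [s for s in literals if s]  # e.g. the work item's secret

    def filter(self, record: logging.LogRecord) -> bool:
        text = record.getMessage()  # format first so secrets passed as args are caught
        for literal in self._literals:
            text = text.replace(literal, "[REDACTED]")
        record.msg = self.PREFIXED.sub(r"\1[REDACTED]", text)
        record.args = None
        return True  # keep the record; only its text changed
```

Attach it with `handler.addFilter(...)` so it also sees records propagated from child loggers. It does not scrub exception tracebacks.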

## Security - what you own

**You own**: container hardening; egress restriction for the sandbox (there is no default); `ANTHROPIC_ENVIRONMENT_KEY` custody and rotation; one workspace + environment per trust boundary when running untrusted code; least privilege for the tool process; log retention and redaction. The server-side `web_search` / `web_fetch` tools bypass your egress rules: they are governed by the agent toolset (`enabled`, `allowed_domains` / `blocked_domains`) and by the organization's web settings on the Console's Capabilities page.

**Anthropic cannot**: fast-revoke a leaked environment key, verify your image or supply chain, sandbox tool execution inside your container, or enforce retention after tool output reaches your infrastructure.

**Memory stores** stay hosted by Anthropic (with version history), but the working copy under `/mnt/memory/` is yours for the session's duration: the worker deletes it on teardown, a killed worker leaves it behind, and permissions/isolation between sessions sharing a filesystem are your responsibility. A `read_only` store is protected from *upload*, not from local modification - `bash` can still change the local copy (later tool calls in that session read the changed copy until the store next changes that memory); disable `bash` or mount the path read-only if the agent must not alter even its local view.

See the Self-Hosted Sandboxes Security page in `shared/live-sources.md` for the full checklist.
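
As a starting point for container hardening (non-root, read-only rootfs, dropped capabilities), here is a sketch of the matching `docker run` flags. It assumes Docker; `hardening_flags`, the UID, and the network name are hypothetical, and the network only restricts egress if your firewall rules do:

```python
def hardening_flags(uid: int = 1000, network: str = "sandbox-egress") -> list[str]:
    """Hypothetical helper: extra `docker run` flags for a per-session sandbox."""
    owner = f"uid={uid},gid={uid}"
    return [
        "--user", f"{uid}:{uid}",                 # non-root tool process
        "--read-only",                            # read-only root filesystem
        "--cap-drop", "ALL",                      # drop all Linux capabilities
        "--security-opt", "no-new-privileges",    # block setuid escalation
        "--network", network,                     # hypothetical: a network you firewall
        # Writable paths. Docker tmpfs mounts default to noexec, so the workdir
        # opts back in because downloaded skill files are executable.
        "--tmpfs", f"/workspace:rw,exec,{owner}",
        "--tmpfs", f"/mnt/memory:rw,{owner}",
        "--tmpfs", "/tmp:rw",
    ]
```

tmpfs mounts are memory-backed and vanish with the container, which suits throwaway sessions; use a volume for `/workspace` if sessions handle large checkouts.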
