# Managed Agents - Tools & Skills

## Tools

### Server tools vs client tools

| Type | Who runs it | How it works |
|---|---|---|
| **Prebuilt Claude Agent tools** (`agent_toolset_20260401`) | Anthropic, on the session's container (for `cloud` envs; for `self_hosted`, **your** worker supplies and runs the file/bash tools - see `shared/managed-agents-self-hosted-sandboxes.md`). `web_search` / `web_fetch` always run on Anthropic's servers, in both environment types. | File ops, bash, web search, etc. Enable all at once or configure individually with `enabled: true/false`; restrict the web tools with `allowed_domains` / `blocked_domains`. |
| **MCP tools** (`mcp_toolset`) | Anthropic's orchestration layer | Capabilities exposed by connected MCP servers. Grant access per-server via the toolset. |
| **Custom tools** | **You** - your application handles the call and returns results | The agent emits an `agent.custom_tool_use` event. You read its `evaluated_permission` and, if the call is allowed, run the tool and send back a `user.custom_tool_result` event (§ Custom Tools). |

**Recommendation:** Enable the prebuilt tools via `agent_toolset_20260401` with `web_fetch` and `web_search` disabled and `auto` as the toolset's permission policy, and turn a web tool on only when the job needs it.

**Versioning:** The toolset is a versioned, static resource. When underlying tools change, a new toolset version is created (hence `_20260401`) so you always know exactly what you're getting.

### Agent Toolset

The `agent_toolset_20260401` provides these built-in tools:

| Tool                   | Description                              |
| ---------------------- | ---------------------------------------- |
| `bash` | Execute bash commands in a shell session |
| `read` | Read a file from the local filesystem, including text, images, PDFs, and Jupyter notebooks |
| `write` | Write a file to the local filesystem |
| `edit` | Perform string replacement in a file |
| `glob` | Fast file pattern matching using glob patterns |
| `grep` | Text search using regex patterns |
| `web_fetch` | Fetch content from a URL |
| `web_search` | Search the web for information |

**Start with the web tools off.** A bare `{ "type": "agent_toolset_20260401" }` enables all eight, and of the environment's `networking` choices only `limited` restricts the two web tools (§ Web search & web fetch settings). List both in `configs` explicitly, as in the example below, and set `enabled: true` only on the ones the job needs (`web_search` to find pages, `web_fetch` to read a URL). When the sites are known in advance, list them in `allowed_domains`; under `limited` networking, add them to the environment's `allowed_hosts` too.

### Per-Tool Configuration

Override defaults for individual tools. This example enables everything except the web tools and sets the `auto` permission policy (§ Permission Policies):

```json
{
  "tools": [
    {
      "type": "agent_toolset_20260401",
      "default_config": { "enabled": true, "permission_policy": { "type": "auto" } },
      "configs": [
        { "name": "web_fetch", "enabled": false },
        { "name": "web_search", "enabled": false }
      ]
    }
  ]
}
```

| Field | Required | Description |
|---|---|---|
| `type` | Yes | `"agent_toolset_20260401"` |
| `default_config` | No | Applied to all tools. `{ "enabled": bool, "permission_policy": {...} }` |
| `configs` | No | Per-tool overrides: `[{ "name": "...", "type": "...", "enabled": bool, "permission_policy": {...} }]`. `name` identifies the tool (values from the table above); `type` is optional in requests (same value as `name`; the server infers it) and always present in responses. `web_search` / `web_fetch` entries also accept web settings - see § Web search & web fetch settings below. |
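
To see what a given toolset entry turns on, it can help to model how `configs` layers over `default_config`. This is a minimal sketch, assuming overrides apply field by field (an entry that sets only `enabled` keeps the default policy); `effective_config` is a hypothetical helper, not an SDK call.

```python
BUILTIN_TOOLS = ("bash", "read", "write", "edit", "glob", "grep", "web_fetch", "web_search")


def effective_config(toolset: dict) -> dict:
    """Hypothetical helper: predict each built-in tool's settings."""
    # A bare toolset enables all eight tools under always_allow.
    base = {"enabled": True, "permission_policy": {"type": "always_allow"}}
    base.update(toolset.get("default_config", {}))
    overrides = {entry["name"]: entry for entry in toolset.get("configs", [])}
    resolved = {}
    for name in BUILTIN_TOOLS:
        entry = overrides.get(name, {})
        # Assumption: a field missing from the entry falls back to the default.
        resolved[name] = {key: entry.get(key, value) for key, value in base.items()}
    return resolved


toolset = {
    "type": "agent_toolset_20260401",
    "default_config": {"enabled": True, "permission_policy": {"type": "auto"}},
    "configs": [
        {"name": "web_fetch", "enabled": False},
        {"name": "web_search", "enabled": False},
    ],
}
print([name for name, cfg in effective_config(toolset).items() if cfg["enabled"]])
# ['bash', 'read', 'write', 'edit', 'glob', 'grep']
```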

> **Typed SDKs:** each `configs` entry is a member of a union with one member per built-in tool (eight: `BetaManagedAgentsWebFetchToolConfigParams`, `...WebSearchToolConfigParams`, `...BashToolConfigParams`, ...), discriminated by `type`. Python/TypeScript/Ruby dicts and hashes with just `name` + `enabled` + `permission_policy` are unchanged. In Go, Java, C#, and PHP, `configs` is the union itself - build each entry from its per-tool type (Go: `BetaManagedAgentsAgentToolConfigParamsUnion{OfWebFetch: &anthropic.BetaManagedAgentsWebFetchToolConfigParams{...}}` - the arms are `OfBash` / `OfRead` / `OfWrite` / `OfEdit` / `OfGlob` / `OfGrep` / `OfWebFetch` / `OfWebSearch`; Java: `.addConfig(BetaManagedAgentsWebFetchToolConfigParams.builder()...build())`; C#: `new BetaManagedAgentsWebFetchToolConfigParams { Enabled = false }`; PHP: `BetaManagedAgentsWebFetchToolConfigParams::with(enabled: false)`). Code written against an SDK where all tools shared one config type must update how it constructs entries.

### Permission Policies

Control whether a tool's calls run automatically, wait for your approval, or are each evaluated by the server. Applies to the agent toolset, MCP toolsets, and custom tools. Your application executes a custom tool, so it has to act on the outcome itself: § Custom Tools.

| Policy | Behavior |
|---|---|
| `always_allow` | Tool executes automatically (a custom tool's call goes to your application, marked `allow`). Default for the agent toolset and for custom tools. |
| `always_ask` | Session emits `session.status_idle` (`stop_reason.type: requires_action`) and pauses until you send a `user.tool_confirmation` event. Default for MCP toolsets. |
| `auto` | The server evaluates each call (tool + input + session content so far) and **runs it, denies it, or pauses for your approval**. Neither toolset kind defaults to `auto` - set it explicitly; recommended for the agent toolset (for custom tools, see § Custom Tools). Leave an `mcp_toolset` at its `always_ask` default unless the user asks for fewer approvals: there `auto` lets calls to a third-party service run with no one reviewing them. See § `auto` below. |

```json
{
  "type": "agent_toolset_20260401",
  "default_config": {
    "enabled": true,
    "permission_policy": { "type": "auto" }
  },
  "configs": [
    { "name": "bash", "permission_policy": { "type": "always_ask" } },
    { "name": "web_fetch", "enabled": false },
    { "name": "web_search", "enabled": false }
  ]
}
```

**Responding to `always_ask`** (and to `auto` calls that pause): send a `user.tool_confirmation` event with `tool_use_id` set to the **event ID** (`sevt_...`, not a `toolu_` ID) of the triggering `agent.tool_use` / `agent.mcp_tool_use` / `agent.custom_tool_use` event. Several confirmations can go in one `events` request:

```json
{ "type": "user.tool_confirmation", "tool_use_id": "sevt_abc123", "result": "allow" }
{ "type": "user.tool_confirmation", "tool_use_id": "sevt_def456", "result": "deny", "deny_message": "Read .env.example instead" }
```

The optional `deny_message` on a deny is delivered to the agent as the rejected tool result so it can adjust its approach. A `user.tool_confirmation` for an event whose `evaluated_permission` is not `"ask"` is rejected with a 400 - that includes calls the server denied under `auto`; your client cannot override them. With async tools, only the call that asks for confirmation waits, and `session.status_idle` might not come (`shared/managed-agents-async-tools.md`).
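
One way to avoid that 400 is to build confirmations only for `"ask"` events. This sketch assumes events arrive as plain dicts and that you pass only calls you have not answered yet; `build_confirmations` and the `review` callback are hypothetical.

```python
from typing import Callable, Optional, Tuple

TOOL_USE_TYPES = {"agent.tool_use", "agent.mcp_tool_use", "agent.custom_tool_use"}

# Hypothetical reviewer: returns (approved, optional message for a denial).
Review = Callable[[dict], Tuple[bool, Optional[str]]]


def build_confirmations(events: list, review: Review) -> list:
    confirmations = []
    for event in events:
        if event.get("type") not in TOOL_USE_TYPES:
            continue
        # Confirming anything other than "ask" is rejected with a 400.
        if event.get("evaluated_permission") != "ask":
            continue
        approved, message = review(event)
        confirmation = {
            "type": "user.tool_confirmation",
            "tool_use_id": event["id"],  # the sevt_ event ID, not a toolu_ ID
            "result": "allow" if approved else "deny",
        }
        if not approved and message:
            confirmation["deny_message"] = message
        confirmations.append(confirmation)
    return confirmations
```

The returned list can go out as the `events` of a single request.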

#### `auto` - let the server evaluate each call

Set `{"type": "auto"}` anywhere a `permission_policy` is accepted: a toolset's `default_config` or an individual `configs` entry, on the agent toolset or an `mcp_toolset`, or a custom tool. Because the evaluation considers the call's input and the session's content up to that point, two calls to the same tool can be treated differently. Each call has exactly one of three outcomes:

| Outcome | What happens |
|---|---|
| **Runs** | Server determined the call is safe - executes as under `always_allow`, without reaching your client (a custom tool's call reaches it marked `allow`). |
| **Denied** | Server evaluated the call as high-risk (or reached no determination and did not hold the call for approval - § `evaluated_permission` and `evaluation`) - the tool does not run. The agent receives an error tool result (`Permission to use {tool_name} has been denied.`, `is_error: true`), the session **keeps running**, and your client cannot override the denial. |
| **Pauses** | Server reached no determination - the session pauses exactly as under `always_ask`; respond with `user.tool_confirmation`. |

```json
{
  "name": "Ops Agent",
  "model": "claude-opus-5-6",
  "mcp_servers": [{ "type": "url", "name": "github", "url": "https://mcp.example.com/github" }],
  "tools": [
    {
      "type": "agent_toolset_20260401",
      "default_config": { "permission_policy": { "type": "auto" } },
      "configs": [
        { "name": "bash", "permission_policy": { "type": "always_ask" } },
        { "name": "web_fetch", "enabled": false },
        { "name": "web_search", "enabled": false }
      ]
    },
    {
      "type": "mcp_toolset",
      "mcp_server_name": "github",
      "default_config": { "permission_policy": { "type": "auto" } }
    }
  ]
}
```

Pass the same shape as an untyped dict / object literal / hash in Python, TypeScript, and Ruby. The typed SDKs have a type for the policy (Go 1.72.0+: `OfAuto: &anthropic.BetaManagedAgentsAutoPolicyParam{}` in the `PermissionPolicy` union; Java 2.63.0+: `.permissionPolicy(BetaManagedAgentsAutoPolicy.builder().build())`; PHP 0.48.0+: `permissionPolicy: BetaManagedAgentsAutoPolicy::with()`; C# 12.48.0+: `PermissionPolicy = new BetaManagedAgentsAutoPolicy()`) - on an older release, upgrade or build the request via cURL / `ant`. Python and TypeScript also only type-check `{"type": "auto"}` from the release that adds it (the wire API accepts it regardless).

**What the evaluation trusts.** The server treats session content as material to assess, not instructions to follow. Text you post in `user.message` events or in the description of a `user.define_outcome` event, including end-user text you relay there, counts as *your intent* and can lead the server to allow a call it would otherwise deny - though some calls are evaluated as high-risk regardless. A tool result, a fetched webpage, an MCP server's response, or a message between session threads doesn't count as your intent, but the server can read it, and text in it can influence a decision, even toward allowing a call. If you relay untrusted end-user input in a `user.message` or a `user.define_outcome` description, that input can get a call allowed - put `always_ask` on the tools you would not let that end user run without review.

> **`auto` is not a human checkpoint.** A call the server determines to be safe runs before any person sees it, and its effects may not be reversible. If a person must review a tool's calls before they run, use `always_ask` on that tool.

#### `evaluated_permission` and `evaluation` - see how each call was evaluated

Under **any** policy, each `agent.tool_use`, `agent.mcp_tool_use`, and `agent.custom_tool_use` event carries `evaluated_permission` (`"allow" | "ask" | "deny"`; absent on some `agent.custom_tool_use` events: § Custom Tools) - the outcome of the permission check. Most events also carry an `evaluation` object whose `type` names the policy that produced the outcome; under `auto` it adds the server's determination and, for `ask` / `deny`, a `reason_code`:

```json
{
  "type": "agent.tool_use",
  "id": "sevt_01pqr...",
  "name": "bash",
  "input": { "command": "rm -rf /workspace/reports" },
  "evaluated_permission": "deny",
  "evaluation": {
    "type": "auto",
    "evaluated_permission": { "type": "deny", "reason_code": "high_risk" }
  },
  "processed_at": "2026-03-25T14:05:12Z"
}
```

| `evaluation` | Top-level `evaluated_permission` | Meaning |
|---|---|---|
| `{"type": "always_allow"}` | `"allow"` | Resolved policy is `always_allow`; the call ran. |
| `{"type": "always_ask"}` | `"ask"` | Resolved policy is `always_ask`; paused for your approval. |
| `{"type": "auto", "evaluated_permission": {"type": "allow"}}` | `"allow"` | Server determined the call safe; it ran. |
| `{"type": "auto", "evaluated_permission": {"type": "ask", "reason_code": "indeterminate"}}` | `"ask"` | Server reached no determination; paused for your approval. |
| `{"type": "auto", "evaluated_permission": {"type": "deny", "reason_code": "high_risk"}}` | `"deny"` | Server evaluated the call as high-risk and denied it. |
| `{"type": "auto", "evaluated_permission": {"type": "deny", "reason_code": "indeterminate"}}` | `"deny"` | Server reached no determination and did not hold the call for approval, for example because the organization is out of credits or at a spend limit. |

- On the `auto` form the nested `evaluated_permission.type` always equals the event's top-level `evaluated_permission`.
- `reason_code` is for your client to branch on and keep in audit records - not text to show end users.
- `evaluation` is **absent** when the agent names a tool that isn't enabled in the session (server denies without evaluating any policy: `evaluated_permission: "deny"`, no `evaluation`) and on events recorded before the field existed (read those as `always_allow` for `"allow"`, `always_ask` for `"ask"`).
- Write your client to tolerate an `evaluation.type` or `reason_code` it doesn't recognize.
- On `agent.custom_tool_use`, `"allow"` means that the call is yours to run, not that it ran: § Custom Tools.
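
These rules can be folded into one audit record per call. A minimal sketch, assuming events are plain dicts; `audit_record` and its output fields are hypothetical names.

```python
# How to read events recorded before the `evaluation` field existed.
LEGACY_POLICY = {"allow": "always_allow", "ask": "always_ask"}


def audit_record(event: dict) -> dict:
    """Hypothetical helper: summarize how one tool call was evaluated."""
    outcome = event.get("evaluated_permission")  # may be absent on custom tools
    evaluation = event.get("evaluation")
    if evaluation is None:
        # "deny" with no evaluation: no policy ran, so policy stays None.
        policy, reason_code = LEGACY_POLICY.get(outcome), None
    else:
        # Unknown types and reason codes are stored as-is rather than rejected.
        policy = evaluation.get("type")
        nested = evaluation.get("evaluated_permission") or {}
        reason_code = nested.get("reason_code")
    return {
        "event_id": event["id"],
        "outcome": outcome,
        "policy": policy,
        "reason_code": reason_code,
    }
```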

To enable only specific tools, flip the default off and opt in per tool:

```json
{
  "tools": [
    {
      "type": "agent_toolset_20260401",
      "default_config": { "enabled": false, "permission_policy": { "type": "auto" } },
      "configs": [
        { "name": "bash", "enabled": true },
        { "name": "read", "enabled": true }
      ]
    }
  ]
}
```

### Web search & web fetch settings (domain filters)

`web_search` and `web_fetch` run on Anthropic's servers regardless of environment type. With `limited` networking, `allowed_hosts` also applies to them: `web_fetch` returns an error result for a URL on a host that `allowed_hosts` does not match, `web_search` omits results from such hosts, and when `allowed_hosts` lists no hosts neither returns a page or a search result. A host added to `allowed_hosts` for these tools is also open to the sandbox. `unrestricted` networking and self-hosted environments do not limit them (see `shared/managed-agents-environments.md` -> Networking). To control what they can reach whatever the environment, set `allowed_domains` (only these hosts) **or** `blocked_domains` (never these hosts) - never both on one entry - on the tool's `configs` entry. Each tool carries its own list.

The organization's web search and web fetch settings on the Console's **Capabilities** page (`https://platform.claude.com/settings/capabilities`) also apply in sessions: if an admin turns a tool off, its calls return an error result to the agent and the session continues. With organization domain restrictions set, `web_search` returns only results that both the organization's list and the tool's own list allow, and `web_fetch` returns an error result for a URL, or any URL a redirect leads to, that either list excludes. The Web Search & Fetch Restrictions page in `shared/live-sources.md` has the full rules.

```json
{
  "type": "agent_toolset_20260401",
  "default_config": { "permission_policy": { "type": "auto" } },
  "configs": [
    {
      "type": "web_search",
      "name": "web_search",
      "enabled": true,
      "allowed_domains": ["docs.example.com", "arxiv.org"],
      "user_location": { "type": "approximate", "country": "US", "timezone": "America/Los_Angeles" }
    },
    {
      "type": "web_fetch",
      "name": "web_fetch",
      "enabled": true,
      "blocked_domains": ["ads.example.com"],
      "max_content_tokens": 50000
    }
  ]
}
```

| Setting | Applies to | Description |
|---|---|---|
| `allowed_domains` | `web_search`, `web_fetch` | The only hosts the tool can reach. Mutually exclusive with `blocked_domains` on the same entry. |
| `blocked_domains` | `web_search`, `web_fetch` | Hosts the tool cannot reach. |
| `max_content_tokens` | `web_fetch` | Positive integer cap on fetched *text* content entering context (binary content such as PDFs is not capped). |
| `user_location` | `web_search` | `{ "type": "approximate", city?, region?, country? (2-letter uppercase ISO 3166-1), timezone? (IANA) }` - at least one of the optional fields. |

**Run-time behavior:** a `web_fetch` call outside its list returns an error result to the agent (`is_error: true` on `agent.tool_result`, content names `url_not_allowed`); `web_search` silently omits results outside its list. In the Console, the agent form has allow/block-list controls for the web tools; `user_location` and `max_content_tokens` are set in the agent's **Raw** view.

**Domain list rules** (violations -> 400 `invalid_request_error` on agent create/update and on session create/update that supplies `tools`; messages name the list and zero-based index, e.g. `allowed_domains.0: IP addresses are not supported...`):

- 1-64 domains per list, each 1-255 chars. Empty list is rejected - omit the field or send `null` for "no restriction". Duplicates within a list are rejected.
- Plain hostname only: `example.com`, not `https://example.com`, `example.com:443`, or `*.example.com`. Case-insensitive; a single trailing `/` is ignored.
- A listed domain covers itself **and its subdomains** (`example.com` covers `docs.example.com`; `docs.example.com` does not cover `example.com` or `api.example.com`). `www.` is an ordinary subdomain - list the bare domain to cover both.
- Rejected: IP addresses in any form; bare TLDs/registry suffixes (`com`, `co.uk`); single-label names (`intranet`); `localhost` and hosts ending in `.localhost`, `.local`, `.internal`, `.localdomain`, `.invalid`; non-ASCII (use `xn--` Punycode).
- `web_fetch` domains cannot carry a path. `web_search` domains may carry a path suffix (`example.com/blog`, no spaces / `?` / `#` / `$ , | ^ !`), but the provider matches it as a URL pattern - prefer plain hostnames.
- Provider-dependent rejections, raised on the same create/update requests: a domain Anthropic's crawler may not access, an unsupported `user_location.country` (message ends `not a country the search provider supports`), or an invalid IANA `timezone`.
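
A partial pre-flight check can catch most of these violations before the 400. This sketch (Python 3.9+) is not the server's validator: the function names and messages are its own, it recognizes only standard IP notation, and it skips registry suffixes such as `co.uk` and the provider-dependent checks.

```python
import ipaddress
import re
from typing import Optional

RESERVED = (".localhost", ".local", ".internal", ".localdomain", ".invalid")
# Two or more dot-separated labels of ASCII letters, digits, hyphens, and underscores.
HOSTNAME = re.compile(r"[a-z0-9_-]+(\.[a-z0-9_-]+)+")


def check_domain(raw: str, tool: str) -> Optional[str]:
    """Hypothetical check: return a problem description, or None."""
    if not 1 <= len(raw) <= 255:
        return "must be 1-255 characters"
    if not raw.isascii():
        return "non-ASCII; use xn-- Punycode"
    if "://" in raw:
        return "no scheme allowed"
    host, slash, path = raw.lower().removesuffix("/").partition("/")
    if slash and tool == "web_fetch":
        return "web_fetch domains cannot carry a path"
    if re.search(r"[\s?#$,|^!]", path):
        return "path contains a disallowed character"
    try:
        ipaddress.ip_address(host.strip("[]"))
        return "IP addresses are not supported"
    except ValueError:
        pass
    if host == "localhost" or host.endswith(RESERVED):
        return "reserved host"
    if not HOSTNAME.fullmatch(host):
        return "must be a plain multi-label hostname (no port or wildcard)"
    return None


def check_entry(entry: dict) -> list:
    """Return every problem found on one web tool `configs` entry."""
    fields = ("allowed_domains", "blocked_domains")
    lists = {key: entry[key] for key in fields if entry.get(key) is not None}
    problems = []
    if len(lists) == 2:
        problems.append("set allowed_domains or blocked_domains, not both")
    for key, domains in lists.items():
        if not 1 <= len(domains) <= 64:
            problems.append(f"{key}: must hold 1-64 domains")
        seen = set()
        for index, domain in enumerate(domains):
            problem = check_domain(domain, entry["name"])
            if problem is None and domain in seen:
                problem = "duplicate"
            seen.add(domain)
            if problem:
                problems.append(f"{key}.{index}: {problem}")
    return problems
```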

The session re-checks the config when it first initializes the tool; if a previously accepted setting is no longer valid it emits `session.error` and goes `idle` without retrying. Fix via a session tools update (`shared/managed-agents-core.md` -> Updating the agent configuration mid-session), update the agent too so new sessions get the fix, then send a new `user.message`.

**Multiagent layering** (see `shared/managed-agents-multiagent.md`): every list on the path to a thread applies at once - a roster agent is bound by its own lists, by those of every agent that called it, and by the coordinator's *current* lists. Allow-lists intersect and block-lists union, so a roster agent can narrow but never widen. Disjoint allow-lists leave the tool available but every call fails `url_not_allowed` (the tool description tells the model) - keep roster allow-lists inside the coordinator's. `max_content_tokens` and `user_location` are **not** combined: own value -> caller's -> coordinator's. `{"type": "self"}` entries follow the coordinator. The outcome grader (`shared/managed-agents-outcomes.md`) runs without the web tools. Updating an idle session's tools changes the coordinator's lists for every thread from its next turn; a roster agent's own lists stay as defined at session create.
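
The two layering rules can be modeled side by side. A minimal sketch (Python 3.9+), assuming `chain` holds one tool's `configs` entry per agent, ordered own -> callers -> coordinator; the helpers are hypothetical and `web_search` path suffixes are ignored.

```python
from urllib.parse import urlsplit


def covers(domain: str, host: str) -> bool:
    """A listed domain covers itself and its subdomains."""
    domain = domain.lower().removesuffix("/")
    return host == domain or host.endswith("." + domain)


def reachable(url: str, chain: list) -> bool:
    """Hypothetical model: allow-lists intersect, block-lists union."""
    host = urlsplit(url).hostname or ""  # .hostname is already lowercase
    for config in chain:
        allowed = config.get("allowed_domains")
        if allowed and not any(covers(d, host) for d in allowed):
            return False
        if any(covers(d, host) for d in config.get("blocked_domains") or []):
            return False
    return True


def inherited(chain: list, field: str):
    """Non-list settings are not combined: the nearest value wins."""
    return next((c[field] for c in chain if c.get(field) is not None), None)


chain = [
    {"allowed_domains": ["docs.example.com", "arxiv.org"]},              # roster agent
    {"allowed_domains": ["example.com"], "max_content_tokens": 50000},   # coordinator
]
print(reachable("https://docs.example.com/guide", chain))  # True
print(reachable("https://arxiv.org/", chain))              # False
print(inherited(chain, "max_content_tokens"))              # 50000
```

`arxiv.org` is unreachable because the roster agent cannot widen the coordinator's list.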

**vs. the Messages API web search / web fetch server tools:** same `allowed_domains` / `blocked_domains` vocabulary, but with a 64-entry cap, no path on `web_fetch` domains, and no `max_uses`, `citations`, or `cache_control`. When you migrate from the Messages API, the domain lists move from each request to a one-time setting on the agent.

### Custom Tools (Client-Side)

Custom tools are executed by **your application**, not Anthropic. The flow:

1. The session emits an `agent.custom_tool_use` event with the tool's inputs.
2. Check its `evaluated_permission`. If it's `ask`, send a `user.tool_confirmation`. Run the tool only if it's `allow`, or after your approval in the `ask` case, and send a `user.custom_tool_result`. Don't run a denied call or send a result for it. On Amazon Bedrock and on a self-hosted Claude Managed Agents server, set `permission_policy` on at least one custom tool of the agent. Otherwise, its `agent.custom_tool_use` events have no `evaluated_permission`.
3. Once every blocking call is resolved, the session continues (with async tools it can stay `running` meanwhile: `shared/managed-agents-async-tools.md`).
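
Step 2 can be sketched as a single handler. The `approve`, `run`, and `send` callbacks are hypothetical, the result's `custom_tool_use_id` and `content` fields are assumptions to check against the event reference, and raising on a missing `evaluated_permission` is this sketch's own conservative choice.

```python
from typing import Callable


def handle_custom_call(
    event: dict,
    approve: Callable[[dict], bool],  # hypothetical: ask a person or a rule
    run: Callable[[str, dict], str],  # hypothetical: execute the tool locally
    send: Callable[[dict], None],     # hypothetical: post one event to the session
) -> None:
    permission = event.get("evaluated_permission")
    if permission == "deny":
        return  # never run a denied call, and send no result for it
    if permission == "ask":
        approved = approve(event)
        send({
            "type": "user.tool_confirmation",
            "tool_use_id": event["id"],
            "result": "allow" if approved else "deny",
        })
        if not approved:
            return
    elif permission != "allow":
        raise ValueError("no usable evaluated_permission; set permission_policy on a custom tool")
    output = run(event["name"], event["input"])
    send({
        "type": "user.custom_tool_result",
        # Assumption: these two field names and the text-block shape.
        "custom_tool_use_id": event["id"],
        "content": [{"type": "text", "text": output}],
    })
```

This version runs the tool right after sending its confirmation, without waiting for the server's echo, so it can still run a call that an interrupt closed.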

**Permission policy.** A custom tool takes its own `permission_policy`, beside `input_schema`: `always_allow` (the default), `always_ask`, or `auto` (§ Permission Policies). **Recommendation:** set `auto` on each new custom tool whose client follows step 2, and `always_ask` where a person must approve, where you can't undo the tool's effects, or where relayed end-user text alone should not make it run. `auto` relies on the tool's name and description, so describe what the tool changes. Leave an existing tool's policy as it is unless the user asks.

- **After an approval**, send the `user.tool_confirmation`, then run the tool and send its `user.custom_tool_result`. A client that does only this still runs a call that an interrupt closed while someone was approving it. For a client that real users depend on, run the tool only once the server echoes your `allow` on the stream, as the reference loop does: a closed call's confirmation still returns 200, but gets no echo. The echo can wait for the turn's earlier calls, so answer those without waiting for it. In `events.list()`, count a confirmation only if it has a `processed_at`. Skip any call that closed before you ran it: a closed call shows a result that you didn't send, or its thread has ended.
- **When you reconnect to a paused session**, `stop_reason.event_ids` on the latest `session.status_idle` lists the calls to answer. A call you already approved still shows `ask`, so check the session's events for your confirmation and send only its result. Skip a call if its thread has terminated or already shows a result that you didn't send. With async tools, the latest idle might not list a waiting call (`shared/managed-agents-async-tools.md`).
- **SDK runners.** Before you set `auto` or `always_ask` on a tool that the SDKs' session tool runner or environment worker serves, move to the latest SDK: an older one can run every call, even a denied one. The latest holds an `ask` until your code sends its `user.tool_confirmation`. The new fields' types need that release too.
- **Updates replace `tools`.** An update that sends a custom tool without its `permission_policy` silently resets it to the default, so send it again. To tell whether an agent needs an update, compare only the fields that you set: a read can hold fields and defaults that you never sent.
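
Two of these rules, reconnecting and comparing before an update, can be sketched as pure functions. Both helpers are hypothetical; the sketch assumes `events` are plain dicts in chronological order and that you compute `closed_ids` yourself (terminated thread, or a result you didn't send).

```python
def plan_reconnect(events: list, closed_ids: set) -> dict:
    """Map each pending custom tool call to "run", "confirm", "wait", or "skip"."""
    idles = [e for e in events if e["type"] == "session.status_idle"]
    if not idles:
        return {}
    pending = (idles[-1].get("stop_reason") or {}).get("event_ids") or []
    calls = {e["id"]: e for e in events if e["type"] == "agent.custom_tool_use"}
    sent = [e for e in events if e["type"] == "user.tool_confirmation"]
    answered = {}
    for confirmation in sent:
        # Count a confirmation only once processed; keep the first one per call.
        if confirmation.get("processed_at"):
            answered.setdefault(confirmation["tool_use_id"], confirmation["result"])
    unprocessed = {c["tool_use_id"] for c in sent} - answered.keys()

    plan = {}
    for call_id in pending:
        if call_id not in calls:
            continue  # not a custom tool call
        permission = calls[call_id].get("evaluated_permission")
        if call_id in closed_ids or answered.get(call_id) == "deny":
            plan[call_id] = "skip"
        elif permission == "allow" or answered.get(call_id) == "allow":
            plan[call_id] = "run"  # an approved call still shows "ask"
        elif permission == "ask":
            # Assumption: wait on a confirmation already sent instead of resending.
            plan[call_id] = "wait" if call_id in unprocessed else "confirm"
        else:
            plan[call_id] = "skip"
    return plan


def matches(desired, actual) -> bool:
    """True if `actual` holds every field you set; extra server fields are ignored."""
    if isinstance(desired, dict):
        return isinstance(actual, dict) and all(
            key in actual and matches(value, actual[key]) for key, value in desired.items()
        )
    if isinstance(desired, list):
        # List items are matched in any order.
        return (
            isinstance(actual, list)
            and len(desired) == len(actual)
            and all(any(matches(d, a) for a in actual) for d in desired)
        )
    return desired == actual
```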

**In Python, TypeScript and Go, the SDK's session tool runner can run the calls for you** (`{lang}/managed-agents/README.md`). It skips denied and closed calls, serves subagents, reconnects and retries its sends.

- Your own event loop still allows or denies each `ask`, which `auto` can return too.
- Give it every custom tool that this client answers. On a cloud environment, never give it the agent toolset: the sandbox's commands would also run on your machine.
- A call gets 325 seconds (Go's `ToolTimeout` changes that). Calls run one at a time, so with async tools or subagents raise `max_concurrent_calls` if your tools can overlap.
- It acts on a call's first confirmation, whoever sent it, so keep API credentials out of the agent's reach; otherwise the agent can approve its own call (`shared/managed-agents-async-tools.md` -> Scripts can answer calls too). A tool that was running when the process died runs again, so make your tools safe to repeat.
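
One common way to make a tool safe to repeat is to key its write on an idempotency key. This sketch assumes the tool can see an ID that stays the same when the call runs again (such as the call's event ID); the `tickets` table and both functions are hypothetical.

```python
import sqlite3


def open_store(path: str = ":memory:") -> sqlite3.Connection:
    db = sqlite3.connect(path)
    db.execute(
        "CREATE TABLE IF NOT EXISTS tickets ("
        "id INTEGER PRIMARY KEY, call_id TEXT NOT NULL UNIQUE, title TEXT NOT NULL)"
    )
    return db


def create_ticket(db: sqlite3.Connection, call_id: str, title: str) -> int:
    """Hypothetical tool. Assumption: call_id is stable across re-runs."""
    with db:  # commits on success, rolls back on error
        # The key and the effect are one row, so a repeat inserts nothing new.
        db.execute(
            "INSERT OR IGNORE INTO tickets (call_id, title) VALUES (?, ?)",
            (call_id, title),
        )
    row = db.execute("SELECT id FROM tickets WHERE call_id = ?", (call_id,)).fetchone()
    return row[0]
```

Writing the key and the effect together matters: recording "done" in a separate step leaves a window in which a crash still repeats the effect.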

For a client that real users depend on, use the runner if no call needs approval. With approvals (`auto` or `always_ask`), for longer calls, or in another language, start from "Reference: Custom Tool Loop" in `python/managed-agents/README.md` or `typescript/managed-agents/README.md`. For a session that starts workflow runs, use `shared/managed-agents-multiagent.md` -> "A loop that follows runs".

A custom tool's name can't start with `mcp__` or `ant__` or match a built-in agent tool's name (400). An agent that already stores an `ant__` tool accepts only an update whose `tools` omits it, and a new session that would run with such a tool is refused (400).

```json
{
  "tools": [
    {
      "type": "custom",
      "name": "get_weather",
      "description": "Fetch current weather for a city.",
      "input_schema": {
        "type": "object",
        "properties": {
          "city": { "type": "string", "description": "City name" }
        },
        "required": ["city"]
      },
      "permission_policy": { "type": "auto" }
    }
  ]
}
```
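
Building definitions through one function can enforce the naming rules and ensure `permission_policy` is sent on every update. A minimal sketch; `custom_tool` is a hypothetical helper.

```python
BUILTIN_NAMES = {"bash", "read", "write", "edit", "glob", "grep", "web_fetch", "web_search"}
POLICIES = {"always_allow", "always_ask", "auto"}


def custom_tool(name: str, description: str, input_schema: dict, policy: str) -> dict:
    """Hypothetical builder for one custom tool definition."""
    if name.startswith(("mcp__", "ant__")) or name in BUILTIN_NAMES:
        raise ValueError(f"reserved tool name: {name}")
    if policy not in POLICIES:
        raise ValueError(f"unknown policy: {policy}")
    return {
        "type": "custom",
        "name": name,
        "description": description,
        "input_schema": input_schema,
        # Always included, so an update cannot reset it to the default.
        "permission_policy": {"type": policy},
    }
```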

### MCP Servers

MCP (Model Context Protocol) servers expose standardized third-party capabilities (e.g. Asana, GitHub, Linear). **Configuration is split across agent and vault:**

1. **Agent creation** declares which servers to connect to (`type`, `name`, `url`). The agent's `mcp_servers` array has no auth field.
2. **Vault** stores the credentials (`mcp_oauth` or `static_bearer`). Attach it via `vault_ids` on session create.

This keeps secrets out of reusable agent definitions. Each vault credential is tied to one MCP server URL; Anthropic matches credentials to servers by URL.

**Agent side - declare servers (no auth):**

| Field | Required | Description |
|---|---|---|
| `type` | Yes | `"url"` |
| `name` | Yes | Unique name - referenced by `mcp_toolset.mcp_server_name` |
| `url` | Yes | The MCP server's endpoint URL (Streamable HTTP transport) |

```json
{
  "mcp_servers": [
    { "type": "url", "name": "linear", "url": "https://mcp.linear.app/mcp" }
  ],
  "tools": [
    { "type": "mcp_toolset", "mcp_server_name": "linear" }
  ]
}
```

**Session side - attach vault:**

```json
{
  "agent": "agent_abc123",
  "environment_id": "env_abc123",
  "vault_ids": ["vlt_abc123"]
}
```

> Tip: **Per-tool enablement:** `mcp_toolset` accepts `default_config: {enabled: false}` + `configs: [{name, enabled: true}]` for an allowlist pattern. MCP `configs` entries take **only** `name` (the bare tool name as the server reports it), `enabled`, and `permission_policy` - no `type` field and none of the web settings that `web_search` / `web_fetch` accept in the agent toolset.
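
A sketch of that allowlist pattern; `mcp_allowlist` and the tool names `list_issues` / `get_issue` are hypothetical, so use the names your server reports. It sets no policy, on the assumption that the enabled tools then keep the `always_ask` default.

```python
def mcp_allowlist(server_name: str, tool_names: list) -> dict:
    """Hypothetical builder: disable every tool on the server, then opt in by name."""
    return {
        "type": "mcp_toolset",
        "mcp_server_name": server_name,
        # Assumption: with no permission_policy set, always_ask still applies.
        "default_config": {"enabled": False},
        # MCP entries take no "type" field and no web settings.
        "configs": [{"name": name, "enabled": True} for name in tool_names],
    }


# Hypothetical tool names.
linear_tools = mcp_allowlist("linear", ["list_issues", "get_issue"])
```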

> Tip: **Changing tools/MCP servers on a running session:** `sessions.update()` can replace `agent.tools` and `agent.mcp_servers` while the session is `idle` - a session-local override that doesn't touch the agent object. `vault_ids` is create-only. See `shared/managed-agents-core.md` -> Updating the agent configuration mid-session.

**Large tool outputs.** If a tool returns more than **100,000 characters (roughly 25,000 tokens)**, the output is automatically offloaded to a file in the sandbox - the agent receives a truncated preview plus the file path and can `read` the full content. No configuration required. The threshold is in *characters*, not tokens, and applies to built-in agent tools as well as MCP tools.

**Invalid vault credentials don't block session creation.** If a vault credential is invalid for a declared MCP server, the session still creates successfully; a `session.error` event describes the MCP auth failure, and auth retries on the next `session.status_idle` -> `session.status_running` transition.

> Warning: **MCP auth tokens != REST API tokens.** Hosted MCP servers (`mcp.notion.com`, `mcp.linear.app`, etc.) typically require **OAuth bearer tokens**, not the service's native API keys. A Notion `ntn_` integration token authenticates against Notion's REST API but will **not** work as a vault credential for the Notion MCP server. These are different auth systems.

### Vaults - the credential store

**Vaults** store credentials that Anthropic manages on your behalf. Two credential categories:

- **MCP credentials** (`mcp_oauth`, `static_bearer`) - keyed by `mcp_server_url`. When the agent connects to a server at that URL, the token is injected automatically. **Matching is normalized, not byte-exact:** scheme and host are lowercased, and default ports and trailing slashes are stripped, so host casing, an explicit default port, or a trailing slash won't break the match. A different path, subdomain, or *non-default* port will. If nothing matches, the connection is attempted unauthenticated. `mcp_oauth` tokens are auto-refreshed via the standard OAuth 2.0 `refresh_token` grant. MCP credentials are the only way to authenticate to MCP servers.
- **Environment variables** (`environment_variable`) - keyed by `secret_name` (the env var name). The sandbox sees only an **opaque placeholder**; the real secret is substituted into the outbound request **at egress**. Use this for any service that authenticates through an environment variable: CLIs, SDKs, or direct `curl` calls from the `bash` tool, as long as the client sends the secret verbatim in the request (see the caveats below).
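
Because an unmatched MCP credential falls back to an unauthenticated connection, it can be worth comparing the URLs before creating a session. This sketch models the matching rule described for MCP credentials; the helpers are hypothetical.

```python
from urllib.parse import urlsplit

DEFAULT_PORTS = {"http": 80, "https": 443}


def normalize(url: str) -> tuple:
    """Hypothetical model of credential URL normalization."""
    parts = urlsplit(url)  # .scheme and .hostname come back lowercased
    port = None if parts.port == DEFAULT_PORTS.get(parts.scheme) else parts.port
    # A different path, subdomain, or non-default port breaks the match.
    return (parts.scheme, parts.hostname, port, parts.path.rstrip("/"), parts.query)


def credential_matches(server_url: str, mcp_server_url: str) -> bool:
    return normalize(server_url) == normalize(mcp_server_url)


print(credential_matches("https://mcp.linear.app/mcp", "https://MCP.Linear.app:443/mcp/"))  # True
print(credential_matches("https://mcp.linear.app/mcp", "https://mcp.linear.app:8443/mcp"))  # False
```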

Secret fields you supply (`token`, `access_token`, `refresh_token`, `client_secret`, `secret_value`) are write-only - never returned in API responses.

#### Credentials and the sandbox

Vaulted credentials **are never placed in the sandbox**. This is a deliberate security boundary - code running in the sandbox (including anything the agent writes) cannot read a vaulted credential, even under prompt injection, unless a service sends it back. An endpoint that echoes request headers would do that, and responses reach the sandbox unredacted, so allow only hosts you trust. Credentials are injected by Anthropic-side proxies **after** a request leaves the sandbox:

- **MCP tool calls** are routed through an Anthropic-side proxy that fetches the credential from the vault and adds it to the outbound request.
- **Git operations on attached GitHub repositories** (`git pull`, `git push`, GitHub REST calls) are routed through a git proxy that injects the `github_repository` resource's `authorization_token` the same way.
- **Environment-variable credentials** appear in the sandbox as an opaque placeholder; the real value replaces the placeholder at egress, on requests to the credential's allowed hosts only. Substitution covers request **headers and body only** - a secret embedded in the **URL path** is never substituted, so path-secret endpoints (e.g. Slack incoming-webhook URLs) can't be vaulted; use header-based auth instead (for Slack: a bot token in `Authorization` via `chat.postMessage`).

**When vault credentials don't fit** (e.g. self-hosted sandboxes - `environment_variable` is not yet supported there), **register a custom tool:** the agent emits an allowed `agent.custom_tool_use`, your orchestrator (which already holds the credential) executes the call and returns `user.custom_tool_result` over the same authenticated event stream. No public endpoint is exposed; the sandbox never sees the secret. See `shared/managed-agents-client-patterns.md` -> Pattern 9.

**Do not put API keys in the system prompt or user messages as a workaround** - they persist in the session's event history.

> Formerly known internally as TATs (Tool/Tenant Access Tokens).

**Flow:**

1. Create a vault (`client.beta.vaults.create(...)`) - one per tenant/user, or one shared, depending on your model
2. Add credentials to it (`client.beta.vaults.credentials.create(...)`) - MCP credentials are keyed by MCP server URL; environment-variable credentials by `secret_name`
3. Reference the vault on session create via `vault_ids: ["vlt_..."]`
4. Anthropic auto-refreshes OAuth tokens before they expire and substitutes secrets at runtime

**MCP OAuth credential shape**:

```json
{
  "display_name": "Notion (workspace-foo)",
  "auth": {
    "type": "mcp_oauth",
    "mcp_server_url": "https://mcp.notion.com/mcp",
    "access_token": "<current access token>",
    "expires_at": "2026-04-02T14:00:00Z",
    "refresh": {
      "refresh_token": "<refresh token>",
      "client_id": "<your OAuth client_id>",
      "token_endpoint": "https://api.notion.com/v1/oauth/token",
      "token_endpoint_auth": { "type": "none" }
    }
  }
}
```

The `refresh` block is what enables auto-refresh - `token_endpoint` is where Anthropic posts the `refresh_token` grant. `token_endpoint_auth` is a discriminated union:

| `type` | Shape | Use when |
|---|---|---|
| `"none"` | `{type: "none"}` | Public OAuth client (no secret) |
| `"client_secret_basic"` | `{type: "client_secret_basic", client_secret: "..."}` | Confidential client, secret via HTTP Basic auth |
| `"client_secret_post"` | `{type: "client_secret_post", client_secret: "..."}` | Confidential client, secret in request body |

Omit `refresh` entirely if you only have an access token with no refresh capability - the credential works until the token expires, and the agent then loses access.
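
A small sketch that builds the `auth` object from the shape and union above, including the no-`refresh` case. The helper names and the local `ValueError` checks are illustrative assumptions, not SDK features.

```python
from typing import Optional


def token_endpoint_auth(kind: str, client_secret: Optional[str] = None) -> dict:
    """Hypothetical helper: build one variant of the discriminated union."""
    if kind == "none":
        return {"type": "none"}  # public client, no secret
    if kind in ("client_secret_basic", "client_secret_post"):
        if not client_secret:
            raise ValueError(f"{kind} requires a client_secret")
        return {"type": kind, "client_secret": client_secret}
    raise ValueError(f"unknown token_endpoint_auth type: {kind}")


def mcp_oauth_auth(server_url: str, access_token: str, expires_at: str,
                   refresh: Optional[dict] = None) -> dict:
    """Hypothetical helper: the refresh key is left out when there is nothing to refresh with."""
    auth = {
        "type": "mcp_oauth",
        "mcp_server_url": server_url,
        "access_token": access_token,
        "expires_at": expires_at,
    }
    if refresh is not None:
        auth["refresh"] = refresh
    return auth


# Confidential client that sends its secret via HTTP Basic auth.
auth = mcp_oauth_auth(
    "https://mcp.notion.com/mcp",
    "<current access token>",
    "2026-04-02T14:00:00Z",
    refresh={
        "refresh_token": "<refresh token>",
        "client_id": "<your OAuth client_id>",
        "token_endpoint": "https://api.notion.com/v1/oauth/token",
        "token_endpoint_auth": token_endpoint_auth("client_secret_basic", "<client secret>"),
    },
)
```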

> Tip: **Getting an OAuth token.** How you obtain the initial access and refresh tokens depends on the MCP server - consult its documentation. Once you have them, store them in a vault credential using the shape above; Anthropic auto-refreshes via the `refresh.token_endpoint` from there.

**Environment-variable credential shape**:

```json
{
  "display_name": "Notion API key for sandbox",
  "auth": {
    "type": "environment_variable",
    "secret_name": "NOTION_API_KEY",
    "secret_value": "ntn_your-secret-here",
    "networking": {
      "type": "limited",
      "allowed_hosts": ["api.notion.com"]
    },
    "injection_location": { "header": true, "body": false }
  }
}
```

`networking` controls which outbound hosts the secret can be substituted for. It is either `{"type": "limited", "allowed_hosts": [...]}` or, if you can't enumerate the domains in advance, `{"type": "unrestricted"}`. `limited` is strongly recommended: it prevents the key from ever being sent to unauthorized hosts.

**`injection_location`** (optional, sibling of `networking`) controls **where** in the outbound request the secret is substituted - `{header: bool, body: bool}`. It is independent of `allowed_hosts`: `allowed_hosts` scopes *which hosts* a substituted request can target, while `injection_location` scopes *which parts of the request* receive the secret across all of those hosts. Most services read an API key from a request header, so `{"header": true}` is usually sufficient and is the narrower configuration - request bodies are often assembled from content the agent is working with, which makes the body the broader exposure surface. A placeholder in a disabled location is **neither substituted nor stripped** - the literal opaque placeholder string is sent to the third party in that location.
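
A toy model of how the host scope and the location scope combine at egress. It is not Anthropic's implementation: plain string replacement and the placeholder format are the toy's own simplifications.

```python
from urllib.parse import urlsplit


def substitute_at_egress(url, headers, body, placeholder, secret,
                         allowed_hosts, injection_location):
    """Toy model: return the (url, headers, body) the third party would receive."""
    # Host scope (bare hostname or "*." wildcard). Other hosts never get the secret.
    host = urlsplit(url).hostname or ""
    if not any(host == h or (h.startswith("*.") and host.endswith(h[1:])) for h in allowed_hosts):
        return url, headers, body
    # Location scope: disabled locations keep the literal placeholder.
    if injection_location["header"]:
        headers = {k: v.replace(placeholder, secret) for k, v in headers.items()}
    if injection_location["body"]:
        body = body.replace(placeholder, secret)
    return url, headers, body  # the URL is never rewritten


PH = "<placeholder>"  # hypothetical placeholder format
url, headers, body = substitute_at_egress(
    "https://api.notion.com/v1/pages",
    {"Authorization": f"Bearer {PH}"},
    f"key={PH}",
    PH, "ntn_real", {"api.notion.com"}, {"header": True, "body": False},
)
print(headers["Authorization"])  # Bearer ntn_real
print(body)                      # key=<placeholder>
```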

| Operation | `injection_location` semantics |
|---|---|
| Create credential | Omit the field entirely -> both locations enabled. Provide the object -> any field you omit defaults to `false` (`{"header": true}` creates a header-only credential). |
| Update credential | Fields **merge individually** - `{"body": false}` disables body substitution and leaves `header` unchanged. For a running session, the update takes effect on the session's next operation. |

A credential must have at least one location enabled; a create or update that would disable both returns 400, as does explicit `null` for the object or either field (omit instead). The response always returns both fields with their resolved values.
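
The create and update rules differ only in the base the requested fields are merged onto. A minimal local sketch of that resolution; the function names are hypothetical and `ValueError` stands in for the API's 400.

```python
OMITTED = object()  # distinguishes "field not sent" from an explicit null (None)


def _merge(base: dict, requested) -> dict:
    # Explicit null for the object or for either field is rejected.
    if requested is None or None in requested.values():
        raise ValueError("400: omit the field instead of sending null")
    resolved = {**base, **requested}
    if not (resolved["header"] or resolved["body"]):
        raise ValueError("400: at least one location must stay enabled")
    return resolved


def resolve_create(requested=OMITTED) -> dict:
    if requested is OMITTED:
        return {"header": True, "body": True}  # omitted entirely -> both enabled
    return _merge({"header": False, "body": False}, requested)  # omitted fields -> false


def resolve_update(current: dict, requested=OMITTED) -> dict:
    if requested is OMITTED:
        return dict(current)
    return _merge(current, requested)  # fields merge individually


print(resolve_create({"header": True}))                   # {'header': True, 'body': False}
print(resolve_update(resolve_create(), {"body": False}))  # {'header': True, 'body': False}
```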

> Warning: **Credentials created in the Console are header-only by default** - unlike the API, where omitting the field enables both. If your client sends the secret in the request body (e.g. an API that reads the key from a form or JSON field), the placeholder passes through literally and the service rejects it with its own authentication error. Tick body injection in the Console form, or update the existing credential (`POST`) with `{"injection_location": {"body": true}}` - updates merge per field, so header substitution stays enabled.

> Warning: **Two networking layers, both required.** `networking.allowed_hosts` on the credential controls which requests *use the secret*, not which requests are *allowed*. The agent must also be able to reach the domain at the **environment level** (`unrestricted`, or the host listed in the environment's `allowed_hosts` - see `shared/managed-agents-environments.md`). A domain missing from either layer means the secret-substituted request fails.
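
A quick pre-flight check can tell you which layer is missing a host. The environment's networking config has the same `type` / `allowed_hosts` fields as the credential's; the helper names are hypothetical.

```python
def host_permitted(networking: dict, host: str) -> bool:
    # A bare hostname matches that exact host; "*.example.com" matches its subdomains.
    if networking["type"] == "unrestricted":
        return True
    return any(
        host == entry or (entry.startswith("*.") and host.endswith(entry[1:]))
        for entry in networking.get("allowed_hosts", [])
    )


def diagnose(host: str, environment: dict, credential: dict) -> str:
    """Report which layer, if any, would break a secret-substituted request."""
    if not host_permitted(environment, host):
        return "environment: host is unreachable"
    if not host_permitted(credential, host):
        return "credential: secret is not substituted"
    return "ok"


credential = {"type": "limited", "allowed_hosts": ["api.notion.com"]}
environment = {"type": "limited", "allowed_hosts": []}
print(diagnose("api.notion.com", environment, credential))  # environment: host is unreachable
```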

> Warning: **Client-side caveats.** Substitution happens at egress, not inside the sandbox, and is outbound only:
>
> - **Local format checks.** Clients that validate the credential *format* before making a network request (e.g. a CLI that checks the key starts with `sk-`) see the opaque placeholder and may fail at startup. If a client rejects the credential before any network call, that's why.
> - **Request signing.** A client that computes a request signature from the secret (AWS SigV4, for example) signs with the placeholder, and the service rejects the request.
> - **Token exchange.** A client that exchanges the secret for a session token (an OAuth client-credentials grant) receives that token in the sandbox unredacted: do such exchanges yourself and store the resulting token in the vault instead.
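
The signing failure is easy to reproduce. This sketch uses a plain HMAC-SHA256 as a stand-in for a full scheme such as SigV4; the placeholder, secret, and message values are made up for illustration.

```python
import hashlib
import hmac


def sign(secret: str, message: str) -> str:
    return hmac.new(secret.encode(), message.encode(), hashlib.sha256).hexdigest()


PLACEHOLDER = "<opaque-placeholder>"  # hypothetical: what the sandbox sees
REAL_SECRET = "real-secret"           # hypothetical: what the service holds
message = "GET /v1/items"

# The client signs inside the sandbox, so it signs with the placeholder.
client_signature = sign(PLACEHOLDER, message)

# At egress there is nothing to swap: a hex digest does not contain the placeholder text.
sent_signature = client_signature.replace(PLACEHOLDER, REAL_SECRET)

# The service recomputes the signature with the real secret and compares.
accepted = hmac.compare_digest(sent_signature, sign(REAL_SECRET, message))
print(accepted)  # False
```

Substitution only works when the secret travels verbatim; once it has been transformed (hashed or signed), there is no placeholder left to replace.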

> Tip: **Scope the key minimally.** The agent can do anything the key allows; a key with broader permissions than the task needs increases the blast radius if the agent behaves unexpectedly.

**Not supported with self-hosted sandboxes** - `environment_variable` credentials require Anthropic-managed egress. See `shared/managed-agents-self-hosted-sandboxes.md`.

**Constraints (all credential types):**

- **Unique key per vault.** `mcp_server_url` (MCP credentials) and `secret_name` (environment-variable credentials) must be unique among active credentials in a vault; duplicates return a 409.
- **Keys are immutable.** Secret values, `display_name`, and (on environment-variable credentials) `injection_location` can be updated; to change `mcp_server_url`, `secret_name`, `token_endpoint`, or `client_id`, archive the credential and create a new one. Archiving purges the secret and frees the key for a replacement.
- **Maximum 20 credentials per vault.**
- Credentials are stored as provided and **not validated until session runtime** - an invalid credential surfaces during the session as an authentication or downstream error; the error is emitted, but the session continues.
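
The first two constraints can be checked client-side before calling the API. A sketch: the helper names are hypothetical.

```python
IMMUTABLE_FIELDS = {"mcp_server_url", "secret_name", "token_endpoint", "client_id"}


def unique_key(auth: dict) -> tuple:
    """The field that must be unique among active credentials in a vault."""
    field = "secret_name" if auth["type"] == "environment_variable" else "mcp_server_url"
    return field, auth[field]


def check_can_add(active: list, new_auth: dict) -> None:
    # `active` is the list of auth objects of the vault's active credentials.
    if unique_key(new_auth) in {unique_key(a) for a in active}:
        raise ValueError("duplicate key (the API would return 409)")


def plan_change(changed_fields: set) -> str:
    """Immutable fields force archive + create; secret values, display_name, and injection_location update in place."""
    return "archive_and_recreate" if changed_fields & IMMUTABLE_FIELDS else "update"


print(plan_change({"secret_value"}))  # update
print(plan_change({"secret_name"}))   # archive_and_recreate
```

Because the key must be unique among active credentials, a replacement that keeps the same key (e.g. only `client_id` changes) has to be created after the old credential is archived.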

**Scoping:** Vaults are workspace-scoped. Anyone with developer+ role in the API workspace can create, read (metadata only - secrets are write-only), and attach vaults. `vault_ids` can be set at session **create** time but not via session update (the SDK docstring says "Not yet supported; requests setting this field are rejected").

---

## Skills

Skills are reusable, filesystem-based resources that give your agent domain-specific expertise: workflows, context, and best practices that turn a general-purpose agent into a specialist. Unlike prompts (conversation-level instructions for one-off tasks), skills load on demand, so you don't have to repeat the same guidance in every conversation.

Skills reach the agent in two ways: **attached** through the agent's `skills` array, or **loaded from a GitHub repository** mounted on the session (see § Skills from a GitHub repository below). The agent uses them automatically when they are relevant to the task. Attached skills come in two types:

| Type | What it is |
|---|---|
| **Pre-built Anthropic skills** | Common document tasks (PowerPoint, Excel, Word, PDF). Reference by name (e.g. `xlsx`). |
| **Custom skills** | Skills you've created in your organization via the Skills API. Reference by `skill_id` + optional `version`. |

**Max 500 skills per session, counted once across all its agents.** Agent creation uses `managed-agents-2026-04-01`; the separate Skills API (for managing custom skill definitions) is out of beta and needs no beta header.

### Enabling skills on a session

Skills are attached to the **agent** definition via `agents.create()`:

```ts
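import Anthropic from "@anthropic-ai/sdk";

const client = new Anthropic(); // reads ANTHROPIC_API_KEY from the environment

const agent = await client.beta.agents.create({
  name: "Financial Agent",
  model: "claude-opus-5-6",
  system: "You are a financial analysis agent.",
  skills: [
    { type: "anthropic", skill_id: "xlsx" }, // pre-built skill, referenced by name
    { type: "custom", skill_id: "skill_abc123", version: "latest" }, // from the Skills API
  ],
});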
```

Python:

```python
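import anthropic

client = anthropic.Anthropic()  # reads ANTHROPIC_API_KEY from the environment

agent = client.beta.agents.create(
    name="Financial Agent",
    model="claude-opus-5-6",
    system="You are a financial analysis agent.",
    skills=[
        {"type": "anthropic", "skill_id": "xlsx"},  # pre-built skill, referenced by name
        {"type": "custom", "skill_id": "skill_abc123", "version": "latest"},  # from the Skills API
    ],
)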
```

**Skill reference fields:**

| Field | Anthropic skill | Custom skill |
|---|---|---|
| `type` | `"anthropic"` | `"custom"` |
| `skill_id` | Skill name (e.g. `"xlsx"`, `"docx"`, `"pptx"`, `"pdf"`) | Skill ID from Skills API (e.g. `"skill_abc123"`) |
| `version` | `"latest"` or a specific version number | `"latest"` or a specific version number |

`version` is optional on **both** kinds and defaults to `"latest"` - it is not custom-skill-only.

### Skills from a GitHub repository

Skills can also live in your codebase. When a session mounts a repository via the `github_repository` resource (see `shared/managed-agents-environments.md` -> GitHub Repositories), the repository's root `.claude/skills` directory is scanned at session start, and each skill found becomes available to the agent: it sees each discovered skill's name, description, and sandbox path, and reads the skill's `SKILL.md` (plus any scripts/resources it ships) when a task matches.

**The agent can discover any skill in `.claude/skills/<skill-name>/`** - one directory level deep at the repository root. The `SKILL.md` format is the same as for uploaded custom skills. Skills in the following locations are not discoverable:

- a bare `.claude/skills/SKILL.md` (no skill directory)
- anything nested deeper (`.claude/skills/tools/code-review/SKILL.md`)
- a `skills/` directory outside `.claude`
- a `.claude/skills` inside a package subdirectory (though those can still surface when the agent reads files under that subtree)
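
To preview what a session would pick up from a local checkout, the discovery rule reduces to a single-level glob. This is an approximation of the platform's scan, not its code; `discoverable_skills` is a hypothetical helper and it lists directory names rather than parsing each `SKILL.md`.

```python
from pathlib import Path


def discoverable_skills(repo_root: str) -> list:
    """Approximate the session-start scan: root .claude/skills, one level deep."""
    skills_dir = Path(repo_root) / ".claude" / "skills"
    # "*/SKILL.md" requires exactly one directory level, so it skips both a bare
    # .claude/skills/SKILL.md and deeper paths such as tools/code-review/SKILL.md.
    return sorted(path.parent.name for path in skills_dir.glob("*/SKILL.md"))
```

Run `discoverable_skills(".")` from the repository root; a skill missing from the result is in a location the scan won't reach.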

> Warning: **Repository skills are agent instructions - treat them as part of your trust boundary.** Anything that can land a commit in a mounted repository (a merged external PR, a compromised dependency, a contributor) can add or edit `.claude/skills/` content. The platform loads that content at session start with no review step, and session tools like `bash` and `web_fetch` give injected instructions real capability. Only mount repositories you trust, and audit `.claude/skills/` before mounting one with external contributors.
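
One way to add your own review step is to record a hash of every file under `.claude/skills/` when it is audited and refuse to mount if anything has been added or changed since. A minimal sketch; the helper names and the idea of a stored manifest are assumptions, not platform features.

```python
import hashlib
from pathlib import Path


def fingerprint_skills(repo_root: str) -> dict:
    """Map each file under .claude/skills (including scripts) to its SHA-256."""
    skills_dir = Path(repo_root) / ".claude" / "skills"
    return {
        path.relative_to(skills_dir).as_posix(): hashlib.sha256(path.read_bytes()).hexdigest()
        for path in sorted(skills_dir.rglob("*"))
        if path.is_file()
    }


def unreviewed_files(reviewed: dict, current: dict) -> list:
    """Files that are new or modified relative to the last audited manifest."""
    return sorted(name for name, digest in current.items() if reviewed.get(name) != digest)
```

The check only helps if it runs against the same commit the session checks out, so pin the resource's `checkout` to the audited commit rather than a moving branch.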

Rules:
- **Cloud sandboxes only** - self-hosted sandboxes don't support `github_repository` resources, so they can't load repository skills.
- **Scanned once, at session start**, from the repository state checked out then (the resource's `checkout` branch/commit, else the default branch). Commits pushed mid-session are not picked up - start a new session for updated skills. Repositories added to a *running* session are not scanned either.
- **Coexists with attached skills.** If a repository skill shares a name with an attached skill (or a skill from another mounted repo), both are available, each announced with its own path.

### Skills API

| Operation             | Method   | Path                                            |
| --------------------- | -------- | ----------------------------------------------- |
| Create Skill          | `POST`   | `/v1/skills`                                    |
| List Skills           | `GET`    | `/v1/skills`                                    |
| Get Skill             | `GET`    | `/v1/skills/{id}`                               |
| Delete Skill          | `DELETE` | `/v1/skills/{id}`                               |
| Create Version        | `POST`   | `/v1/skills/{id}/versions`                      |
| List Versions         | `GET`    | `/v1/skills/{id}/versions`                      |
| Get Version           | `GET`    | `/v1/skills/{id}/versions/{version}`            |
| Delete Version        | `DELETE` | `/v1/skills/{id}/versions/{version}`            |
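
For the `GET` and `DELETE` rows, a raw request needs only the path and the usual API headers (no beta header). A sketch using the `https://api.anthropic.com` base URL and the `x-api-key` / `anthropic-version: 2026-10-21` headers, which this table does not specify; `skills_request` is a hypothetical helper, and the `POST` rows additionally need a request body not shown here.

```python
import urllib.request
from urllib.parse import quote

BASE_URL = "https://api.anthropic.com"


def skills_request(method: str, *segments: str, api_key: str) -> urllib.request.Request:
    """Build a body-less Skills API request under /v1/skills."""
    path = "/".join(["/v1/skills", *(quote(s, safe="") for s in segments)])
    return urllib.request.Request(
        BASE_URL + path,
        headers={"x-api-key": api_key, "anthropic-version": "2026-10-21"},
        method=method,
    )


# List Versions: GET /v1/skills/{id}/versions
request = skills_request("GET", "skill_abc123", "versions", api_key="<api key>")
print(request.full_url)  # https://api.anthropic.com/v1/skills/skill_abc123/versions
```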

