# Managed Agents - Webhooks

Anthropic can POST to your HTTPS endpoint when a Managed Agents resource changes state - an alternative to holding an SSE stream or polling. Payloads are **thin** (event type + resource IDs only); on receipt, fetch the resource for current state. Every delivery is HMAC-signed.

> **Direction matters.** This page covers *Anthropic -> you* notifications about resource state (sessions, vaults, agents, deployments, environments, memory stores). It does **not** cover *third-party -> you* webhooks that *trigger* a session (e.g. a GitHub push handler that calls `sessions.create()`) - that's ordinary application code on your side with no Anthropic-specific wire format.

---

## Register an endpoint (Console only)

Console -> **Manage -> Webhooks**. There is no programmatic endpoint-management API yet. Secret rotation is supported from the same page.

| Field | Constraint |
|---|---|
| URL | HTTPS on port 443, publicly resolvable hostname |
| Event types | Subscribe per `data.type` - an endpoint receives only the types it is subscribed to |
| Signing secret | `whsec_`-prefixed, 32 bytes, **shown once at creation** - store it |
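
A local pre-flight check can catch a bad URL before you register it. A minimal sketch: `check_webhook_url` and `resolve_ips` are hypothetical helpers, and treating Python's `is_global` as "public" is an assumption that may not match Anthropic's check exactly.

```python
import ipaddress
import socket
from urllib.parse import urlsplit


def resolve_ips(host):
    # Hypothetical helper: every address the hostname resolves to from this machine.
    infos = socket.getaddrinfo(host, 443, type=socket.SOCK_STREAM)
    return {info[4][0] for info in infos}


def check_webhook_url(url, resolve=resolve_ips):
    """Hypothetical helper: list constraint violations (empty list = looks OK)."""
    parts = urlsplit(url)
    problems = []
    if parts.scheme != "https":
        problems.append("scheme must be https")
    if parts.port not in (None, 443):  # None means the scheme's default port
        problems.append("port must be 443")
    if not parts.hostname:
        return problems + ["missing hostname"]
    try:
        addresses = resolve(parts.hostname)
    except socket.gaierror:
        return problems + ["hostname does not resolve"]
    for ip in sorted(addresses):
        # Assumption: is_global approximates "public address".
        if not ipaddress.ip_address(ip).is_global:
            problems.append(f"resolves to non-public address {ip}")
    return problems
```

Run it from outside your network: internal DNS can return different addresses than a public resolver does.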

---

## Verify the signature

Every delivery carries the `webhook-id`, `webhook-timestamp`, and `webhook-signature` headers. **Use the SDK's `client.beta.webhooks.unwrap()`** - it verifies the signature, rejects payloads more than ~5 minutes old, and returns the parsed event. It reads the `whsec_` secret from `ANTHROPIC_WEBHOOK_SIGNING_KEY`. Pass the headers through untouched; don't hand-roll verification against a single `X-Webhook-Signature` header, which is not the wire format.

```python
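import anthropic
from flask import Flask, request

client = anthropic.Anthropic()  # reads ANTHROPIC_WEBHOOK_SIGNING_KEY from env
app = Flask(__name__)

# In-memory for brevity; use a shared, persistent store across workers and restarts.
seen_event_ids: set[str] = set()


def notify_user(session):  # hypothetical placeholder for your own logic
    app.logger.info("session idle: %s", session)


def alert_oncall(vault_credential_id):  # hypothetical placeholder for your own logic
    app.logger.error("credential refresh failed: %s", vault_credential_id)


@app.route("/webhook", methods=["POST"])
def webhook():
    try:
        event = client.beta.webhooks.unwrap(
            request.get_data(as_text=True),  # raw body, not re-serialized JSON
            headers=dict(request.headers),
        )
    except Exception:
        return "invalid signature", 400

    if event.id in seen_event_ids:  # dedupe retries - id is per-event, not per-delivery
        return "", 204

    data = event.data
    match data.type:  # match/case needs Python 3.10+
        case "session.status_idled":
            session = client.beta.sessions.retrieve(data.session_id)
            notify_user(session)
        case "vault_credential.refresh_failed":
            alert_oncall(data.vault_credential_id)

    # Mark as seen only after handling succeeds; if a handler raises, the 500
    # response triggers a retry that must not be skipped as a duplicate.
    seen_event_ids.add(event.id)
    return "", 204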
```

Pass the **raw request body** to `unwrap()` - parsing it first (Express `.json()`, Flask `.get_json()`) and re-serializing the result changes the bytes and breaks the MAC. For other languages, look up the `beta.webhooks.unwrap` binding in `{lang}/managed-agents/README.md` or the SDK repo (`shared/live-sources.md`); don't hand-roll verification.
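
To see why the raw bytes matter, this sketch computes a plain HMAC-SHA256 over a body before and after a JSON round trip. The key, body, and `mac` helper are hypothetical, and this is **not** the webhook signing scheme - it only illustrates the failure mode.

```python
import hashlib
import hmac
import json

key = b"demo-key"  # hypothetical key, not a real whsec_ secret
raw = b'{"type":"event","id":"whe_demo"}'  # hypothetical body, as received

# What a parse-then-dump path produces: json.dumps adds spaces after ":" and ",".
reserialized = json.dumps(json.loads(raw)).encode()


def mac(body):
    # Illustration only: generic HMAC-SHA256 over the body, not the wire format.
    return hmac.new(key, body, hashlib.sha256).hexdigest()


same_json = json.loads(raw) == json.loads(reserialized)
same_mac = hmac.compare_digest(mac(raw), mac(reserialized))
print(same_json, same_mac)  # True False
```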

---

## Payload envelope

```json
{
  "type": "event",
  "id": "whe_9d5c1f7e...",
  "created_at": "2026-03-18T14:05:22Z",
  "data": {
    "type": "session.status_idled",
    "id": "session_01XYZ...",
    "session_id": "session_01XYZ...",
    "organization_id": "8a3d2f1e-...",
    "workspace_id": "c7b0e4d9-..."
  }
}
```

Switch on `data.type`, fetch the resource by its named ID field such as `data.session_id` (`data.id` is deprecated), and return any **2xx** to acknowledge. `created_at` is when the *event occurred*, not when the delivery was attempted - the `webhook-timestamp` header is the clock for the attempt (see Delivery behavior).
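
Comparing the two clocks tells you how late a delivery is. A minimal sketch, assuming `webhook-timestamp` holds Unix seconds; `delivery_lag_seconds` is a hypothetical helper, meant to run after `unwrap()` has verified the request.

```python
from datetime import datetime, timezone


def delivery_lag_seconds(payload, headers):
    """Hypothetical helper: seconds between the event and this delivery attempt."""
    # Header names are case-insensitive, and frameworks differ in how they case them.
    lowered = {name.lower(): value for name, value in headers.items()}
    # fromisoformat() accepts a trailing "Z" only from Python 3.11 on.
    occurred = datetime.fromisoformat(payload["created_at"].replace("Z", "+00:00"))
    # Assumption: webhook-timestamp is Unix seconds.
    attempted = datetime.fromtimestamp(int(lowered["webhook-timestamp"]), tz=timezone.utc)
    return (attempted - occurred).total_seconds()


payload = {"created_at": "2026-03-18T14:05:22Z"}
headers = {"Webhook-Timestamp": "1773842812"}  # hypothetical attempt 90s later
print(delivery_lag_seconds(payload, headers))  # 90.0
```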

The top-level `id` is the same value as the `webhook-id` header, and it is per *event*, not per delivery - every retry carries it unchanged. Dedupe on it.
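
One way to dedupe without losing retries is to record the ID in the same transaction as the work, so a failed handler leaves the ID unclaimed. A minimal single-threaded sketch, assuming SQLite as the store; the `seen_events` table and `handle_once` are hypothetical names.

```python
import sqlite3

# Assumption: SQLite as the dedupe store; ":memory:" keeps the sketch self-contained.
db = sqlite3.connect(":memory:")
db.execute("CREATE TABLE IF NOT EXISTS seen_events (id TEXT PRIMARY KEY)")


def handle_once(event_id, handler):
    """Hypothetical helper: run handler unless event_id was already processed."""
    with db:  # commits on success, rolls back if handler raises
        cursor = db.execute(
            "INSERT OR IGNORE INTO seen_events (id) VALUES (?)", (event_id,)
        )
        if cursor.rowcount == 0:  # row already existed: duplicate delivery
            return False
        handler()
    return True


calls = []
print(handle_once("whe_demo", lambda: calls.append("handled")))  # True
print(handle_once("whe_demo", lambda: calls.append("handled")))  # False
```

The rollback covers only the database row. Side effects outside it (emails, pages) can still repeat on a retry, so keep handlers idempotent.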

---

## Supported `data.type` values

| `data.type` | Fires when |
|---|---|
| `session.status_run_started` | Agent execution kicked off (every transition to `running`) |
| `session.status_idled` | Agent awaiting input (tool approval, custom tool result, or next message) - or paused at its session budget. To tell which, list the session's events and check the latest `session.status_idle` event's `stop_reason` (neither the thin webhook payload nor the session object has a `stop_reason` field). If it is `budget_reached`, further `user.message` events return a 400 and only a budget change/removal resumes the session (`shared/managed-agents-core.md` § Session budgets). With async tools, this might not fire for a call that waits on you (`shared/managed-agents-async-tools.md`) |
| `session.budget_reached` | The session reached its budget and paused. Fires at most once for each budget value |
| `session.status_rescheduled` | A transient error occurred; the session is retrying automatically |
| `session.status_terminated` | Session ended - **on completion or on error**, not error-only |
| `session.thread_created` | Multiagent: coordinator opened a new subagent thread, or the session's advisor is being consulted (`shared/managed-agents-multiagent.md` -> Advisor) |
| `session.thread_idled` | Child threads only: a subagent thread is waiting for input - or paused because the session reached its budget cap. When the whole session pauses at the cap, a `session.status_idled` webhook also fires and the stream's `session.status_idle` event carries `stop_reason: budget_reached` - unless another thread is waiting on a tool ask, which outranks the cap at the session level (`shared/managed-agents-core.md` § Session budgets). |
| `session.thread_terminated` | A thread ended - child completed its work, or the thread was archived. **Child threads only**; the primary thread's end surfaces as `session.status_terminated` |
| `session.outcome_evaluation_ended` | Outcome grader finished one iteration |
| `session.updated` | Session properties changed (name, configuration) |
| `session.deleted` | Session permanently deleted - no object left to fetch; treat the event itself as final |
| `vault.archived` | Vault was archived |
| `vault.created` | Vault was created |
| `vault.deleted` | Vault was deleted - a `vault_credential.deleted` also fires per underlying credential. No object left to fetch; treat the event itself as final |
| `vault_credential.archived` | Credential archived, directly or via vault archival |
| `vault_credential.created` | Vault credential was created |
| `vault_credential.deleted` | Credential deleted, directly or via vault deletion. No object left to fetch; treat the event itself as final |
| `vault_credential.refresh_failed` | MCP OAuth vault credential failed to refresh |
| `agent.created` | Agent created |
| `agent.updated` | A new agent version was published. Updates that do not create a new version do **not** fire this. |
| `agent.archived` | Agent archived |
| `agent.deleted` | Agent permanently deleted - no object left to fetch; treat the event itself as final |
| `deployment.created` | Scheduled deployment created |
| `deployment.updated` | Deployment properties changed (e.g. schedule edited) |
| `deployment.paused` | Deployment paused - by request, or automatically when a scheduled run fails with a **non-recoverable** error (archived subagent, archived or missing environment). Recoverable failures, including rate limits, do **not** auto-pause. |
| `deployment.unpaused` | Deployment unpaused; schedule resumes |
| `deployment.archived` | Deployment archived - directly, or as a result of agent archival/deletion |
| `deployment.deleted` | Deployment permanently deleted - no object left to fetch; treat the event itself as final |
| `deployment_run.started` | A **scheduled** run started. Manual runs do **not** emit `deployment_run.*` events. |
| `deployment_run.succeeded` | Scheduled run created its session. Same `data.deployment_run_id` as the run's `.started` event - fetch the deployment run for its `session_id`, then subscribe to the session events to follow the work. |
| `deployment_run.failed` | Scheduled run did not create a session. Same `data.deployment_run_id` as the run's `.started` event - fetch the deployment run for `error.type` / `error.message`. |
| `environment.created` | Environment created |
| `environment.updated` | Environment updated with at least one changed field. A no-op update emits nothing. |
| `environment.archived` | Environment archived. Re-archiving an already-archived environment emits nothing. |
| `environment.deleted` | Environment deleted, including delete of an already-archived one. No object left to fetch; treat the event itself as final |
| `memory_store.created` | Memory store created - by you, or by an Anthropic-operated process that clones one of your stores |
| `memory_store.archived` | Memory store archived. Re-archiving an already-archived store emits nothing. |
| `memory_store.deleted` | Memory store deleted, including delete of an already-archived one. Cascades to its memories and versions **without** per-memory events - this single event is the signal. No object left to fetch; treat it as final |
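
Every `.deleted` type in the table leaves nothing to fetch, so a handler can branch on that suffix before calling the API. A minimal sketch: `plan_action` is a hypothetical helper, and the `<resource>_id` naming rule is an assumption generalized from `session_id`, `vault_credential_id`, and `deployment_run_id`.

```python
def plan_action(data):
    """Hypothetical helper: decide what to do with a webhook's `data` object."""
    resource, action = data["type"].split(".", 1)
    # Assumption: the named ID field is always "<resource>_id".
    resource_id = data[f"{resource}_id"]
    if action == "deleted":
        # No object left to fetch; the event itself is final.
        return ("finalize", resource, resource_id)
    return ("fetch", resource, resource_id)


# Hypothetical IDs for illustration.
idled = {"type": "session.status_idled", "session_id": "session_demo"}
deleted = {"type": "session.deleted", "session_id": "session_demo"}
print(plan_action(idled))    # ('fetch', 'session', 'session_demo')
print(plan_action(deleted))  # ('finalize', 'session', 'session_demo')
```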

> **There is deliberately no `memory_store.updated`.** Individual memories and memory versions emit no webhook events at all, and neither do an environment's self-hosted work items. If you need per-memory change tracking, poll the memory-versions endpoints (`shared/managed-agents-memory.md`).
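
Polling for memory changes can be as small as a diff against the version IDs you have already seen. A minimal sketch: `list_versions` is a hypothetical stand-in for your call to the memory-versions endpoints, and the `id` field on each version is an assumption.

```python
def poll_new_versions(list_versions, seen):
    """Hypothetical helper: return versions not in `seen`, then record them."""
    # Assumption: list_versions() yields dicts, each with a unique "id".
    new = [version for version in list_versions() if version["id"] not in seen]
    seen.update(version["id"] for version in new)
    return new


versions = [{"id": "v1"}]  # hypothetical stand-in for the API's response
seen = set()
poll_new_versions(lambda: versions, seen)  # first poll seeds the baseline
versions.append({"id": "v2"})
changes = poll_new_versions(lambda: versions, seen)
print(changes)  # [{'id': 'v2'}]
```

Persist `seen` between runs, or every existing version looks new after a restart.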

> These are **webhook** `data.type` values - a separate namespace from SSE event types (`session.status_idle`, `span.outcome_evaluation_end`, etc. in `shared/managed-agents-events.md`). Don't reuse SSE constants in webhook handlers.
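
The budget check uses both namespaces: the webhook says `session.status_idled`, while the session's event list says `session.status_idle`. A minimal sketch: `list_events`, `latest_stop_reason`, `next_step`, and its return values are hypothetical. It assumes events arrive oldest first, and it reads `stop_reason` as an object with a `type`.

```python
WEBHOOK_IDLED = "session.status_idled"  # webhook namespace
EVENT_IDLE = "session.status_idle"      # session-event (SSE) namespace


def latest_stop_reason(events):
    # Assumption: events are ordered oldest first, so scan from the end.
    for event in reversed(events):
        if event["type"] == EVENT_IDLE:
            return event["stop_reason"]["type"]
    return None


def next_step(data, list_events):
    """Hypothetical helper; list_events(session_id) wraps your event-listing call."""
    if data["type"] != WEBHOOK_IDLED:
        return "ignore"
    if latest_stop_reason(list_events(data["session_id"])) == "budget_reached":
        return "change_budget"  # a user.message would return a 400 here
    return "respond"


events = [{"type": EVENT_IDLE, "stop_reason": {"type": "budget_reached"}}]
data = {"type": WEBHOOK_IDLED, "session_id": "session_demo"}  # hypothetical ID
print(next_step(data, lambda session_id: events))  # change_budget
```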

---

## Delivery behavior & pitfalls

- **Duplicates.** An endpoint can receive the same event more than once; every attempt carries the same top-level `event.id` (= the `webhook-id` header). Dedupe on it.
- **Subscription scope.** An event reaches only endpoints subscribed to its type **at the moment it is emitted**. An event emitted while nothing was subscribed is never delivered, and subscribing later does not backfill - subscribe before you need the type.
- **No ordering guarantee.** Events are not delivered in occurrence order: `session.status_idled` may arrive before `session.outcome_evaluation_ended`, and a `.deleted` can arrive before the `.archived` for the same resource. **Drive state from the resource you fetch, not from arrival order.**
- **Retries: up to three attempts** per endpoint per event, with jittered exponential backoff between 5 and 120 seconds. A response that triggers auto-disable is never retried. **After the last attempt fails the event is dropped** - not queued, and with no signal that it was lost. Webhooks are not a durable log: if you must observe every transition, reconcile by listing or fetching the resource.
- **`webhook-timestamp` is re-stamped on every attempt**, so retries don't fail the SDK's five-minute freshness check. It times the *delivery attempt*; use the payload's `created_at` for when the event occurred.
- **Auto-disable - three triggers**, each setting `disabled_reason`, all reversible from Console (events emitted while disabled are **not** replayed):
  - A `3xx` response. Redirects are never followed; disables immediately, on the first attempt. Reason: `auto-disabled: endpoint URL returned a redirect (3xx)`.
  - The URL resolves to a non-public IP at connect time. Disables immediately. Reason: `auto-disabled: endpoint URL resolved to an invalid address`.
  - Continuous failure for a sustained period. Reason: `auto-disabled after sustained delivery failures`. **The trigger is duration, not a delivery count** - a single `2xx` resets the window, so one flaky event can't disable the endpoint.
- **Thin payload is intentional.** Don't expect `stop_reason` (list the session's events for that - the session object has no `stop_reason` field), `outcome_evaluations`, credential secrets, etc. on the webhook body - fetch the resource.
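
These pitfalls point to one pattern: treat a webhook as a hint to re-fetch, and run a periodic sweep to cover dropped events. A minimal sketch: `SessionMirror`, `fetch_session`, and `list_session_ids` are hypothetical, and it assumes the fetch returns a dict with a `status` field, or `None` once the session is gone.

```python
class SessionMirror:
    """Hypothetical local copy of session status, driven by fetched state."""

    def __init__(self, fetch_session, list_session_ids):
        # Assumption: fetch_session(id) returns {"status": ...}, or None if deleted.
        self.fetch_session = fetch_session
        self.list_session_ids = list_session_ids
        self.status = {}

    def sync(self, session_id):
        session = self.fetch_session(session_id)
        if session is None:
            self.status.pop(session_id, None)
        else:
            self.status[session_id] = session["status"]

    def on_webhook(self, data):
        if data["type"] == "session.deleted":
            self.status.pop(data["session_id"], None)  # final; nothing to fetch
        else:
            # Never infer state from the event type: this event may be late.
            self.sync(data["session_id"])

    def reconcile(self):
        # Run on a timer: covers dropped events and periods when the endpoint was disabled.
        for session_id in set(self.list_session_ids()) | set(self.status):
            self.sync(session_id)


remote = {"s1": {"status": "running"}}  # hypothetical stand-in for the API
mirror = SessionMirror(remote.get, remote.keys)
mirror.on_webhook({"type": "session.status_idled", "session_id": "s1"})  # stale event
print(mirror.status)  # {'s1': 'running'}
```

Because `sync` is idempotent, duplicates and reordering converge on the same result. The sweep recovers *current* state only; for the transitions in between, list the session's events.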
