# Message Threads (beta)

A message thread lets the Messages API keep a conversation on the server for a short time, so that each later request sends only the new messages instead of the whole conversation. It is one new request field, `thread`, on the ordinary `POST /v1/messages`; the response is the usual message. Beta header: `message-threads-2026-08-12`, on **every** request of a thread. Availability: `shared/platform-availability.md`. Full docs: the Message Threads row in `shared/live-sources.md`.

**Not Managed Agents session threads.** "Thread" in `shared/managed-agents-*.md` means a session thread inside a Managed Agents session - a different feature with its own endpoints. Message threads exist only on the Messages API, and there is no API to list, read, or delete one.

## When to use it

Use a thread in long multi-turn loops - an agent's tool loop, a long chat - where every turn would otherwise upload the whole conversation again for the API to validate and tokenize. With a thread, requests stay small and time to first token stays lower and steadier as the conversation grows (for when a thread does and doesn't shorten the wait, see the Message threads entry in `shared/latency-optimization/levers.md`). Threads do not change pricing or rate limits, and they do **not** cache anything for you: you choose the cache breakpoints as you would without a thread (see Prompt caching below for the limits that differ).

## The request shapes

- **Create** - the first request, as you would send it without a thread (full `messages`, `system`, `tools`), plus `"thread": {"type": "create"}`. The API stores the conversation, including Claude's reply, under the response `id`.
- **Continue** - only the messages since the previous response, plus `"thread": {"type": "continue", "previous_message_id": "<previous response id>"}`. Leave `system` and `tools` out: sending either, even as `null`, is a 400. Continue from the **latest** response `id`; each `id` can be continued once, and a thread is append-only.
- **Replay** - a thread is best-effort. It expires 5 minutes after its last request, and each response that the API stores restarts the 5 minutes. The API deletes the thread no more than 1 hour after its last use. When the API can't continue the thread, the continue request returns a 404 with `error.details.error_code: "thread_not_found"` and doesn't say why. Causes include:
  - the thread expired;
  - the API didn't store the previous turn (for example, a fallback model wrote it, or it ended in a tool call cut off by `max_tokens`);
  - the new messages add something the stored conversation can't take (for example, the first image in a conversation that had none);
  - the request comes from a different organization, workspace, user or service account than the one that created the thread. Use the same API key and workspace throughout, and on Claude Platform on AWS the same IAM role or user.

  To recover, send the full conversation from **your own copy** in a new create request, with `system` and `tools`, and continue from that response's `id`. Check `error_code` first: a 404 for an unknown model is not a thread error. If a continue request returns `thread_not_found` again right after a replay, the API may be unable to store that conversation (a very large one, for example): send it without `thread`.
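
The three shapes can be sketched as plain request bodies. This is a minimal sketch: `create_body` and `continue_body` are hypothetical helper names, `msg_example` is a placeholder `id`, and only `model` and `max_tokens` stand in for the other fields a real request may carry.

```python
from typing import Any

Message = dict[str, Any]
COMMON = {"model": "claude-opus-5-6", "max_tokens": 16000}  # sent on every request


# Hypothetical helper: the first request of a thread, also used for a replay.
def create_body(system: str, tools: list[dict], messages: list[Message]) -> dict:
    body = {**COMMON, "system": system, "messages": list(messages), "thread": {"type": "create"}}
    if tools:
        body["tools"] = tools
    return body


# Hypothetical helper: only the new messages; no `system` or `tools` keys, not even null.
def continue_body(previous_id: str, new_messages: list[Message]) -> dict:
    return {
        **COMMON,
        "messages": list(new_messages),
        "thread": {"type": "continue", "previous_message_id": previous_id},
    }


history = [
    {"role": "user", "content": "Hi! I have a question about an order."},
    {"role": "assistant", "content": "Sure, what would you like to know?"},
]
new = [{"role": "user", "content": "How long does standard shipping take?"}]

continued = continue_body("msg_example", new)  # placeholder id
replayed = create_body("Keep replies short.", [], history + new)  # replay: full conversation
```

A replay needs no shape of its own: it is a create request built from your copy plus the new messages.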

Your application stays the source of truth: keep every message yourself and build the replay path from the start, because no response says whether the API stored that turn. The new messages on a continue request usually start with a `user` message - your next turn, or the `tool_result` blocks answering the previous response's `tool_use`. Keep Claude's replies in your own copy, but never send a message the thread already has: a continue request that starts with the previous response (as stateless code would send it) returns an error.
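
A tool loop is where stateless habits most often resend a stored message. The sketch below contrasts what a continue request and a replay carry after a `tool_use` reply. It assumes content blocks are plain dicts; `answer_tool_calls`, the `lookup_order` tool, and the ids are hypothetical.

```python
from typing import Any, Callable


# Hypothetical helper: one user message with a tool_result per tool_use block.
def answer_tool_calls(reply_content: list[dict], run_tool: Callable[[str, Any], str]) -> dict:
    results = [
        {"type": "tool_result", "tool_use_id": block["id"], "content": run_tool(block["name"], block["input"])}
        for block in reply_content
        if block["type"] == "tool_use"
    ]
    return {"role": "user", "content": results}


history = [{"role": "user", "content": "Where is order 1001?"}]
reply_content = [  # stand-in for the previous response's content
    {"type": "text", "text": "Let me check."},
    {"type": "tool_use", "id": "toolu_example", "name": "lookup_order", "input": {"order": 1001}},
]
history.append({"role": "assistant", "content": reply_content})  # keep the reply in your copy

new_messages = [answer_tool_calls(reply_content, lambda name, args: "shipped")]
continue_messages = new_messages  # the thread already has the assistant reply
replay_messages = history + new_messages  # a new thread needs all of it
```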

| Fields | Rule |
| --- | --- |
| `system`, `tools` | Create request only (with any `cache_control` on them). |
| `model`, `tool_choice`, `thinking`, `mcp_servers` (except each server's authorization token), `context_management`, `output_config`, the `skills` in `container`, top-level `cache_control`, the set of `anthropic-beta` values | Fixed fields: same value on every request; a change is a 400 `thread_fingerprint_mismatch` naming the fields. To change one, start a new thread (create request with the full conversation). |
| `max_tokens`, `stop_sequences`, `stream`, `metadata`, `service_tier`, and other fields not listed here (but see `fallbacks` under Edge cases) | Can change each turn. |

The API does not store MCP server URLs or tokens, or the container `id`: send `mcp_servers` and `container` on every request that uses them.
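
A client-side check can catch a changed fixed field before the API returns `thread_fingerprint_mismatch`. This sketch compares the fields in the table, plus whether `fallbacks` is present (see Edge cases). The helper names are hypothetical, the `authorization_token` key holds a server's token, and the API's own comparison may differ in detail.

```python
PLAIN = ("model", "tool_choice", "thinking", "context_management", "output_config", "cache_control")


# Hypothetical helper: the parts of a request that must not change on a thread.
def fixed_fields(body: dict, betas: list[str]) -> dict:
    fixed = {name: body.get(name) for name in PLAIN}
    fixed["mcp_servers"] = [
        # The token lives under "authorization_token"; it may change.
        {key: value for key, value in server.items() if key != "authorization_token"}
        for server in body.get("mcp_servers") or []
    ]
    container = body.get("container")
    fixed["container.skills"] = container.get("skills") if isinstance(container, dict) else None
    fixed["anthropic-beta"] = set(betas)  # compared as a set, so order is ignored
    fixed["fallbacks"] = "fallbacks" in body  # only presence is fixed, not the value
    return fixed


# Hypothetical helper: names of the fixed fields that differ between two requests.
def changed_fields(first: dict, current: dict) -> list[str]:
    return sorted(name for name in first if first[name] != current[name])


betas = ["message-threads-2026-08-12"]
created = fixed_fields({"model": "claude-opus-5-6", "max_tokens": 16000}, betas)
later = fixed_fields({"model": "claude-opus-5-6", "max_tokens": 500, "tool_choice": {"type": "none"}}, betas)
print(changed_fields(created, later))  # ['tool_choice']
```

A non-empty result means the next request should be a create request with the full conversation.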

To change `system` or `tools`, start a new thread: send the full conversation in a create request with the new values. On Claude Fable 5.2, Claude Mythos 5.2, Claude Fable 5.1, Claude Mythos 5.1, Claude Opus 5.6, Claude Opus 5.5, Claude Sonnet 5.6, Claude Sonnet 5.5, and Claude Haiku 5.5, that change makes the `thinking` and `redacted_thinking` blocks already in the conversation invalid, and the create request can return a 400. To avoid it, leave every `thinking` and `redacted_thinking` block out of the conversation you send. The model then answers without that earlier reasoning. See the Preserved thinking page: `https://platform.claude.com/docs/en/build-with-claude/preserved-thinking.md`.
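
One way to leave those blocks out is sketched here. It assumes content blocks are plain dicts (convert SDK objects first), `without_thinking` is a hypothetical name, and dropping a message that held only thinking blocks is a choice made for this sketch so that no message is sent with empty content.

```python
THINKING_TYPES = {"thinking", "redacted_thinking"}


# Hypothetical helper: a copy of the conversation with thinking blocks removed.
def without_thinking(messages: list[dict]) -> list[dict]:
    cleaned = []
    for message in messages:
        content = message["content"]
        if isinstance(content, str):  # plain text has no blocks to remove
            cleaned.append(message)
            continue
        kept = [block for block in content if block["type"] not in THINKING_TYPES]
        if kept:  # sketch's choice: skip a message left with no blocks
            cleaned.append({**message, "content": kept})
    return cleaned


history = [
    {"role": "user", "content": "Hi!"},
    {"role": "assistant", "content": [
        {"type": "thinking", "thinking": "...", "signature": "..."},
        {"type": "text", "text": "Hello!"},
    ]},
]
messages = without_thinking(history)  # send these in the new create request
```

The helper builds new messages, so your own copy keeps its thinking blocks.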

## Use the SDK thread helper

Prefer the SDK helper over sending `thread` yourself. It adds the beta header, creates the thread on the first turn, leaves `system` and `tools` out of continue requests, keeps the full conversation in memory, and replays it once on `thread_not_found`, `thread_already_continued` or `thread_continue_in_flight`. It keeps the conversation only in memory; if the conversation must outlive the process, keep your own copy. Only these SDK releases or later have the helper, the `thread` request parameter and the tool runner's `thread` option: Python `anthropic` 2.2.0, TypeScript `@anthropic-ai/sdk` 1.2.0, Go `github.com/anthropics/anthropic-sdk-go/v2` v2.2.0, Java 3.2.0, C# `Anthropic` 13.2.0, PHP 1.2.0, Ruby 2.2.0. If the installed SDK has no thread helper, ask the user before upgrading it (an upgrade across a major version or to a new API version goes through this skill's `upgrade` or `api-version` subcommand). The Rust SDK has the `thread` parameter but no helper.

```python
import anthropic

client = anthropic.Anthropic()

# Creating the helper sends no request.
thread = client.beta.messages.thread(
    model="claude-opus-5-6",
    max_tokens=16000,
    cache_control={"type": "ephemeral"},  # optional: cache each turn
    system="You are a support agent for Acme. Keep replies short.",
    # If the API refuses threads (for example, for an organization with HIPAA
    # readiness enabled), send without thread.
    unsupported_request_behavior="continue_unthreaded",
)

thread.send({"role": "user", "content": "Hi! I have a question about an order."})  # creates the thread
reply = thread.send({"role": "user", "content": "How long does standard shipping take?"})  # continues it

for block in reply.content:
    if block.type == "text":
        print(block.text)
```

```typescript
import Anthropic from "@anthropic-ai/sdk";

const client = new Anthropic();

const thread = client.beta.messages.thread({
  model: "claude-opus-5-6",
  max_tokens: 16000,
  cache_control: { type: "ephemeral" },
  system: "You are a support agent for Acme. Keep replies short.",
  unsupportedRequestBehavior: "continue_unthreaded",
});

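await thread.send({ role: "user", content: "Hi! I have a question about an order." }); // creates the thread
const reply = await thread.send({ role: "user", content: "How long does standard shipping take?" }); // continues it

for (const block of reply.content) {
  if (block.type === "text") console.log(block.text);
}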
```

Other SDKs (same behavior):

- **C#** - `client.Beta.Messages.Thread(new ThreadCreateParams { ..., Messages = [] })` (an extension method in `Anthropic.Helpers.Beta`; `Messages` is required), then `await thread.Send(...)`
- **Go** - `client.Beta.Messages.NewThread(anthropic.BetaMessageThreadCreateParams{...})`, then `thread.Send(ctx, anthropic.BetaMessageThreadSendParams{...})`
- **Java** - `client.beta().messages().thread(ThreadCreateParams.builder()...build())`, then `thread.send("...")`
- **PHP** - `$client->beta->messages->thread(...)`, then `$thread->send([...])`
- **Ruby** - `client.beta.messages.thread(...)`, then `thread.send_message({...})`

More helper methods (streaming a turn, `append`, `update`, `fork`, `params`, a tool runner on the thread, structured output) are in the docs page's "How the SDK helper behaves" section.

What the helper leaves to you:

- **Streams** - it does not retry a dropped stream (call its send method with no messages to re-send the interrupted turn). When you stream a turn, read the stream to its end or close it, so the thread is free for the next turn.
- **Errors** - by default, `thread_fingerprint_mismatch` and `thread_unsupported_request` errors reach your code. Created with `continue_unthreaded`, as in the samples above (spelling per language on the docs page), the helper answers a `thread_unsupported_request` by sending that turn and every later one without `thread`. It does the same when a continue request right after a replay returns `thread_not_found` again (a conversation the API can't store); without the setting, such a conversation is replayed in full on every turn.
- **Changing `system` or `tools`** - once a thread has a response, the helper refuses a turn that changes `system` or `tools`: start a new thread from its params, or fork it and update the fork before its first turn. Both send the whole conversation in a new create request, so the note on thinking blocks above applies: to leave those blocks out, start from the params with them removed from `messages`, because a fork keeps them.

**Tool runner.** In SDK releases that ship the thread helper, the beta tool runner uses a thread by default on platforms that support threads. Its thread uses `continue_unthreaded`: after a `thread_unsupported_request` error it re-sends that turn, and every later turn, without `thread`. On a thread, `system` and `tools` can't change between turns; if your code changes them mid-run, create a new runner (a new thread) for the change, or turn the thread off when you create the runner (Python `tool_runner(..., thread=False)`, TypeScript `toolRunner({ ..., thread: false })`; other languages on the docs page). If the conversation carries over, the note on thinking blocks above applies.

## Sending `thread` yourself

With an SDK's ordinary `create`, put the beta in `betas` (with cURL, send the `anthropic-beta` header) and send `thread` on each request. Your code keeps the history and replays it:

```python
import anthropic
from anthropic.types.beta import BetaMessage, BetaMessageParam

client = anthropic.Anthropic()
SYSTEM = "You are a support agent for Acme. Keep replies short."
history: list[BetaMessageParam] = []  # your own copy of the whole conversation
previous_id: str | None = None
replayed = False  # the last reply came from a replay
threaded = True  # False once this conversation can't use a thread


def error_code(e: anthropic.APIStatusError) -> object:
    """Return error.details.error_code from the response body, or None if it has none."""
    body = e.body if isinstance(e.body, dict) else {}
    return ((body.get("error") or {}).get("details") or {}).get("error_code")


def send(new_messages: list[BetaMessageParam]) -> BetaMessage:
    global previous_id, replayed, threaded
    reply = None
    if threaded and previous_id is not None:
        try:
            reply = client.beta.messages.create(
                model="claude-opus-5-6", max_tokens=16000, cache_control={"type": "ephemeral"},  # same fixed fields as the create request
                messages=new_messages,  # only the new messages; no system or tools
                thread={"type": "continue", "previous_message_id": previous_id},
                betas=["message-threads-2026-08-12"],
            )
            replayed = False
        except anthropic.APIStatusError as e:  # the thread can't be continued: replay, or go without one, below
            code = error_code(e)
            if code == "thread_unsupported_request" or (code == "thread_not_found" and replayed):
                threaded = False
            elif code not in ("thread_not_found", "thread_already_continued", "thread_continue_in_flight"):
                raise
    if reply is None and threaded:  # first turn, or replay: the full conversation in a new thread
        try:
            reply = client.beta.messages.create(
                model="claude-opus-5-6", max_tokens=16000, cache_control={"type": "ephemeral"},
                system=SYSTEM,
                messages=history + new_messages,
                thread={"type": "create"},
                betas=["message-threads-2026-08-12"],
            )
            replayed = previous_id is not None
        except anthropic.APIStatusError as e:
            if error_code(e) != "thread_unsupported_request":
                raise
            threaded = False
    if reply is None:  # no thread for this conversation: send all of it on every turn
        reply = client.beta.messages.create(
            model="claude-opus-5-6", max_tokens=16000, cache_control={"type": "ephemeral"},
            system=SYSTEM,
            messages=history + new_messages,
        )
    if reply.stop_reason == "refusal":  # don't continue this thread. Next turn, leave out or rephrase new_messages
        # (a pending tool_use still needs a tool_result)
        previous_id = None
        return reply
    history.extend(new_messages)  # record the turn only once it succeeded
    history.append({"role": "assistant", "content": reply.content})
    previous_id = reply.id
    return reply


send([{"role": "user", "content": "Hi! I have a question about an order."}])
reply = send([{"role": "user", "content": "How long does standard shipping take?"}])
```
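
Without an SDK, the beta goes in the `anthropic-beta` header of every request. This standard-library sketch builds such a request for the Claude API without sending it; `build_request` is a hypothetical name.

```python
import json
import os
import urllib.request


# Hypothetical helper: a POST /v1/messages request with the thread beta header.
def build_request(body: dict, api_key: str) -> urllib.request.Request:
    return urllib.request.Request(
        "https://api.anthropic.com/v1/messages",
        data=json.dumps(body).encode("utf-8"),
        headers={
            "content-type": "application/json",
            "x-api-key": api_key,  # same key and workspace for the whole thread
            "anthropic-version": "2026-10-21",
            "anthropic-beta": "message-threads-2026-08-12",  # on every request of the thread
        },
        method="POST",
    )


request = build_request(
    {
        "model": "claude-opus-5-6",
        "max_tokens": 16000,
        "messages": [{"role": "user", "content": "How long does standard shipping take?"}],
        "thread": {"type": "continue", "previous_message_id": "msg_example"},  # placeholder id
    },
    os.environ.get("ANTHROPIC_API_KEY", ""),
)
```

Pass `request` to `urllib.request.urlopen` to send it; a 400 or 404 raises `urllib.error.HTTPError`, whose body holds the `error_code` when the error has one (some thread 400s carry none).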

## Async tools on a thread

This section is for conversations that use async tools. `shared/async-tools.md` defines its terms (running result, late result, the wait tool).

A message thread is short-lived, so a call that runs for minutes can outlive the thread. The request that sends the call's late result then returns a 404 error, and you replay the conversation. If that would happen to most of your late results, send the conversation without `thread`.
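
A rough way to make that decision is to compare past waits with the 5-minute expiry. This sketch assumes you record, for each late result, the seconds between the thread's last stored response and the request that sent the result. `worth_threading` is a hypothetical name, and reading "most" as more than half is an assumption. It covers only expiry, not the other causes of a 404.

```python
THREAD_EXPIRY_SECONDS = 5 * 60


# Hypothetical helper: False when most late results would outlive the thread.
def worth_threading(gaps_seconds: list[float]) -> bool:
    expired = sum(gap > THREAD_EXPIRY_SECONDS for gap in gaps_seconds)
    return expired * 2 <= len(gaps_seconds)  # assumption: "most" means more than half


print(worth_threading([40, 900, 1200]))  # False
print(worth_threading([40, 90, 1200]))  # True
```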

Follow these rules:

- **Declare the wait tool on the create request.** A continue request can't send `tools`.
- **Put a late result first.** A late result goes in the continue request's first message, before any text.
- **Plan for a 404 error.** A continue request that sends a result can return a 404 error with the code `thread_not_found`, even on a thread that you have just used. Handle it each time you send a late result. Some threads don't accept late results at all, and only this error tells you so.
- **Replay to recover.** Replay the conversation from your own copy in a new create request that includes the result. A create request accepts every result that a request without `thread` accepts. The new thread can expire too, and on some threads each later request that sends a result returns the error again.
- **Replay to change an earlier message.** "After a response that you leave out" in `shared/async-tools.md` has you change the `user` message that you sent last. On a thread, a later request can't change an earlier message. Edit your own copy and replay the conversation in a new thread.
- **With the SDK's thread helper.** The helper's replay resends a running result or a late result as you sent it. If a call to the helper fails before a response starts (an API error included), the helper drops the messages you gave to that call, so send them again.
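
The ordering rule for late results can be sketched as follows. The sketch treats each late result as an opaque content block (its fields are defined in `shared/async-tools.md`; the sample block is only a stand-in), and `with_late_results` is a hypothetical name.

```python
# Hypothetical helper: put late results at the start of the first new message.
def with_late_results(late_results: list[dict], new_messages: list[dict]) -> list[dict]:
    if new_messages and new_messages[0]["role"] == "user":
        first, rest = new_messages[0], new_messages[1:]
        content = first["content"]
        if isinstance(content, str):  # turn plain text into a block so results can precede it
            content = [{"type": "text", "text": content}]
        return [{**first, "content": late_results + content}] + rest
    # No user message to join: the results get a first message of their own.
    return [{"role": "user", "content": list(late_results)}] + new_messages


late = [{"type": "tool_result", "tool_use_id": "toolu_example", "content": "done"}]  # stand-in block
messages = with_late_results(late, [{"role": "user", "content": "Any update?"}])
```

The same `messages` go after your own copy of the conversation if the continue request returns a 404 and you replay.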

A thread can send the `compact_20260112` edit in the one form that the docs page Compaction at a token threshold allows on a thread. On such a thread, if a call is still running at a `compaction` block, send the full conversation without `thread` but still with the `compact_20260112` edit: keep the messages before the block and pass the block back after them. Go on without `thread` until a later `compaction` block has a summary and no call is running at it. Then start the next thread from that block alone. "When an async tool call is still running" on that page has the steps: `https://platform.claude.com/docs/en/build-with-claude/compaction-threshold.md`.

The docs page Async tools with other features lists the results for which to expect the 404 error: `https://platform.claude.com/docs/en/agents-and-tools/tool-use/async-tools-with-other-features.md`.

## Edge cases

- **Streaming** - the response `id` arrives in `message_start`, but continue from it only after `message_stop` (a continue request sent earlier can return a 404). If a continue stream drops before `message_stop`, send the same continue request again; on `thread_already_continued` or `thread_continue_in_flight`, replay.
- **`pause_turn`** - resume with a continue request from that response's `id` and `"messages": []`; on a 404, replay including the paused response. Don't send a new `user` message while paused.
- **Refusal** (`stop_reason: "refusal"`) - don't continue the thread; start a new one that leaves out or rephrases the turn that led to it. The helper does this, and so does the loop above.
- **Output that never matches its schema** (`stop_reason: "schema_enforcement_failed"`, or an `error` event on a stream) - the API might not store the response, but the SDK helper can keep it. If you add a schema or strict tools to the loop above, leave that response out of `history` and start a new thread without it, rather than waiting for a 404 (`shared/tool-use-concepts.md` -> When output doesn't match the schema).
- **Server-side `fallbacks`** - on the Claude API, send `fallbacks` on every request of a thread or on none (its value may change; adding or dropping it is a 400 `thread_fingerprint_mismatch`). A thread keeps one model, so a response with a `fallback_message` entry in `usage.iterations` is not stored: send the full conversation (that response and your next message) in a new create request, keeping the server-side fallback beta header. The helper does this. To stay on the fallback model instead, start a new thread with `model` set to the model in that `fallback_message` entry and without `fallbacks`. On a Claude Opus 5.6 or Claude Sonnet 5.6 thread, the API might skip fallback models with no error and return the refusal; to have them tried, send the full conversation without a thread. With a tool runner that uses a thread, turn it off (Tool runner, above).
- **Prompt caching** - to cache each turn, send a top-level `cache_control` on every request; it is a fixed field. The API applies it to the last cacheable block of each request's `messages`, and nothing is cached until the full conversation, together with `system` and `tools`, reaches the minimum cacheable length. A request with `thread` can carry at most 4 `cache_control` breakpoints: the top-level one counts, and the create request's `system` and `tools` breakpoints count again on every continue request (a fifth returns a 400 `thread_unsupported_request`). You can't move or remove a breakpoint once sent. If you put breakpoints on message blocks yourself, strip them from earlier messages when you replay and keep one on the last block.
- **Compacting a conversation** - a thread is append-only, so you can't replace its earlier turns with a summary. To compact a conversation, start a new thread from the summary: write the summary in your code, and send it as an ordinary message in a new create request, with `system` and `tools`.
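
Several of these cases reduce to two small checks when you send `thread` yourself: what to send after a response, and how to reset message breakpoints on a replay. This is a sketch over plain dicts. The helper names and returned labels are hypothetical, and it assumes each `usage.iterations` entry names its kind in a `type` field.

```python
# Hypothetical helper: the next request after a response on a thread.
def next_step(message: dict, stream_finished: bool = True) -> str:
    if not stream_finished:  # continue stream dropped before message_stop
        return "resend the same continue request"
    reason = message.get("stop_reason")
    if reason == "refusal":
        return "new thread without, or rephrasing, the last turn"
    if reason == "schema_enforcement_failed":
        return "new thread without this response"
    iterations = (message.get("usage") or {}).get("iterations") or []
    if any(entry.get("type") == "fallback_message" for entry in iterations):  # assumed field name
        return "new thread with the full conversation"  # this response was not stored
    if reason == "pause_turn":
        return "continue with empty messages"
    return "continue"


# Hypothetical helper: strip message breakpoints and keep one on the last block.
def replay_messages(messages: list[dict]) -> list[dict]:
    cleaned = []
    for message in messages:
        content = message["content"]
        if isinstance(content, str):
            content = [{"type": "text", "text": content}]
        blocks = [{k: v for k, v in block.items() if k != "cache_control"} for block in content]
        cleaned.append({**message, "content": blocks})
    if cleaned and cleaned[-1]["content"]:
        cleaned[-1]["content"][-1]["cache_control"] = {"type": "ephemeral"}
    return cleaned


history = [
    {"role": "user", "content": [{"type": "text", "text": "Hi!", "cache_control": {"type": "ephemeral"}}]},
    {"role": "assistant", "content": "Hello!"},
    {"role": "user", "content": "How long does standard shipping take?"},
]
replayed = replay_messages(history)
```

`replay_messages` looks only at each message's top-level blocks. With one breakpoint left in `messages`, three of the four remain for the top-level field, `system` and `tools`.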

## Errors and unsupported features

| Status | `error_code` | What to do |
| --- | --- | --- |
| 404 | `thread_not_found` | Replay the full conversation in a new create request. |
| 400 | `thread_fingerprint_mismatch` | Keep fixed fields the same, or start a new thread. |
| 400 | `thread_already_continued` | Continue from the latest response `id`; replay if you never received it. |
| 400 | `thread_continue_in_flight` | Wait for the other request and continue from its `id`, or replay. |
| 400 | `thread_unsupported_request` | `error.details.unsupported` names the feature when present; remove it or send without `thread`. |

These errors come before the model runs: no tokens are used and the thread is unchanged. Some thread 400s carry no `error_code`, such as those for a continue request without `previous_message_id` or with `system` or `tools`. Treat an `unsupported` value you don't recognize as "send without `thread`".

Threads don't support Message Batches, token counting (count the full conversation with `system` and `tools` instead), compaction (except the one form of the `compact_20260112` edit that the docs page Compaction at a token threshold allows on a thread), context editing (except `clear_thinking_20251015` with `keep: "all"`), or organizations with HIPAA readiness or Inference hooks enabled. Compaction on demand is not available with threads: a request with `thread` returns a 400 if it sets the `compaction` parameter, or if it sends a `compaction` block with the `compact-2026-09-04` beta header. To compact, see "Compacting a conversation" under Edge cases.
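
Some of these limits are visible in the request itself, so a preflight check can skip `thread` before a 400. This sketch assumes context edits are listed under `context_management.edits`, and `thread_blockers` is a hypothetical name. It can't see organization settings, and it does not judge the `compact_20260112` edit, whose allowed form is on the docs page named under Async tools on a thread.

```python
# Hypothetical helper: request features that a thread is known to reject.
def thread_blockers(body: dict, betas: list[str]) -> list[str]:
    blockers = []
    if "compaction" in body:
        blockers.append("compaction parameter")
    if "compact-2026-09-04" in betas and any(
        block.get("type") == "compaction"
        for message in body.get("messages", [])
        if isinstance(message["content"], list)
        for block in message["content"]
    ):
        blockers.append("compaction block")
    # Assumption: edits are listed under context_management.edits.
    for edit in (body.get("context_management") or {}).get("edits", []):
        kind = edit.get("type")
        if kind == "clear_thinking_20251015" and edit.get("keep") == "all":
            continue  # the supported context edit
        if kind == "compact_20260112":
            continue  # not checked here: see the docs page for the allowed form
        blockers.append(f"context edit {kind}")
    return blockers


body = {"messages": [], "context_management": {"edits": [{"type": "clear_thinking_20251015", "keep": "all"}]}}
use_thread = not thread_blockers(body, [])
```

An empty result does not guarantee success, so keep handling `thread_unsupported_request`.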

Message threads are not ZDR eligible. Using this feature does not affect your use of other ZDR eligible features. The API holds a thread in memory, encrypted under a server-managed key, never writes it to durable storage, and deletes it no more than 1 hour after its last use. A thread holds files by reference, so keep every file the conversation uses available.
