# Platform Availability

Which features work on which provider platform. **This table is the single source of truth in this skill** - per-feature sections elsewhere point here instead of restating availability. When writing code for a third-party platform (Bedrock, Vertex, Foundry) or Claude Platform on AWS, check this table first; if a feature isn't supported there, use the first-party Claude API or a different approach.

Columns: **1P** = first-party Claude API, **P-AWS** = Claude Platform on AWS (Anthropic-operated, same-day parity), **Bedrock** = Amazon Bedrock, **Vertex** = Google Cloud Vertex AI, **Foundry** = Microsoft Foundry. Cell values: Yes = generally available (GA), beta = available in beta, No = not supported, unconfirmed = not verified either way when this was written.

**Claude Fable 5.2 and Claude Mythos 5.2 on Amazon Bedrock:** Bedrock serves them on `bedrock-runtime` only, so the Bedrock column doesn't settle what they support. That endpoint's page (`shared/live-sources.md`) lists what it lacks; the exception is automatic caching, which follows the table below. The docs list neither model on Bedrock for these features, so don't count on them: on-demand, background or keep-tail compaction, the tool runner compaction helper, fallback credit, mid-conversation tool changes, and the SDK classes that connect browser or computer use to your own browser or desktop. Token counting is unconfirmed too.
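
A minimal sketch of the caching rule, using the Automatic prompt caching row in the table below: a top-level `cache_control` everywhere except `bedrock-runtime`, and an explicit breakpoint there. The helper name `with_caching`, the `endpoint` strings, the `{"type": "ephemeral"}` marker and the choice to put the breakpoint on the last content block are assumptions for illustration.

```python
import copy


def with_caching(body: dict, endpoint: str) -> dict:
    """Hypothetical helper: return a copy of a Messages body with caching on."""
    out = copy.deepcopy(body)
    marker = {"type": "ephemeral"}  # assumed marker shape
    if endpoint != "bedrock-runtime":
        # Automatic caching: one top-level field.
        out["cache_control"] = marker
        return out
    # bedrock-runtime returns a 400 on the top-level field, so mark a block.
    last = out["messages"][-1]
    if isinstance(last["content"], str):
        # A plain string can't carry a marker; convert it to a text block.
        last["content"] = [{"type": "text", "text": last["content"]}]
    last["content"][-1]["cache_control"] = marker
    return out


request = {"messages": [{"role": "user", "content": "Summarize the report."}]}
automatic = with_caching(request, "claude-api")
explicit = with_caching(request, "bedrock-runtime")
```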

**Claude Opus 5.6 and Claude Sonnet 5.6:** Amazon Bedrock also serves these on `bedrock-runtime` only (unless the docs add Mantle), so check that endpoint's page for them too. On Foundry, Claude Opus 5.6 is Hosted on Anthropic only, and Claude Sonnet 5.6 has both hosting options.

**Claude Models on Google Cloud (Anthropic managed)** has no column: see the section after the table. The docs call Claude on Vertex AI "Claude Models on Google Cloud (Google managed)".
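
The notes above amount to a lookup order: the platform and model decide where to read availability. A rough sketch follows; the function `availability_source`, the `"GC-Anthropic"` label and the returned strings are hypothetical, and models are keyed by display name rather than API model ID.

```python
COLUMNS = {"1P", "P-AWS", "Bedrock", "Vertex", "Foundry"}

# Models Bedrock serves on bedrock-runtime only, per the notes above.
RUNTIME_ONLY = {
    "Claude Fable 5.2",
    "Claude Mythos 5.2",
    "Claude Opus 5.6",
    "Claude Sonnet 5.6",
}


def availability_source(platform: str, model: str, feature: str) -> str:
    """Hypothetical helper: say where to read a feature's availability."""
    if platform == "GC-Anthropic":  # hypothetical label; it has no column
        return "1P column plus the exceptions after the table"
    if platform not in COLUMNS:
        raise ValueError(f"unknown platform: {platform}")
    if platform == "Bedrock" and model in RUNTIME_ONLY:
        # Automatic caching is the one case that still follows the table.
        if feature != "Automatic prompt caching":
            return "bedrock-runtime page in shared/live-sources.md"
    return f"{platform} column"


print(availability_source("Bedrock", "Claude Fable 5.2", "Citations"))
```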

| Feature | 1P | P-AWS | Bedrock | Vertex | Foundry | Notes |
|---|---|---|---|---|---|---|
| Messages, streaming, tool use | Yes | Yes | Yes | Yes | Yes | Core API |
| PDF input | Yes | Yes | Yes | Yes | Yes | |
| Structured outputs / strict tool use | Yes | Yes | Yes | Yes | Yes | Not for Claude Fable or Claude Mythos models in a CMEK organization (`shared/tool-use-concepts.md`) |
| Adaptive thinking / effort | Yes | Yes | Yes | Yes | Yes | |
| Extended thinking | Yes | Yes | Yes | Yes | Yes | |
| Prompt caching (5m, 1h) | Yes | Yes | Yes | Yes | Yes | |
| Automatic prompt caching | Yes | Yes | Yes | Yes | Yes | On Bedrock's `bedrock-runtime` endpoint, top-level `cache_control` returns a 400: use explicit breakpoints there |
| Token counting | Yes | Yes | Yes | Yes | Yes | |
| Citations | Yes | Yes | Yes | Yes | Yes | |
| Search results content blocks | Yes | Yes | Yes | Yes | Yes | |
| Fine-grained tool streaming | Yes | Yes | Yes | Yes | Yes | Bedrock: the docs list `eager_input_streaming` for all models; older deployments (Opus 4.5/4.6, Sonnet 4.0/4.5, Haiku 4.5) have returned a 400 on the field |
| Compaction | beta | beta | beta | beta | beta | |
| Context editing | beta | beta | beta | beta | beta | |
| Message threads | beta | beta | No | No | beta | Beta `message-threads-2026-08-12`; server-side `fallbacks` with a thread are documented for the Claude API only |
| Async tools | Yes | Yes | Yes | Yes | Yes | Custom tools only; models in `shared/async-tools.md` |
| Context windows (1M) | Yes | Yes | Yes | Yes | Yes | |
| `inference_geo` (data residency) | Yes | Yes | No | No | No | |
| **Server-side tools** | | | | | | |
| &nbsp;&nbsp;Web search | Yes | Yes | No | Yes | Yes | Vertex: basic `web_search_20250305` only (no `_20260209` dynamic filtering). Foundry Hosted on Azure: basic `web_search_20250305` only |
| &nbsp;&nbsp;Web fetch | Yes | Yes | No | No | Yes | Foundry Hosted on Azure: basic `web_fetch_20250910` only |
| &nbsp;&nbsp;Code execution | Yes | Yes | No | No | Yes | Foundry: Hosted on Anthropic deployments only - Hosted on Azure returns a 400 |
| &nbsp;&nbsp;Tool search | Yes | Yes | Yes | Yes | Yes | On Bedrock's `bedrock-runtime` endpoint: InvokeModel API only, not Converse |
| &nbsp;&nbsp;Advisor tool | beta | beta | No | No | No | |
| **Client-implemented tools** | | | | | | |
| &nbsp;&nbsp;Bash, text editor, memory | Yes | Yes | Yes | Yes | Yes | |
| &nbsp;&nbsp;Computer use | Yes | Yes | Yes | Yes | Yes | `computer_20251124` and older versions: beta on all five platforms. Claude Opus 5.5 accepts only `computer_toolset_20260801` (GA, no beta header) on the Claude API and Google Cloud, and still accepts `computer_20251124` on Amazon Bedrock (`shared/model-migration.md` -> Migrating to Claude Opus 5.5, breaking change 4). Claude Sonnet 5.5 accepts only the toolset on the Claude API and Google Cloud, still accepts `computer_20251124` on Amazon Bedrock, and rejects `computer_20250124` everywhere (`shared/model-migration.md` -> Migrating to Claude Sonnet 5.5, breaking change 4). Claude Opus 5.6 and Claude Sonnet 5.6 reject the earlier tools, so use the toolset with them, including on Amazon Bedrock. Claude Fable 5.2 and Claude Mythos 5.2 reject `computer_20251124` everywhere except Amazon Bedrock and reject `computer_20250124` everywhere; they take the toolset wherever computer use is offered |
| **Agentic / orchestration** | | | | | | |
| &nbsp;&nbsp;Agent Skills (Messages API) | Yes | Yes | No | No | Yes | Foundry: Hosted on Anthropic deployments only - Hosted on Azure returns a 400 |
| &nbsp;&nbsp;Programmatic tool calling | Yes | Yes | No | No | Yes | Foundry: Hosted on Anthropic deployments only - Hosted on Azure returns a 400 |
| &nbsp;&nbsp;MCP connector | beta | beta | No | No | beta | |
| &nbsp;&nbsp;Managed Agents | beta | beta | beta | No | No | Bedrock: a different SDK client and fewer features (https://platform.claude.com/docs/en/managed-agents/amazon-bedrock.md) |
| &nbsp;&nbsp;Self-hosted sandboxes | beta | beta | No | No | No | P-AWS: the worker authenticates with IAM/SigV4 or an AWS-Console API key + `AnthropicSelfHostedEnvironmentAccess` (Console environment keys don't work there); sessions on self-hosted environments cannot attach memory stores; the `GET /v1/environments/{id}/work` list endpoint is not supported, but the other work endpoints are |
| OpenTelemetry tracing - SDK spans | beta | beta | beta | beta | beta | Emitted in the application by the SDKs (`shared/opentelemetry.md`) |
| OpenTelemetry tracing - API spans (destinations) | beta | beta | No | No | No | Destinations are added through the Admin API or the Console (on P-AWS, through Amazon's gateway with SigV4 and IAM, or the Console); Messages API and Managed Agents (`shared/opentelemetry.md`) |
| **API endpoints** | | | | | | |
| &nbsp;&nbsp;Message Batches | Yes | Yes | No | No | No | |
| &nbsp;&nbsp;Files API | Yes | Yes | No | No | Yes | Foundry: Hosted on Anthropic deployments only - Hosted on Azure returns a 400 |
| &nbsp;&nbsp;Models API | Yes | Yes | No | No | No | |
| **Other** | | | | | | |
| &nbsp;&nbsp;Mid-conversation system messages | Yes | Yes | Yes | Yes | Yes | Claude Opus 5, Claude Opus 5.6, Claude Opus 5.5, Claude Opus 4.8, Claude Fable 5, Claude Fable 5.1, Claude Fable 5.2, Claude Mythos 5, Claude Mythos 5.1, Claude Mythos 5.2, Claude Sonnet 5.6, Claude Sonnet 5.5, Claude Haiku 5.5; not Claude Sonnet 5. Bedrock's InvokeModel API takes them on fewer models: no ARN-versioned models and no older Mythos models; its Converse API takes none |
| &nbsp;&nbsp;Mid-conversation tool changes | beta | beta | beta | beta | beta | Same models as mid-conversation system messages. By reference: beta `mid-conversation-tool-changes-2026-07-01`. By value or by reference, on the Claude API, Claude Platform on AWS, Claude Models on Google Cloud (Anthropic managed) and Microsoft Foundry: beta `inline-tools-2026-09-15`. Bedrock: not through the InvokeModel API, per the docs |
| &nbsp;&nbsp;Turn-scoped (`clear_at`) system messages | beta | beta | beta | beta | beta | Same models as mid-conversation system messages; beta `mid-conversation-system-clear-at-2026-08-21` (on Bedrock/Vertex pass the value as a beta) |
| &nbsp;&nbsp;Per-message `effort` (system message `output_config`) | beta | beta | beta | beta | beta | Claude Fable 5.2, Claude Mythos 5.2, Claude Fable 5.1, Claude Mythos 5.1, Claude Opus 5, Claude Opus 5.6, Claude Sonnet 5.6, Claude Opus 5.5, Claude Sonnet 5.5 and Claude Haiku 5.5 (the last two only with thinking on - Claude Sonnet 5.5 returns a 400 with `between_tools`, Claude Haiku 5.5 with `disabled`). Beta `mid-conversation-output-config-2026-07-01`; on the Claude API and Google Cloud, open to any organization that sends the header. Claude Platform on AWS: not the Mythos models. Claude in Amazon Bedrock: Claude Fable 5.1, Claude Mythos 5.1 and Claude Opus 5.5. Bedrock InvokeModel API: Claude Opus 5.6, Claude Sonnet 5.6, Claude Fable 5.2, Claude Mythos 5.2, Claude Fable 5.1 and Claude Opus 5.5, with the beta value in the request body's `anthropic_beta` array. Foundry: every model in the first list, with Claude Opus 5.6 and the Fable and Mythos models on Hosted on Anthropic deployments only |
| &nbsp;&nbsp;`thinking.display: "updates"` | beta | beta | beta | beta | beta | Claude Fable 5.2, Claude Mythos 5.2, Claude Fable 5.1, Claude Mythos 5.1, Claude Fable 5, Claude Opus 5.6, Claude Opus 5.5, Claude Sonnet 5.6, Claude Sonnet 5.5 (with adaptive thinking); beta `thinking-display-updates-2026-08-18` (pass the beta value per platform); without it `"updates"` is rejected as an unknown `display` value |
| &nbsp;&nbsp;Thinking block-binding controls | beta | beta | beta | beta | unconfirmed | `thinking.block_binding` + `input_transformations`; beta `thinking-binding-controls-2026-08-01`, the same name on the Claude API, Claude Platform on AWS, Bedrock, and Vertex. Bedrock: the `anthropic-beta` header on Claude in Amazon Bedrock, the `anthropic_beta` body field on InvokeModel. Vertex: the `anthropic-beta` HTTP header. Foundry: unconfirmed. Wherever the header is rejected, use strip-and-retry. The history-editing enforcement itself follows the rule in `shared/model-migration.md` -> Migrating to Claude Fable 5.1 from Claude Fable 5 (on Claude Opus 5.6, Claude Sonnet 5.6, Claude Fable 5.2 and Claude Mythos 5.2 it is enforced for every account) |
| &nbsp;&nbsp;Server-side `fallbacks` | beta | unconfirmed | No | No | No | `"default"` -> beta `server-side-fallback-2026-07-01`; array form -> either that or beta `server-side-fallback-2026-06-01`. The docs page doesn't name Claude Platform on AWS, so use the SDK middleware there (`shared/model-migration.md`) |
| &nbsp;&nbsp;Fast mode | Yes | No | No | Yes | Yes | Not on Claude Opus 5.6, unless the Fast Mode page lists it. Claude Opus 5.5: $8 / $40, no beta flag; on Foundry, Hosted on Azure only, as a separate `claude-opus-5-5-fast` deployment. Claude Opus 5: research preview on the first-party API, beta `fast-mode-2026-02-01` in Messages API requests, $10 / $50. Claude Fable 5.2 and Claude Mythos 5.2: SKILL.md -> Fast Mode. On Vertex, only Claude Fable 5.2 and Claude Mythos 5.2 have fast mode, plus Claude Opus 5.6 if the Fast Mode page lists it there |
| &nbsp;&nbsp;Cache diagnostics | Yes | unconfirmed | No | No | unconfirmed | Opt in with the `diagnostics` object; no beta header needed. The docs page doesn't list Claude Platform on AWS or Foundry, so test there before relying on it |
| &nbsp;&nbsp;Task budgets | beta | beta | No | beta | beta | Beta header `task-budgets-2026-03-13` |
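
Several beta rows say to pass the beta value per platform. A minimal sketch of that split for raw requests: the `anthropic_beta` body array on Bedrock InvokeModel, the `anthropic-beta` header elsewhere. The function `attach_betas` and the `surface` labels are hypothetical, and using a comma-joined header for every non-InvokeModel surface is an assumption to check per feature.

```python
def attach_betas(
    surface: str, betas: list[str], headers: dict, body: dict
) -> tuple[dict, dict]:
    """Hypothetical helper: return copies of headers and body with betas set."""
    headers, body = dict(headers), dict(body)
    if not betas:
        return headers, body
    if surface == "bedrock-invoke-model":  # hypothetical label
        # InvokeModel reads betas from the request body, as an array.
        body["anthropic_beta"] = list(betas)
    else:
        # Assumption: other surfaces take one comma-separated header.
        headers["anthropic-beta"] = ",".join(betas)
    return headers, body


flags = [
    "thinking-binding-controls-2026-08-01",
    "thinking-display-updates-2026-08-18",
]
vertex_headers, vertex_body = attach_betas("vertex", flags, {}, {})
invoke_headers, invoke_body = attach_betas("bedrock-invoke-model", flags, {}, {})
```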
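
The Web search row depends on hosting as well as platform. One way to encode it is sketched here; `web_search_tool` and its arguments are hypothetical, the full type string `web_search_20260209` is expanded from the `_20260209` suffix in the table, and per-model support for that version is not checked.

```python
from typing import Optional

BASIC = "web_search_20250305"
DYNAMIC = "web_search_20260209"  # assumed full name of the _20260209 version


def web_search_tool(platform: str, azure_hosted: bool = False) -> Optional[dict]:
    """Hypothetical helper: pick a web search tool definition, or None."""
    if platform == "Bedrock":
        return None  # web search is not supported there
    # Vertex and Foundry Hosted on Azure take the basic version only.
    basic_only = platform == "Vertex" or (platform == "Foundry" and azure_hosted)
    return {"type": BASIC if basic_only else DYNAMIC, "name": "web_search"}


print(web_search_tool("Foundry", azure_hosted=True))
```

Returning `None` rather than raising lets the caller fall back to another approach, such as a client-side search tool.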

## Claude Models on Google Cloud (Anthropic managed)

Anthropic operates this platform. The **Vertex** column and every "Google Cloud" in the Notes mean Google's Vertex AI, not this platform. Read availability from the **1P** column, except for the features below. Client setup: `shared/google-cloud-anthropic-managed.md`.

Before relying on a feature marked unconfirmed, check its page in `shared/live-sources.md`. If it has no page there, or the page doesn't name this platform, tell the user it's unconfirmed and test it first.
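
A small sketch of that reading order: this section's table first, the **1P** column otherwise, then the live-page check for unconfirmed features. The dictionaries copy only a few rows, and `status_here`, its `pages_naming_platform` argument and the returned strings are hypothetical.

```python
# A few rows from the 1P column of the main table.
ONE_P = {
    "Message Batches": "Yes",
    "Compaction": "beta",
    "Thinking block-binding controls": "beta",
}
# A few rows from this section's table; these take precedence over 1P.
EXCEPTIONS = {
    "Thinking block-binding controls": "unconfirmed",
    "Managed Agents webhooks": "unconfirmed",
    "MCP tunnels": "No",
}


def status_here(feature: str, pages_naming_platform: set[str]) -> str:
    """Hypothetical helper: resolve a feature's status on this platform."""
    value = EXCEPTIONS[feature] if feature in EXCEPTIONS else ONE_P[feature]
    if value != "unconfirmed":
        return value
    # Unconfirmed: defer to the live page only if it names this platform.
    if feature in pages_naming_platform:
        return "follow the live page"
    return "unconfirmed: tell the user and test first"


print(status_here("Thinking block-binding controls", set()))
```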

| Feature | Status here |
|---|---|
| OpenTelemetry tracing - API spans (destinations) | Only if the API tracing page in `shared/live-sources.md` names this platform (`shared/opentelemetry.md`) |
| Fast mode | Yes on Claude Opus 5.5: set `speed: "fast"` on a plain Messages request, without the `fast-mode-2026-02-01` beta flag. In Managed Agents here, only Claude Opus 5.5 has it. Claude Opus 5 has it only on the Claude API (Messages and Managed Agents), not here. Claude Fable 5.2 and Claude Mythos 5.2 have it in Messages API requests. Other models are unconfirmed; Claude Opus 4.6 with `speed: "fast"` returns a 400 here |
| Thinking block-binding controls | unconfirmed |
| Per-message `effort` (system message `output_config`) | beta on Claude Fable 5.2, Claude Mythos 5.2, Claude Fable 5.1, Claude Mythos 5.1, Claude Opus 5.6, Claude Opus 5.5, Claude Opus 5, Claude Sonnet 5.6, Claude Sonnet 5.5 and Claude Haiku 5.5 |
| Managed Agents webhooks | unconfirmed |
| MCP tunnels | No |
| Computer use | Yes; which tool versions it accepts is unconfirmed, except that Claude Fable 5.2 and Claude Mythos 5.2 reject `computer_20251124` here, as they do everywhere but Amazon Bedrock. Claude Opus 5.6 and Claude Sonnet 5.6 reject it too: use `computer_toolset_20260801` |
| Self-hosted sandboxes | beta; write your own worker against the Environments Work endpoints, because `ant beta:worker` and the SDK worker helpers aren't supported. It authenticates with Google Cloud credentials, not an environment key, and its sessions can't use memory stores |
| Server-side `fallbacks` | beta, including the `"default"` form on Claude Sonnet 5.5. If the API rejects the field, drop it and use the SDK's `BetaRefusalFallbackMiddleware` (`shared/model-migration.md`) |
| Fine-grained tool streaming | Yes - if `eager_input_streaming` returns a 400, leave it off |
| `inference_geo` (data residency) | Yes - `"global"` by default; for US-only inference, set `"us"` on each request (1.1x price). The workspace's geo settings are read-only |
| User profiles | Yes for create, retrieve, list and update; the docs don't list delete on this platform. Use the latest SDK client, or call the organization-level base URL (see this platform's page in `shared/live-sources.md`). Older clients fail in one of three ways. These send the calls to the workspace URL: Python before 2.3.0, TypeScript `@anthropic-ai/google-cloud-sdk` before 1.1.1, Java before 3.3.0, C# `Anthropic.GoogleCloud` before 1.0.1 and PHP before 1.3.0. Go before 2.3.0 has only `client.Beta.UserProfiles`. Ruby before 2.3.0 raises `NotImplementedError` |
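
The Fast mode and `inference_geo` rows both come down to extra fields on a Messages request. A minimal sketch, assuming both are top-level body fields; `extra_fields` is a hypothetical helper, and models are keyed by display name rather than API model ID.

```python
# Fast mode in Messages requests on this platform, per the table above.
FAST_YES = {"Claude Opus 5.5", "Claude Fable 5.2", "Claude Mythos 5.2"}
FAST_NO = {"Claude Opus 5", "Claude Opus 4.6"}


def extra_fields(model: str, fast: bool = False, us_only: bool = False) -> dict:
    """Hypothetical helper: fields to merge into a Messages request body."""
    fields = {}
    if fast:
        if model in FAST_NO:
            raise ValueError(f"{model} has no fast mode on this platform")
        if model not in FAST_YES:
            raise ValueError(f"fast mode is unconfirmed for {model}; test first")
        fields["speed"] = "fast"
    if us_only:
        # Set per request (1.1x price); the default is "global".
        fields["inference_geo"] = "us"
    return fields


options = extra_fields("Claude Opus 5.5", fast=True, us_only=True)
```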
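
The Fine-grained tool streaming row says to leave `eager_input_streaming` off if it returns a 400. One possible drop-and-retry shape is sketched here. `BadRequest`, `send_without_eager_on_400` and `fake_send` are hypothetical stand-ins, and the field sits on each tool definition.

```python
import copy
from typing import Callable

FIELD = "eager_input_streaming"


class BadRequest(Exception):
    """Hypothetical stand-in for the client's HTTP 400 error."""


def send_without_eager_on_400(send: Callable[[dict], dict], body: dict) -> dict:
    """Send once; on a 400, if a tool sets the field, strip it and retry once."""
    try:
        return send(body)
    except BadRequest:
        if not any(FIELD in tool for tool in body.get("tools", [])):
            raise
        retry = copy.deepcopy(body)
        for tool in retry.get("tools", []):
            tool.pop(FIELD, None)  # the field is per tool
        return send(retry)


def fake_send(body: dict) -> dict:
    """Hypothetical server that rejects the field and echoes the tools."""
    if any(FIELD in tool for tool in body.get("tools", [])):
        raise BadRequest("400")
    return {"tools": body.get("tools", [])}


body = {"tools": [{"name": "write_file", FIELD: True}]}
result = send_without_eager_on_400(fake_send, body)
```

Retrying only once, and only when a tool sets the field, keeps unrelated 400s visible instead of masking them.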

