# Preserved Thinking - Keeping Earlier Reasoning Valid Across a Conversation

> **If you arrived via `/claude-api preserved-thinking-migration` (or opened this file directly):** this is the right file. Execute the steps below in order rather than summarizing the guide back to the user - presenting the break profile, the ranked causes, and the measured result of each fix IS part of the execution. Start with Step 0 (scope, quality bar, baseline) and finish with Step 4's two deliverables: the break profile and the changes.

Preserved thinking is measured in units of **conversations that keep their reasoning, not requests that pass**. One edit to an earlier turn invalidates every thinking block after it, and the same stale block fails again on every later request that replays it - so a per-request count overstates the damage and a per-conversation count (did this conversation break, and at which turn) is the number that tells you whether a fix worked.

**What the check is, in one paragraph.** On models with preserved thinking (Claude Fable 5.2, Claude Mythos 5.2, Claude Fable 5.1, Claude Mythos 5.1, Opus 5.5+, Sonnet 5.5+, and Claude Haiku 5.5 today; the Prefix checks page lists the models and says to go append-only), each `thinking` block's `signature` records the conversation that produced it - the top-level `system` prompt, the set of `tools`, and every message before the block - and the model that produced it. When the transcript comes back, the API recomputes that record from what you sent and requires a match (a separate model check decides whether the current model can read the block at all; see "Switching models mid-conversation" in `shared/preserved-thinking-migration/causes.md`). Integrations that change nothing already sent, even indirectly, never notice. Integrations that rewrite earlier turns between requests - truncation, client-side compaction, a re-rendered system prompt, a tool list that grows when a plugin connects, a per-turn reminder injected and then stripped, old tool results trimmed later, media dropped by a size cap, a lossy round trip through the app's own message types - lose the reasoning after the edit point (`drop_block`) or fail the request (`error`). The check compares the conversation *as you sent it*, so the API's own threshold compaction and context editing never count as edits. The published explanation lives in `shared/model-migration.md` -> Migrating to Claude Fable 5.1 from Claude Fable 5 -> **Breaking change 3** (the three-step check and the append-only form of each edit; read it first if the check is new to you). This workflow restates the rules only as a lookup (the cause table and keep list in `causes.md`); its job is to find which edits *this* harness makes, prove them with the API's own response, fix them one at a time, and prove each fix the same way.
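
A toy model helps show why one edit invalidates every block after it and none before it. The sketch below is not the API's signature scheme: it assumes a plain SHA-256 digest of the prefix as a stand-in for the record, skips the normalization the real check applies, and `prefix_record`, `stale_blocks` and the sample conversation are hypothetical.

```python
import hashlib
import json


def prefix_record(system, tools, messages):
    """Hypothetical stand-in for the record a signature carries (assumption: a SHA-256 digest)."""
    payload = {
        "system": system,
        "tools": {tool["name"]: tool for tool in tools},  # name-keyed, so array order is irrelevant
        "messages": messages,
    }
    return hashlib.sha256(json.dumps(payload, sort_keys=True).encode()).hexdigest()


def stale_blocks(system, tools, messages, records):
    """Return the indexes of assistant turns whose recorded prefix no longer matches what is sent."""
    return [i for i, minted in sorted(records.items())
            if prefix_record(system, tools, messages[:i]) != minted]


SYSTEM = "Be concise."
TOOLS = [{"name": "lookup_order"}, {"name": "refund"}]
history = [
    {"role": "user", "content": "Where is my order?"},
    {"role": "assistant", "content": "It shipped."},
    {"role": "user", "content": "When does it arrive?"},
    {"role": "assistant", "content": "Tomorrow."},
]
# One record per assistant turn, minted from everything before that turn.
records = {i: prefix_record(SYSTEM, TOOLS, history[:i]) for i in (1, 3)}

appended = history + [{"role": "user", "content": "Thanks."}]
edited = [dict(message) for message in history]
edited[2]["content"] = "Arrival date?"

print(stale_blocks(SYSTEM, TOOLS, appended, records))            # []
print(stale_blocks(SYSTEM, TOOLS, edited, records))              # [3]
print(stale_blocks(SYSTEM + " Time: 15:04", TOOLS, history, records))  # [1, 3]
```

Appending leaves both records valid, an edit to a message breaks only the turns after it, and a re-rendered system prompt breaks every turn because it sits in every prefix.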

**Where this workflow sits**: the `migrate` subcommand explains the check and lists the append-only form of each edit; this workflow is its executable form - scan, measure, fix, re-measure - for a harness that already exists. `cost-optimize` is a sibling, not a prerequisite: most edits that invalidate thinking also restart the prompt cache, so a fix here usually shows up in its cache-hit numbers too, and a prefix edit found there ("audit for mid-task cache-breakers") is the same finding as a break found here. The two disciplines are very nearly the same, so a harness already append-only for caching pays nothing extra here. Once the project has an eval, Step 3 runs as a hill-climb whose metric is the drop count - one change per round, measured, kept or reverted - and the `hillclimb` subcommand is the loop to use.

Two scripts ship with this guide, extracted beside it under `shared/preserved-thinking-migration/`, and are used by Steps 1 and 2. Both are dependency-free Python 3; neither needs credentials except the probe's live modes, and neither prints them. The commands below give their paths relative to this skill's base directory (the line at the top of the prompt); run them with that directory prefixed, from the user's project directory, so that relative capture paths resolve there. A reference file is extracted beside them, `shared/preserved-thinking-migration/causes.md`: the rules for a conversation that switches models, the "Cause -> detection -> fix" table, the keep list, and the failure modes to avoid. It is a separate file so that this guide fits in one Read; Read it when a step below sends you there (Step 1.4 at the latest), not before.

- `shared/preserved-thinking-migration/prefix_diff.py` - diff consecutive request bodies in the parts the check compares, and name the difference in the API's own vocabulary; `--scan` greps a repository for the usual culprits.
- `shared/preserved-thinking-migration/drop_block_probe.py` - replay a captured conversation with the controls turned on and record what the API dropped and why, per turn and per conversation; `--self-test` is the three-request proof that the check is running (Step 0.5) and exits non-zero when it is not.

---

## Severity tiers - one-off vs. recurring

Tier every cause before planning the work. **Tiers 0-2 are one-time fixes: apply them once and the harness stops breaking. Tiers 3-4 keep costing** - they recur on every conversation that reaches them, which is why they are the ones to measure before deciding.

| Tier | Meaning | Causes | What to do |
|---|---|---|---|
| 0 | Fine - not an edit | `cache_control` markers; reordering the `tools` array; server-side threshold compaction and context editing; a retry; a regenerate, rewind, restored checkpoint or branch; the latest turn edited and resubmitted; a model switch (the model check is separate and is not a prefix edit) | Nothing. None of these change the compared prefix - keep them out of the report |
| 1 | Accidental | The system prompt re-rendered with per-request content (a date, a counter, live state); drift from an SDK or domain-model round trip | Remove the edit. Nothing about the product needs it |
| 2 | Fixable | The tool set changed mid-conversation; a same-name tool's description or schema rebuilt; a per-turn reminder injected then stripped; tail state re-rendered every turn | Apply the append-only recipe (Step 3). Adding or withdrawing a tool has an append-only form (`tool_addition` / `tool_removal`, with the entry left in `tools`). A same-name description or schema change has one only under the `inline-tools-2026-09-15` beta, where a `tool_addition` carries the new definition (Step 3); without it, keep the first-sent bytes for the life of the conversation and accept the stale definition, or offer the changed text under a new name. Append tail state as new turns rather than rewriting it |
| 3 | Recurring | Tail-kept compaction; background compaction (a second request writes the summary while the session continues, then it is swapped in); rolling truncation; a pinned document rewritten every turn | Measure the drops and decide. Without the `compact-2026-09-04` beta (on-demand compaction) no append-only client-side form exists for these: send `drop_block` from the swap onward, or strip the thinking from the kept turns; the recommended shape is simple compaction, done synchronously. With the beta, keep-tail and background compaction become append-only - see Step 3 |
| 4 | Stop | Prefix surgery to save cost - snipping, pruning old tool results, removing content after a cache breakpoint; a missing predecessor; an unrecorded strip-and-retry | No workaround exists: stop doing it. But do remove a secret, personal data or injected text (`causes.md`, failure modes) |

A tier is a property of the cause, not of one conversation: rank by tier first, then by reasoning lost within a tier (Step 3).

## Step 0: Establish scope, quality bar, and baseline

**Does your harness change earlier turns, the system prompt, or the tool list, even indirectly (a URL's bytes, an unpinned MCP tool list, a proxy)? If not, stop** - there is nothing to migrate; say so plainly.

When a replayed thinking block no longer matches and the API enforces the check, the default is a **400 error**. Dropping the thinking instead is opt-in, and it is not a fix: it trades a visible failure for the silent loss of that reasoning, and it has a cost - dropped blocks aren't billed, but Claude re-creates the reasoning it can no longer read, which can increase output tokens; the Claude Fable 5.2 migration guide calls it a stopgap ("Failure modes to avoid" in `causes.md`).

**First, establish three things - from the request and the repository where they answer it, and from the user where they don't.** This workflow is interactive by design: a capture of real request bodies, a test slice, and every live replay need the user's involvement or approval, and "which of these edits is deliberate" is a question only they can answer. State all three at the top of the report (the baseline may read "pending Step 2" at first).

1. **Scope.** If Claude Code, claude.ai or Claude Managed Agents manages the conversation history, or the Claude Agent SDK does and the system prompt given to it stays the same, there is nothing to migrate - say so and stop. If the request names files or directories, that is the scope. Otherwise it is every place the project builds the three parts of a request the check compares - the `system` prompt, the `tools` array, and the `messages` array - across every path that touches them between two requests of one conversation: the request builder, compaction or truncation, reminder or context injection, media handling, persistence and resume (anything that re-reads the conversation from a store and re-renders it), process restart and deploy, plugin or MCP connection, sub-agent transcripts, and model switching. Note distinct traffic classes (an interactive chat path and a background agent loop are different harnesses even on one key): the profile, the fixes, and every validation later run per class.

   A capture taken on an older model may carry request shapes Claude Fable 5.2 rejects before any check runs - `thinking.type` `enabled` or `disabled`, a forced `tool_choice` (`any` or `tool`), an assistant prefill as the last message, non-default `temperature`, `top_p` or `top_k` - so list them now as things to convert before measuring (Step 2.1 lists what the probe converts; it leaves a prefill alone, and that 400 shows in its "not evaluated" line). A `computer_20251124` tool (off Amazon Bedrock), or an advisor other than `claude-fable-5-2` / `claude-mythos-5-2`, is a 400 there too; a capture can't convert it, so measure that traffic on its current model if that model runs the check.

   **Also establish which platform** the code targets (Claude API, Claude Platform on AWS, Amazon Bedrock, Google Cloud Vertex AI, or Microsoft Foundry) and **which model** it runs: the check applies only to models with preserved thinking. Platforms that offer these betas use the same names but take them differently ("A beta name that never arrives" in `causes.md`); read `shared/platform-availability.md` and the platform's own documentation rather than assuming.

   Finally, establish **whether production requests get the 400 today**. The rule:

   - **On Claude Fable 5.2, Claude Mythos 5.2 and the 5.6 models the check is enforced for every account** (no record-only mode there).
   - On Claude Fable 5.1, Claude Opus 5.5, Claude Sonnet 5.5 and Claude Haiku 5.5, with the field unset, a request that fails the check might or might not get a 400 (on Bedrock and Vertex, the 400 applies to accounts and projects that first used Claude there on or after August 31, 2026; earlier ones might or might not get it), and one result promises nothing about later requests.
   - On Claude Mythos 5.1 it is enforced by default (platforms: `shared/model-migration.md` -> Who is enforced).
   - A request that sets `prefix_mismatch_behavior` opts in.
   - The docs say to go append-only or set the field, and otherwise to handle both cases.

   Confirm it from the responses production already gets: 400s from this check on some requests, or, with the beta header alone, a `thinking_mismatch_allowed` entry for each block that failed on a request that got no error (Step 2.2). To probe it directly, send the model the code targets an edited history of its own, with a thinking block after the edit, the beta header and no field: a 400 that the same request with the unedited history doesn't get means it got the error, and `thinking_mismatch_allowed` entries mean it got none; an empty array proves nothing (see Step 0.5). The Message Batches API returns 200 either way. Step 0.5 proves the enforced path - run it with a test key, never against production traffic.
2. **Quality bar.** Find the project's eval, test suite, or outcome checks for its model calls. Most fixes in this workflow are behavior-preserving by construction (they change *how* the history is carried, not what the model is told), but three are not: replacing a compaction scheme, choosing to drop thinking at a boundary, and changing what Claude is told or trusts (moving a file out of `system`, fewer reminders). Those three need the eval, but a safety fix never waits for it. If no eval exists, say so prominently in the report and do not stop: the drop count itself is a measurement, every fix that removes an edit is safe to propose, and the minimal eval recipe in Step 3 is the next step for those three.
3. **Baseline.** Two numbers, both from Step 2's probe on the same test slice: the share of conversations with at least one prefix break, and the turn at which each one first breaks. Record them before any fix. The three-arm protocol in Step 2 also asks for the eval score with the current harness (the eval's existing number, a clean baseline only if those runs got no 400s from this check) - write it down now if it exists.
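
The two baseline numbers can be sketched as below, next to the per-request count that overstates the damage. The sketch assumes the responses are already grouped as one list of `input_transformations` arrays per conversation, in send order; `baseline` and the sample slice are hypothetical and do not describe the probe's own output format.

```python
def is_prefix_break(entries):
    """True when a response reports at least one block dropped for a changed history."""
    return any(entry.get("type") == "thinking_dropped"
               and entry.get("reason") == "prefix_binding_mismatch"
               for entry in entries)


def baseline(conversations):
    """Hypothetical helper. Assumed input: {name: [input_transformations, one per request]}."""
    first_break = {}
    broken_requests = 0
    for name, responses in conversations.items():
        for turn, entries in enumerate(responses, start=1):
            if is_prefix_break(entries):
                broken_requests += 1
                first_break.setdefault(name, turn)  # keep only the earliest broken turn
    share = len(first_break) / len(conversations) if conversations else 0.0
    return share, first_break, broken_requests


DROP = {"type": "thinking_dropped", "path": "messages.1.content.0",
        "reason": "prefix_binding_mismatch"}
test_slice = {  # illustrative data
    "conversation-a": [[], [], []],
    "conversation-b": [[], [DROP], [DROP], [DROP]],  # one stale block, replayed three times
}
print(baseline(test_slice))  # (0.5, {'conversation-b': 2}, 3)
```

One edit shows up as three broken requests but as one broken conversation, first broken at turn 2; the share and the turn are the numbers to record.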

## Step 0.5: Prove the mechanism is wired

Before trusting any measurement, run one deliberately broken conversation and confirm the API reports it. The probe's self-test sends three requests - one mint and two replays: it mints a thinking block with a one-turn conversation, replays it honestly as turn two (expect `input_transformations: []`), then replays it with the first user message edited (expect one `{"type": "thinking_dropped", ...}` entry with `reason: "prefix_binding_mismatch"`, and - on the Claude API - the diagnosis header naming `pattern=first_message_rewritten`):

```text
python3 shared/preserved-thinking-migration/drop_block_probe.py --self-test --model <the target model id> --yes
python3 shared/preserved-thinking-migration/drop_block_probe.py --self-test --model <the target model id> --yes --mode error   # expect the 400 instead
```

The probe always sends the `thinking-binding-controls-2026-08-01` beta value; add `--beta <value>` for any other beta your production requests carry (the bare command is enough on the Claude API). The probe is first-party only: it authenticates against `/v1/messages` with `ANTHROPIC_API_KEY` (sent as `x-api-key`) or `ANTHROPIC_AUTH_TOKEN` (sent as a bearer token; when both variables are set only the token is sent) and cannot replay captures taken on Amazon Bedrock or Google Cloud Vertex AI - there, run the account's own client and read `input_transformations` from its responses.

Each run sends three short requests, billed at the model's normal rates - state the cost and get the user's approval first, as for every run that exercises the model. If the edited replay comes back with no drop (the probe prints `NOT WIRED` and exits 1), stop: the check is not running for this request, and every later number would be meaningless. Look for the wrong model id, a platform without the controls, a missing header, a misspelled field, or a gateway or proxy between the harness and the API that drops the `anthropic-beta` header or the `block_binding` field (run the self-test through the same path production uses). If the honest replay reports a drop, stop too: something in the probe's path is already editing the history - a proxy, an SDK middleware, a serializer - and that is finding number one. Record both responses in the report.
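
On a platform where the probe cannot run, the same decision can be made by hand from the two replay responses. A minimal sketch, assuming `drop_block` mode and that each argument is the response's `input_transformations` array; `self_test_verdict` and its return strings are hypothetical, not the probe's code.

```python
def prefix_drops(entries):
    """Entries that report a block dropped because the history changed."""
    return [entry for entry in entries
            if entry.get("type") == "thinking_dropped"
            and entry.get("reason") == "prefix_binding_mismatch"]


def self_test_verdict(honest, edited):
    """Hypothetical verdict over the honest and edited replays (assumes drop_block mode)."""
    if prefix_drops(honest):
        return "stop: the path already edits the history"
    if not prefix_drops(edited):
        return "stop: not wired"
    return "wired"


DROP = {"type": "thinking_dropped", "path": "messages.1.content.0",
        "reason": "prefix_binding_mismatch"}
print(self_test_verdict(honest=[], edited=[DROP]))  # wired
print(self_test_verdict(honest=[], edited=[]))      # stop: not wired
```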

## Step 1: Find the edits

Three sources locate the edits, in order of evidence: the API's own diagnosis (Step 2), the diff of consecutive request bodies, and the code. Do the diff and the code read in this step; they tell you where to look before you spend money on replays, and they are what localizes a break to a line of code after the API has named its shape.

### 1.1 Capture what the harness actually sends

Capture the exact request bodies of a few normal conversations - every request, in send order, JSON as it went over the wire, including the assistant turns with their `thinking` blocks and `signature` values exactly as the API returned them. Include one conversation long enough to trigger compaction or truncation, one that connects a plugin or tool mid-session, and one resumed from storage or after a restart, where the product has them. Capture at the HTTP layer where possible (an SDK hook, a logging transport, a proxy) rather than from the application's own message objects - the second kind of capture hides exactly the re-serialization this check catches. If requests pass through a gateway, proxy, or model router on the way to the API, capture them as they leave that layer: a router can rewrite the system prompt, the tools, or the history after your code has built the request. Store one conversation per `.jsonl` file, one request body per line. Ten to thirty conversations are enough; they are also Step 2's test slice.

Capture the request body and the `anthropic-beta` header only - never `x-api-key` or `Authorization`; an MCP server's `authorization_token` in the body is sent as the harness sent it (the connector's tools are part of what the check compares), so capture with a test-scoped token and rotate it afterwards. The probe reads nothing else and warns when a capture carries a credential.
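
A capture hook can be sketched as below, assuming the HTTP layer hands over the raw body bytes and a header mapping. `capture_line` and `append_capture` are hypothetical helpers; the beta value is returned to the caller so that any other beta your production requests carry can be passed to the probe with `--beta`.

```python
import json
from pathlib import Path


def capture_line(raw_body, headers):
    """Hypothetical helper: one JSONL line for the body, plus the anthropic-beta value only."""
    # Parse and re-serialize so a pretty-printed body fits on one line; the values are unchanged.
    line = json.dumps(json.loads(raw_body), separators=(",", ":"))
    # Allowlist a single header, so x-api-key and Authorization are never kept.
    beta = next((value for name, value in headers.items()
                 if name.lower() == "anthropic-beta"), None)
    return line, beta


def append_capture(capture_dir, conversation_id, raw_body, headers):
    """Append the request to its conversation's .jsonl file, in send order."""
    line, beta = capture_line(raw_body, headers)
    path = Path(capture_dir) / f"{conversation_id}.jsonl"
    path.parent.mkdir(parents=True, exist_ok=True)
    with path.open("a", encoding="utf-8") as handle:
        handle.write(line + "\n")
    return beta  # pass production beta values to the probe with --beta
```

An allowlist is safer than deleting known secrets: a credential header added later is excluded without a code change.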

**Handling captures.** A capture is the conversation as the end users had it, and it cannot be redacted without breaking the measurement (the check compares the bytes). Keep captures outside the repository (or ignored by version control), never commit them or an eval set derived from them, run the scripts on a machine that is allowed to hold that data, and delete them when done. The probe's `--json` output is safe to share once you have searched it for any part of your key or token: it holds request ids, statuses, entries, headers, digests, token counts and file names, but no message content. Error text for the conversation check's own 400s is stored as a reconstruction of their fixed form (block path, fixed clause and first-changed-message diagnostic - never the server line itself), and every other error is reduced to its type and field path because API validation messages can echo request values (the full text still prints on the terminal). `prefix_diff.py`'s output is not safe to share, because its attribution lines quote changed content.

If the application cannot capture bodies yet, adding that capture is itself the first diff of this workflow: it is the measurement channel for everything after it.

### 1.2 Diff consecutive pairs

```text
python3 shared/preserved-thinking-migration/prefix_diff.py captures/conversation-0001.jsonl
```

For each pair of consecutive requests the script reports `MATCH`, `MISMATCH` with a verdict in the API's vocabulary - `kind=system_changed; pattern=system_rerendered; sections=system; changed_validated=system.0` - and an attribution line that names the site and the first changed character:

```text
system[0] changed at char 53: "... Be concise." -> "... Be concise. Current time: 2026-09-02T15:04:05Z."
tools: lookup_order description changed at char 23: "...order by id." -> "...order by id. Today is 2026-09-02."
messages[2] (user) content[1] (text) removed: {"text":"<reminder>Answer in one sentenc...
messages[1..2] removed (assistant, user)
```

Two lines matter as much as the verdict. The first is `replayed thinking blocks in the later request: N`: when N is 0 the pair proves nothing about preserved thinking (there was no block to check), which is common for the first pair of every conversation and for harnesses that strip thinking. The second is the `!` chain line (printed as `CHAIN-BREAK`, counted in the exit status), which is a break, not a warning. It fires when the already-sent turns come back with their thinking blocks changed in a way the API rejects: the kept blocks must be a contiguous window of the original sequence (dropping from the front, from the back, or both is fine), so a block removed from the middle, or a reorder, fails the block after the gap. Unremoved summarized messages also fire it.
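
The contiguous-window rule can be sketched as a sublist test. It assumes each block is identified by its `signature` and that both lists cover only the already-sent turns; `is_contiguous_window` is a hypothetical name, not the script's function.

```python
def is_contiguous_window(original, kept):
    """Hypothetical check: True when kept is an unbroken, in-order slice of original."""
    size = len(kept)
    return any(original[start:start + size] == kept
               for start in range(len(original) - size + 1))


signatures = ["s1", "s2", "s3", "s4"]  # assumption: blocks are identified by signature
print(is_contiguous_window(signatures, ["s2", "s3"]))        # True: front and back dropped
print(is_contiguous_window(signatures, ["s1", "s3", "s4"]))  # False: removed from the middle
print(is_contiguous_window(signatures, ["s2", "s1"]))        # False: reordered
```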

The comparison ignores what the API ignores:

- `cache_control` markers
- string content versus a single text block
- leading and trailing whitespace of a text block, and whitespace-only text blocks
- key order, and the order of tools in the array (they are compared as a name-keyed set)
- a `defer_loading` tool that no tool result, tool-search result, or `tool_addition` has named yet
- request parameters outside `system` / `tools` / `messages`
- the messages before the last threshold compaction block (the check on `messages` restarts there; the diff says when it compared from one)
- the thinking blocks themselves
- the smaller cases that the script's header lists (such as a tool field left at its default, or one turn split into several messages)

Interior whitespace, `tool_use.input` values, tool-result text, image bytes, and every other difference count. Treat the script's `pattern` as a guess in the API's words - the API's own header in Step 2 is the authority when the two differ.
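
A few of these rules can be sketched as a normalization pass applied to both sides before comparing. It covers only top-level blocks and tool order (not deferred tools, compaction blocks, or the smaller cases), assumes `redacted_thinking` is skipped like `thinking`, and the helper names are hypothetical rather than taken from `prefix_diff.py`.

```python
def without_cache_control(item):
    """Copy a block or tool definition without its cache_control marker."""
    return {key: value for key, value in item.items() if key != "cache_control"}


def normalize_content(content):
    """Hypothetical, partial normalization of one message's content."""
    if isinstance(content, str):
        content = [{"type": "text", "text": content}]  # a string equals a single text block
    blocks = []
    for block in content:
        if block.get("type") in ("thinking", "redacted_thinking"):  # second type is an assumption
            continue
        block = without_cache_control(block)
        if block.get("type") == "text":
            block["text"] = block["text"].strip()  # outer whitespace only; interior still counts
            if not block["text"]:
                continue  # whitespace-only text block
        blocks.append(block)
    return blocks


def normalize_tools(tools):
    """Key by name so array order is ignored; dict equality already ignores key order."""
    return {tool["name"]: without_cache_control(tool) for tool in tools}


marked = [{"type": "text", "text": " Hi there\n", "cache_control": {"type": "ephemeral"}}]
print(normalize_content("Hi there") == normalize_content(marked))       # True
print(normalize_content("Hi there") == normalize_content("Hi  there"))  # False
```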

### 1.3 Read the code

```text
python3 shared/preserved-thinking-migration/prefix_diff.py --scan path/to/repo
```

The scan prints `file:line` leads grouped by cause - timestamps and environment reads inside prompt builders, slicing of the messages array, tool lists mutated after session start, the opening message rebuilt from state, tool results trimmed after the fact, reminder tags stripped with a regex, thinking blocks filtered out, round trips through the app's own message model, media caps and URL re-signing. **They are regex leads, not findings**: read each one, and confirm it with the pair diff or the API's response before it goes in the report. The scan is optional; the checklist below is not. An application can always express an edit in words the patterns do not know, so a scan with no leads is not proof of compliance, and a scan with leads is a reading list - the pair diff is the instrument.

Whatever the scan finds, read these by hand - this checklist is the mandatory part of Step 1.3; they are where the edits hide:

- **Prompt assembly**: is anything in `system` or in the first user message computed per request - date or time, working directory, account or user line, git status, memory or instruction files re-read from disk, feature flags, model or client version strings, a token or turn counter?
- **Tool declaration**: is `tools` built from live state (connected MCP servers, plugins, permissions, a feature flag) so that it can differ between request 1 and request 2? Are descriptions or schemas rendered with anything dynamic?
- **History management**: any path that shortens, summarizes, reorders, or rewrites messages already sent - sliding windows, keep-last-N, client-side summaries, "micro-compaction" of old tool results, media caps, context-length recovery after an error - and whether any turns are replayed verbatim after a summary (that decides which recipe applies - Step 3's, or the betas section of `shared/preserved-thinking-migration/causes.md`).
- **Injection**: anything appended to a user turn for one request only (reminders, status lines, token counts) and removed or rebuilt on the next.
- **Modes**: does entering a mode (plan, read-only) swap the tool list or the system prompt in place? Withdraw and re-offer tools with `tool_removal` / `tool_addition`, and deliver the mode's instructions as an appended message.
- **Tools listed in the prompt**: are the callable tools named in the system prompt, behind one generic dispatcher tool? Then adding or removing one is a system prompt edit: keep the prompt fixed and announce each change in an appended message ("You can now call X").
- **Persistence and resume**: does the conversation round-trip through a database or an ORM, and does the replay rebuild messages from those objects rather than from the stored wire JSON? Does a restart, a resume, a deploy, or a new template version re-render the system prompt or the opening message?
- **Thinking handling**: does any code filter `thinking` / `redacted_thinking` blocks (a serializer that skips a block with empty `thinking` text counts: the text is empty by default and the `signature` carries the reasoning), reorder them, store their text truncated or re-wrapped (a modified thinking block is its own 400), or retry a 400 by stripping them without recording that it did?
- **Sessions**: can a thinking block from one conversation be replayed under another (shared session keys, multiplexed users)?
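
The **Injection** item above is the easiest to see in code. This sketch contrasts a reminder added to one request only with one stored in the history, and tests whether request 2 still starts with exactly what request 1 sent; all function names and message text are hypothetical.

```python
import copy


def text(value):
    return {"type": "text", "text": value}


def inject_then_strip(history, user_text, reminder):
    """Hypothetical edit: the reminder is sent but never stored, so the next request lacks it."""
    history.append({"role": "user", "content": [text(user_text)]})
    request = copy.deepcopy(history)
    request[-1]["content"].append(text(reminder))
    return request


def append_only(history, user_text, reminder):
    """Hypothetical fix: the reminder is stored with the turn and replayed as sent."""
    history.append({"role": "user", "content": [text(user_text), text(reminder)]})
    return copy.deepcopy(history)


def prefix_kept(build):
    """True when the second request begins with the first request's messages, unchanged."""
    history = []
    first = build(history, "Where is my order?", "<reminder>turn 1</reminder>")
    history.append({"role": "assistant", "content": [text("It shipped.")]})
    second = build(history, "When does it arrive?", "<reminder>turn 2</reminder>")
    return second[:len(first)] == first


print(prefix_kept(inject_then_strip))  # False
print(prefix_kept(append_only))        # True
```

The same "request 2 starts with request 1" comparison makes a cheap unit test for any request builder on the checklist.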

### 1.4 Name each edit and decide whether it is deliberate

For every pair-diff verdict and every confirmed lead, record: the cause in the API's words (the `pattern`), the site in the code, which traffic class it is on, and whether the edit is **deliberate** (a compaction the product relies on; a user-invoked reset that starts a new conversation) or **accidental** (a timestamp nobody needed in the system prompt; a plugin landing inline on request 2). Accidental edits are removed outright in Step 3. Deliberate ones are replaced by their append-only form, or - where none exists yet - measured and decided (Step 2's caveats, Step 3's last section). The table under "Cause -> detection -> fix" in `shared/preserved-thinking-migration/causes.md` is the lookup for both: Read that file now if you have not yet, and check every candidate against its "Keep list" before it goes in the report.

## Step 2: Measure with `drop_block` on a test slice

The API's response is the only ground truth. The client-side diff can miss what it cannot see (media bytes behind a URL, an edit in a part of the request the capture didn't include) and can flag what the API tolerates; the response cannot.

### 2.1 The request shape

Every request in the test slice carries the beta header and sets the behavior **explicitly** - this is what turns enforcement on for every request, and it is what adds the report to the response:

```http
POST /v1/messages
anthropic-beta: thinking-binding-controls-2026-08-01

{"model": "<the target model>", "max_tokens": 4096,
 "thinking": {"type": "adaptive", "block_binding": {"prefix_mismatch_behavior": "drop_block"}},
 "system": ..., "tools": [...],
 "messages": [ ...the full history with thinking blocks replayed verbatim... ]}
```

Rules that save a debugging hour:

- The field without the header is, today, a 400 ending in `block_binding: Extra inputs are not permitted`. That 400 doesn't mean the check ran. The header without the field does **not** turn enforcement on or change what the model receives: on a request that gets no error, the API records the check and lists each block that failed as a `thinking_mismatch_allowed` entry (2.2) - the zero-risk way to find edits in production traffic. To measure what enforcement costs, set the field; it is the per-request opt-in.
- `prefix_mismatch_behavior` takes `"error"` or `"drop_block"`. Write exactly that field name; the probe removes any other key it finds under `block_binding` and says which.
- The `block_binding` object is accepted, under the header, wherever the request's `thinking` type allows it, so it can stay in place across a model switch when every model in the route accepts it with the type sent. On a model that runs the check, that type is `adaptive`: `enabled` is a 400 on Claude Fable 5.2, and Claude Sonnet 5.5's `"between_tools"` rejects `block_binding`, so the probe replays it as `adaptive`. On a model without preserved thinking the object is a no-op that still reports model-check drops. With thinking `"disabled"`, sending `block_binding` is a 400 on every model.
- Keep everything else in the request exactly as production sends it. The probe touches only fields outside the compared prefix and prints each change: the header, this field, `max_tokens` (capped, see 2.3), `stream` (off unless asked), `tool_choice` (set to `none`, see 2.3), and the thinking configuration - a request with no `thinking` configuration is given `{"type": "adaptive"}` (on Claude Fable 5.2 that is what a request without the key already runs with), `enabled`, `between_tools` or `disabled` is rewritten to `adaptive`, `temperature` becomes 1 and `top_p` / `top_k` are removed; none of those changes the verdict. `system`, `tools` and `messages` go out exactly as captured.
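
The rules above can be sketched as one function that prepares a captured body for replay and leaves the compared prefix alone. It is not the probe's code: `prepare_replay` and resetting the other `thinking` keys when the type is rewritten are assumptions.

```python
import copy

BETA = "thinking-binding-controls-2026-08-01"


def prepare_replay(body, beta_header="", behavior="drop_block", max_tokens_cap=16):
    """Hypothetical helper; the default cap of 16 matches the probe's default (see 2.3)."""
    if behavior not in ("error", "drop_block"):
        raise ValueError("prefix_mismatch_behavior takes 'error' or 'drop_block'")
    out = copy.deepcopy(body)  # system, tools and messages are never modified below

    thinking = out.get("thinking") or {}
    if thinking.get("type") in (None, "enabled", "between_tools", "disabled"):
        thinking = {"type": "adaptive"}  # assumption: keys tied to the old type are discarded
    thinking["block_binding"] = {"prefix_mismatch_behavior": behavior}
    out["thinking"] = thinking

    out["max_tokens"] = min(out.get("max_tokens", max_tokens_cap), max_tokens_cap)
    out["stream"] = False
    if out.get("tools"):  # set on every request that declares tools (see 2.3)
        out["tool_choice"] = {"type": "none"}
    if "temperature" in out:
        out["temperature"] = 1
    out.pop("top_p", None)
    out.pop("top_k", None)

    # Keep the production beta values and add the controls value once.
    betas = [value.strip() for value in beta_header.split(",") if value.strip()]
    if BETA not in betas:
        betas.append(BETA)
    return out, {"anthropic-beta": ",".join(betas)}
```

Returning the header together with the body keeps the pair inseparable, which avoids both failure shapes: the field alone (a 400) and the header alone (which does not turn enforcement on).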

### 2.2 What the response tells you

**Detect drops from the request diff.** `prefix_diff.py` over consecutive requests (Step 1.2) is the detector: it reads only what your harness sent, so it works whatever shape the response takes. The surfaces below confirm and explain what it finds.

Three surfaces, in order of reliability:

1. **`input_transformations`** (response body, top-level, sibling of `usage`) - the contract. With the header it is present on every response from a thinking-capable model: `[]` when nothing was dropped and nothing failed, otherwise one entry per block, of two types:
   - `{"type": "thinking_dropped", "path": "messages.7.content.0", "reason": "prefix_binding_mismatch"}`: the block was removed.
   - `thinking_mismatch_allowed` (same `path`, `reason` always `prefix_binding_mismatch`): the block failed the prefix check on a request that got no error (possible on Claude Fable 5.1, for example, with the field unset), so it reached the model unchanged and was billed; every block after the edit gets one, and a request that sets the field never does (the probe always sets the field, so it reads such an entry as the field stripped en route: turn not evaluated, run inconclusive).

   `path` indexes the `messages` array as you sent it. `reason` is one of:
   - `prefix_binding_mismatch` - your history changed; this workflow's subject.
   - `model_binding_mismatch` - the conversation switched to a model that cannot read the block; not a bug in your code (see "Switching models mid-conversation" in `shared/preserved-thinking-migration/causes.md`).
   - `organization_binding_mismatch` - a Claude Fable 5.2, Claude Mythos 5.2, Opus 5.6, Sonnet 5.5+ or Claude Haiku 5.5 block sent by another account (same section).

   The probe flags any other reason as `WARN`. Dropped blocks are not billed, whichever the reason. Ignore entries whose `type` or `reason` you don't recognize; later checks add values. When streaming, the array arrives on the `message` object in `message_start` (and again in the final `message_delta` only after a mid-stream server-side model fallback). Without the header the field is absent and drops are silent.
2. **A diagnosis header, if present.** Some responses that report a drop (or a 400 in `error` mode) also carry a response header named `anthropic-thinking-prefix-mismatch` - **which can be missed on streamed responses** (the probe's `--stream` mode may then print no "why:" line), so read it as a second check and detect from the request diff. **Anthropic has not published this header; it may change or stop without notice. Use it if present; never depend on it.** If it is there, its `pattern` and `changed_validated` fields are hints - the shape of the edit, in the same words `prefix_diff.py` uses, and the first changed path in the request - and the probe prints them on its "why:" line. Treat its absence as "no diagnosis", not "no break": the detail (kind, pattern, changed path) is only given for blocks your own organization created - for other blocks the header carries only the bare fact - and a partner cloud's proxy is not guaranteed to forward it.
3. **The 400 text in `error` mode** - the same diagnosis as one sentence, for code that never sees headers: ``messages.7.content.0: Invalid `signature` in `thinking` block. The block is bound to a different conversation. Remove the block, or set `thinking.block_binding.prefix_mismatch_behavior` to "drop_block". Content that preceded this block when it was created is missing from this request, starting at `messages.2`.`` It usually ends with one sentence naming the first changed path, as in that example (the sentence varies with the kind of edit and is sometimes absent). The request is rejected before any output; retrying the same body fails the same way (production handling: "Failure modes to avoid" in `causes.md`).
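
Reading the first surface can be sketched as below, assuming a non-streamed response already parsed into a dict and paths of the form `messages.N.content.M`. `summarize` and its return shape are hypothetical; it separates an absent field (no information) from an empty array (nothing dropped) and skips values it does not recognize.

```python
from collections import Counter

DROP_REASONS = {"prefix_binding_mismatch", "model_binding_mismatch",
                "organization_binding_mismatch"}


def summarize(response):
    """Hypothetical reader: (counts, earliest message index with a prefix failure), or None."""
    entries = response.get("input_transformations")
    if entries is None:
        return None  # field absent: drops are silent, so this response says nothing
    counts = Counter()
    prefix_failures = []
    for entry in entries:
        kind, reason = entry.get("type"), entry.get("reason")
        if kind == "thinking_dropped" and reason in DROP_REASONS:
            counts[reason] += 1
        elif kind == "thinking_mismatch_allowed":
            counts[kind] += 1
        else:
            continue  # unrecognized type or reason: ignore it
        if reason == "prefix_binding_mismatch":
            # Assumption: path looks like "messages.7.content.0".
            prefix_failures.append(int(entry["path"].split(".")[1]))
    return dict(counts), min(prefix_failures, default=None)


response = {"input_transformations": [  # illustrative entries
    {"type": "thinking_dropped", "path": "messages.9.content.0", "reason": "prefix_binding_mismatch"},
    {"type": "thinking_dropped", "path": "messages.7.content.0", "reason": "prefix_binding_mismatch"},
    {"type": "some_future_type", "path": "messages.1.content.0", "reason": "other"},
]}
print(summarize(response))  # ({'prefix_binding_mismatch': 2}, 7)
```

The index is the first block that failed, so the edit lies somewhere before it in the prefix; it is not the edit's own location.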

**The token-counting endpoint runs the same conversation check.** `/v1/messages/count_tokens` applies it to the replayed blocks: in `error` mode it returns the same 400 (with the diagnosis header when that is present); in `drop_block` mode it returns 200 and leaves the dropped block out of the count. A harness that counts tokens before each request meets the 400 there first. The count endpoint costs nothing and samples nothing, so it is the cheapest first-break pass: replay the slice against it in `error` mode (`drop_block_probe.py --count-tokens --mode error`) before a paid `/v1/messages` replay. It returns no `input_transformations`, so it answers "is anything broken, and where", not "how many blocks".
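
A minimal sketch of that first-break pass over one conversation. `first_break` and the injected `count_tokens` callable are hypothetical: the callable is assumed to POST the body to `/v1/messages/count_tokens` with the header and return `(status, text)`. It also assumes each captured body has a `thinking` object and that `max_tokens` and `stream` must be left off a count request.

```python
import copy
from typing import Callable, Optional

MARKER = "bound to a different conversation"
GENERATION_ONLY = ("max_tokens", "stream")  # assumption: not sent to the count endpoint


def first_break(
    requests: list[dict],
    count_tokens: Callable[[dict], tuple[int, str]],  # hypothetical transport
) -> Optional[tuple[int, str]]:
    """Return (turn, error text) of the first binding 400, or None if there is none."""
    for turn, captured in enumerate(requests, start=1):
        body = copy.deepcopy(captured)  # leave the capture untouched
        for field in GENERATION_ONLY:
            body.pop(field, None)
        # Assumption: the captured body already carries a thinking object.
        binding = body["thinking"].setdefault("block_binding", {})
        binding["prefix_mismatch_behavior"] = "error"
        status, text = count_tokens(body)
        if status == 400 and MARKER in text:
            return turn, text
        if status != 200:
            # Any other failure leaves the turn unevaluated; do not report it as clean.
            raise RuntimeError(f"turn {turn} not evaluated: HTTP {status}: {text}")
    return None
```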

None of the three says *which line of your code* made the edit. That is what Step 1's diff and scan are for: the header's `pattern` and `changed_validated` tell you where in the request to look; the pair diff tells you what changed there; the scan tells you who wrote it.

### 2.3 Run the slice

```text
python3 shared/preserved-thinking-migration/drop_block_probe.py captures/ --dry-run                       # validates the capture, prints the plan, sends nothing
python3 shared/preserved-thinking-migration/drop_block_probe.py captures/ --yes --count-tokens --mode error  # free first pass on the token-counting endpoint: 400s mark the breaks
python3 shared/preserved-thinking-migration/drop_block_probe.py captures/ --yes --json probe.json         # drop_block replay; one conversation per file
python3 shared/preserved-thinking-migration/drop_block_probe.py captures/ --yes --mode error              # the loud arm (prefix_mismatch_behavior "error"), if you want the 400 text
```

Nothing is sent without `--yes`: a bare invocation prints the plan and stops. For CI, a non-zero exit is the signal - the probe exits 0 with no break, 1 when a conversation was inconclusive, 2 when at least one conversation broke (not severity-ordered); the diff script exits 1 on any mismatch or chain break.
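
A minimal sketch of a CI gate over those exit codes; `gate` and its messages are hypothetical. It fails the build on any non-zero code and keeps "inconclusive" distinct from "broke" in the log.

```python
import subprocess

PROBE_EXIT = {
    0: "no break",
    1: "inconclusive: fix the measurement",
    2: "break: at least one conversation lost reasoning",
}


def gate(cmd: list[str]) -> tuple[bool, str]:
    """Hypothetical helper: run the probe command and return (passed, message)."""
    code = subprocess.run(cmd, check=False).returncode
    # Only exit 0 passes; an inconclusive run is not a clean run.
    return code == 0, PROBE_EXIT.get(code, f"unexpected exit code {code}")
```

Pass it any of the `--yes` commands above as an argument list. `python3` itself also exits 2 when it cannot open the script path, so read the probe's output before treating a 2 as a break.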

Replaying a request does not run the application's own tools - the capture already holds their results - but server-side tools in the request (web search, code execution, MCP connectors) would run again on the API side if the model called them. To prevent that, the probe sets `tool_choice` to `none` on every request that declares tools (`tool_choice` is outside the compared prefix), so no tool, server-side or the harness's own, can be called during a replay. Do not remove tools from the capture to the same end: the tool set is part of what the check compares, and removing one would turn every request into a `tool_set_changed` break.

Every replayed request is billed; the probe caps `max_tokens` at 16 by default because the verdict is decided before the first output token. This spends real money: estimate it from the slice (requests × their input size at current rates - fetch the rates, don't quote remembered ones) and get the user's approval once, for the whole measurement budget of this workflow, before the first run. `--max-requests` and `--max-conversations` cap a first run. Use a key from the same organization as the capture (a dedicated key or workspace there is ideal): a capture replayed with another organization's key is not diagnosed, so the run teaches nothing about the harness.
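
A minimal sketch of three of the fields a replay changes (2.1 lists the rest, including the beta header), plus the budget arithmetic. Both helpers are hypothetical, not the probe's code; they assume the captured body has a `thinking` object compatible with a 16-token cap, that `tool_choice` takes the form `{"type": "none"}`, and that you pass in per-million-token rates fetched today.

```python
import copy

REPLAY_MAX_TOKENS = 16  # the verdict is decided before the first output token


def replay_body(captured: dict, mode: str = "drop_block") -> dict:
    """Hypothetical helper: opt one captured request in; system, tools and messages stay as captured."""
    body = copy.deepcopy(captured)
    body["max_tokens"] = REPLAY_MAX_TOKENS
    # Assumption: the capture already carries a thinking object.
    body["thinking"].setdefault("block_binding", {})["prefix_mismatch_behavior"] = mode
    if body.get("tools"):
        # Blocks tool calls without editing the compared tool set (assumed wire shape).
        body["tool_choice"] = {"type": "none"}
    return body


def estimate_usd(input_tokens: list[int], in_rate: float, out_rate: float) -> float:
    """Hypothetical helper: cost of one replay; rates are USD per million tokens, fetched by the caller."""
    input_cost = sum(input_tokens) * in_rate
    output_cost = len(input_tokens) * REPLAY_MAX_TOKENS * out_rate  # every reply hits the cap
    return (input_cost + output_cost) / 1_000_000
```

Multiply the single-replay figure by the number of replays you expect across Steps 2 and 3 to get the budget to approve.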

**What to log per request** (the probe records all of it; production telemetry should too): the conversation id and turn index; the number of thinking blocks replayed in the request; every `input_transformations` entry; the `anthropic-thinking-prefix-mismatch` header if present; the HTTP status and, on a 400, the error text; the request id; and a client-side digest of the three bound parts - a hash of the canonical `system`, of the name-keyed `tools`, and of `messages` up to each replayed thinking block - so that the request where the digest changed can be found without the header.
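
A minimal sketch of that client-side digest. The helper names are hypothetical, "canonical" is assumed to mean key-sorted JSON, and a tool entry without a `name` (such as a toolset) is keyed by its own hash. It is stricter than the API's check (it also flags tolerated changes such as an appended deferred tool or the oldest thinking block removed), so treat a hit as a place to run the pair diff.

```python
import hashlib
import json

THINKING_TYPES = {"thinking", "redacted_thinking"}


def _hash(value) -> str:
    # Assumption: key-sorted compact JSON is a good enough canonical form.
    text = json.dumps(value, sort_keys=True, separators=(",", ":"), ensure_ascii=False)
    return hashlib.sha256(text.encode("utf-8")).hexdigest()[:16]


def prefix_digest(body: dict) -> dict:
    """Hypothetical helper: hash system, name-keyed tools, and the prefix of each thinking block."""
    messages = body["messages"]
    blocks = {}
    for i, message in enumerate(messages):
        content = message["content"]
        if isinstance(content, str):
            continue  # a plain string holds no thinking block
        for j, block in enumerate(content):
            if block.get("type") in THINKING_TYPES:
                key = block.get("signature") or block["data"]
                blocks[key] = _hash([messages[:i], content[:j]])
    return {
        "system": _hash(body.get("system")),
        "tools": _hash({tool.get("name") or _hash(tool): tool for tool in body.get("tools", [])}),
        "blocks": blocks,
    }


def changed_parts(previous: dict, current: dict) -> list[str]:
    """Name what differs between the digests of two consecutive requests."""
    parts = [name for name in ("system", "tools") if previous[name] != current[name]]
    for key, digest in current["blocks"].items():
        # A block seen for the first time has nothing to compare against.
        if previous["blocks"].get(key, digest) != digest:
            parts.append(f"messages before block {key[:12]}")
    return parts
```

Logging the digest rather than the text keeps conversation content out of telemetry.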

**The counting rule.** Count *new* dropped blocks per conversation, not entries per request. A block that fails once fails again on every later request that replays it, so a ten-turn conversation with one edit at turn 3 shows entries on eight responses but has one break. Identify a dropped block by the thinking block itself, not by the path: resolve each entry's `path` to the block in the body you sent and key it by its `signature` (a `redacted_thinking` block by its `data`). Paths shift whenever the history is truncated or compacted, and the same block would be counted again at its new index. The probe does this and keeps the path in the record. Its per-conversation summary gives `first_break_turn`, `distinct_dropped_blocks` (the turns of reasoning the conversation lost) and the patterns seen. The share of conversations with a first break is the baseline from Step 0, and the first-break turn is what you compare against the code: the request where the digest changed is the first one sent after the edit.
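
A minimal sketch of the counting rule, assuming each turn is a pair of the request body as sent and the response's `input_transformations`. `resolve` and `summarize` are hypothetical names; the two output keys match the probe's summary.

```python
def resolve(body: dict, path: str):
    """Follow a path such as 'messages.7.content.0' into the body that was sent."""
    node = body
    for part in path.split("."):
        node = node[int(part)] if part.isdigit() else node[part]
    return node


def summarize(turns: list[tuple[dict, list[dict]]]) -> dict:
    """Hypothetical helper: one summary per conversation, from (body, entries) pairs."""
    seen = set()
    first_break_turn = None
    for turn, (body, entries) in enumerate(turns, start=1):
        for entry in entries:
            if entry.get("type") != "thinking_dropped":
                continue
            if entry.get("reason") != "prefix_binding_mismatch":
                continue  # model-check drops are counted separately
            block = resolve(body, entry["path"])
            # Key on the block, so a shifted path does not count it twice.
            seen.add(block.get("signature") or block["data"])
            if first_break_turn is None:
                first_break_turn = turn
    return {"first_break_turn": first_break_turn, "distinct_dropped_blocks": len(seen)}
```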

**Suspect the test slice before the harness.** A slice that never replays a thinking block produces a perfect score and proves nothing - the probe warns when a conversation's maximum replayed-thinking count is zero. Check that number first, on every run. The first request of every conversation replays nothing by definition; an adaptive-thinking model may answer a short turn with no thinking block at all (Claude Fable 5.1 at its default effort often does, so a slice of short exchanges can carry no thinking anywhere); a harness that strips thinking before sending has nothing to check. The slice must also be captured on the target model: a block minted by a model without preserved thinking carries no conversation record for the check to verify, so replaying such a capture can never show a prefix break (the probe prints the capture's model ids - check them). Before replaying, count the `thinking` blocks in the captured assistant turns (the probe's `--dry-run` prints the number it will replay). If the production traffic genuinely carries little thinking, say so in the report - that is a finding about exposure, not a pass - and, for a capture made specifically to test the harness, drive the conversations with tasks that need reasoning or capture them with `output_config.effort` raised (`"max"` on Claude Fable 5.2) so that the assistant turns hold thinking; keep everything else as production sends it. A zero on a slice that replays thinking on most turns is the result you want; on any other slice it is a broken measurement.
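
A minimal sketch of that pre-flight check, assuming the capture is loaded as a mapping from conversation id to its request bodies in order. `check_slice` is hypothetical, and coverage is defined here (an assumption) as the share of non-first requests that replay at least one thinking block.

```python
THINKING_TYPES = {"thinking", "redacted_thinking"}


def replayed_thinking(body: dict) -> int:
    """Count the thinking blocks in the assistant turns of one request."""
    return sum(
        block.get("type") in THINKING_TYPES
        for message in body["messages"]
        if message["role"] == "assistant" and not isinstance(message["content"], str)
        for block in message["content"]
    )


def check_slice(conversations: dict[str, list[dict]], target_model: str) -> dict:
    """Hypothetical helper: report coverage and the reasons a zero would be meaningless."""
    warnings = []
    later = covered = 0
    for cid, requests in conversations.items():
        counts = [replayed_thinking(body) for body in requests]
        if max(counts, default=0) == 0:
            warnings.append(f"{cid}: never replays thinking")
        if any(body["model"] != target_model for body in requests):
            warnings.append(f"{cid}: not captured on {target_model}")
        # The first request replays nothing by definition, so it is left out.
        later += len(counts[1:])
        covered += sum(1 for count in counts[1:] if count)
    return {"coverage": covered / later if later else 0.0, "warnings": warnings}
```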

### 2.4 The three-arm protocol (validation against the eval)

When the project has an eval, treat the migration as an A/B/C experiment on one frozen set of inputs.

- **Arm 1** is the harness as it is today: the eval's existing score, no new run (a clean baseline only if those runs got no 400s from this check).
- **Arm 2** is the same harness with `drop_block` set in the eval runner's configuration (never in production code), with `input_transformations` recorded per response and joined to each conversation's score and token usage; the join answers whether the conversations that lost reasoning scored worse or used more tokens, and by how much.
- **Arm 3** is the harness after Step 3's fixes, again with `drop_block` set; the target is no `prefix_binding_mismatch` entries on the slice (model-check entries are counted separately: "Switching models mid-conversation" in `causes.md`) and a score within noise of Arm 1.

Report the three scores, the token usage and the two drop counts side by side, per traffic class.
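
A minimal sketch of the Arm 2 join. The row layout (`traffic_class`, `score`, `tokens`, `entries`) and `arm2_split` are hypothetical: one row per conversation, with `entries` holding every `input_transformations` entry it received.

```python
from collections import defaultdict
from statistics import mean


def arm2_split(rows: list[dict]) -> dict:
    """Hypothetical helper: mean score and tokens per (traffic class, lost or intact)."""
    groups = defaultdict(list)
    for row in rows:  # assumed keys: traffic_class, score, tokens, entries
        lost = any(
            entry.get("type") == "thinking_dropped"
            and entry.get("reason") == "prefix_binding_mismatch"
            for entry in row["entries"]
        )
        groups[(row["traffic_class"], "lost" if lost else "intact")].append(row)
    return {
        key: {
            "n": len(group),
            "score": mean(row["score"] for row in group),
            "tokens": mean(row["tokens"] for row in group),
        }
        for key, group in groups.items()
    }
```

Report `n` beside each mean. The two groups are not randomized (a longer conversation has more turns in which to break), so compare the lost group with the same conversations' Arm 1 scores as well.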

### 2.5 Caveats that change what the measurement means

- **Keep-tail and background compaction have no append-only client-side form without the `compact-2026-09-04` beta.** Summarizing older turns and keeping the newest ones verbatim fails on the kept turns (their thinking was produced with the full history present); compacting off the critical path and swapping the summary in later fails the same way for every turn produced above the swap point. The choices are: server-side compaction or context editing where the product can use them; simple compaction (summary plus the new turn, nothing older replayed); keep the scheme and strip thinking from the retained turns as a deterministic, recorded strip; or keep the scheme and send `drop_block` (equivalent in effect: both lose the same reasoning; the strip is explicit, `drop_block` is one field). Measure the scheme you keep - Arm 2 tells you what it costs - record the decision, and do not assume a compaction rewrite is required. With the beta (on-demand compaction; Step 3), its append-only form is one more scheme to measure the same way, with Arm 2 as its before number.
- **Same-name tool definition changes and tools that re-list.** Under `mid-conversation-tool-changes-2026-07-01`, `tool_addition` is by reference, so it cannot express "the same tool, now with a different description", and a connector whose tool list changes on reconnect has no natural append-only form. Strictly, one exists - declare the revised tool under a new name with `defer_loading: true`, announce it with `tool_addition`, and withdraw the old name with `tool_removal` - but where `inline-tools-2026-09-15` is not available the simpler answer, and the recommendation, is to freeze each tool's text for the life of the conversation and replay it: stale but valid. Where that beta is available, send the changed definition by value instead (Step 3).
- **Cloud platforms run the check too** (Amazon Bedrock, Claude Platform on AWS, Google Cloud and Microsoft Foundry). The Beta headers page states that platforms that offer these betas use the same names; each beta's own page lists its platforms, and for any other platform, read that platform's own documentation and `shared/platform-availability.md` before assuming the controls are offered. On every platform the response is the only place the result is visible, and whether the diagnosis header is forwarded on a 200 is up to the platform. Where the controls are not offered the opt-in test does not apply, and recovery from a 400 is Step 3's strip-and-retry, recorded and persisted.
- **The Message Batches API** never fails an item on this check while the field is unset: it drops the failing blocks (or, on some models, can let them through) and sends no diagnosis header. Set `"error"` explicitly if batch items should fail.
- **A request with the field unset can pass silently**: no dropped blocks and no 400. The exception is where the check is enforced by default (the 5.6 models, Claude Fable 5.2, Claude Mythos 5.2 and, on the Claude API, Vertex and Foundry, Claude Mythos 5.1): there a request with the header alone still gets the 400. Where it is not enforced, a request with the header alone gets `thinking_mismatch_allowed` entries instead, so sending the header in production and logging those entries finds the edits without changing what the model receives - a record-only pass worth running before Step 2's replay; its entries are a lower bound on what `drop_block` would remove. The field opts a replayed request in, one request at a time, with the rest of production untouched. The same fact is the production hazard: copying the field into production code opts every request that carries it into enforcement, and every conversation that breaks today starts losing its reasoning (or failing) at once - do not do that before Step 3's fixes have landed.
- **Two checks share the response.** A conversation that moves to a model that cannot read the block gets `model_binding_mismatch` entries; those are expected, unbilled, not a 400 in any test to date, and not a harness bug - but they are reasoning lost, so the probe counts them apart from prefix breaks and the report states them (see "Switching models mid-conversation" in `shared/preserved-thinking-migration/causes.md`). Only `prefix_binding_mismatch` is this workflow's metric.

## Step 3: Fix one cause per diff, re-measure, keep or revert

Work the causes in order of **turns of reasoning lost**: for each cause, sum `distinct_dropped_blocks` over the conversations whose first-break diagnosis carried that pattern (the probe's per-conversation summary gives both; a conversation with an early break loses more blocks than one that breaks late) - the cause that breaks every conversation at turn 2 comes before the one that breaks a tenth of them at turn 30.
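
A minimal sketch of that ranking. `first_break_turn` and `distinct_dropped_blocks` are the probe's summary fields; `first_break_pattern`, the `undiagnosed` bucket and `rank_causes` are hypothetical names, so map them to whatever your summary holds.

```python
from collections import Counter


def rank_causes(summaries: list[dict]) -> list[tuple[str, int]]:
    """Hypothetical helper: (pattern, turns of reasoning lost), largest first."""
    lost = Counter()
    for summary in summaries:
        if summary["first_break_turn"] is None:
            continue  # this conversation never broke
        # Assumed key; a break with no diagnosis still has to be counted.
        pattern = summary.get("first_break_pattern") or "undiagnosed"
        lost[pattern] += summary["distinct_dropped_blocks"]
    return lost.most_common()
```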

**When several causes hit the same request** - the usual case in a harness that grew over time - the unit of work is the *attribution line*, not the pattern. Run `prefix_diff.py` on the first-break pair of each conversation; every line it prints (`system[0] changed at char 78`, `messages[0] (user) content[0] (text) changed`, `messages[2] (user) content[1] (text) removed`, ...) is one edit with one site in the code, and the API reports only the earliest of them (the header names the first failing block's cause; the kind says `multiple`). Rank the lines, fix each as **its own diff**, and measure each fix with the pair diff: the fix is right when *that line* disappears from the first-break pair. Use the probe for the end-to-end re-measure only after the whole set of lines on that pair is gone - the drop count cannot move while any edit on the first-break pair remains, so a probe run after a single correct fix will show the same breaks. Do not read that as "the fix did nothing" and revert it; read the pair diff.

Each cause that earns a place becomes **its own diff** (one cause per diff, so a revert is clean and the effect is attributable). Diffs are **proposed by default** - presented to the user with the attribution line they clear and the measurement that will prove it - and **applied only when the user asks**. Measure an applied diff with the pair diff first. Once the first-break pair is clean, re-run the probe on the same slice, compare the share of conversations with a break and the first-break turn against the previous kept state, and, when the eval exists and the change is one of the behavior-affecting kinds, re-run Arm 3. A diff whose attribution line goes to MATCH is kept; a diff that changes nothing in the pair diff is either a miss (the slice didn't exercise that path - extend the slice, not the claim) or a wrong diagnosis; a diff that clears its line but moves the eval is recorded and, unless made for safety, reverted. Never keep or revert on one conversation's swing; the slice is the unit.
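
The keep-or-revert rule can be sketched as a function of the attribution lines. A minimal sketch: `judge_fix` and its decision names are hypothetical, `before` and `after` are assumed to be the sets of lines `prefix_diff.py` prints for the slice's first-break pairs, and `eval_moved` is your own judgment that Arm 3 left the noise band.

```python
def judge_fix(
    target: str,
    before: set[str],
    after: set[str],
    eval_moved: bool = False,  # assumption: judged over the whole slice
    for_safety: bool = False,
) -> dict:
    """Hypothetical helper: decide one diff from the pair diff, not from the drop count."""
    cleared = target in before and target not in after
    if not cleared:
        decision = "investigate"  # the slice missed the path, or the diagnosis is wrong
    elif eval_moved and not for_safety:
        decision = "record and revert"
    elif eval_moved:
        decision = "record and keep"
    else:
        decision = "keep"
    # The probe's drop count cannot move while any line is left on the pair.
    return {"decision": decision, "rerun_probe": cleared and not after}
```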

Accidental edits are removed. The recipes below are the append-only forms for the deliberate ones, the same shapes Anthropic's own agent products use (the "Cause -> detection -> fix" table in `shared/preserved-thinking-migration/causes.md` maps each pattern to its recipe here, and its model-switch section covers a harness that routes between models). They share one principle: **the transcript is the source of truth, and everything the model needs to know later is added at the tail, never written into the head.**

**Freeze the rendered prompt; deliver changes as appended messages.** Render the system prompt once, at the start, and store the bytes with the conversation; every later request of that conversation sends those bytes - across restarts, deploys, template updates, and client versions - not what this turn would render. Move every per-session or per-request fact out of `system` and out of the opening message: date and time, the user or account line, working directory, environment, instruction files only you control, feature flags, model and client version. Announce them once in the first user turn (or in a `role: "system"` message appended after it), then send only deltas, as a new appended message that says what changed ("Primary working directory: /repo/worktrees/x (was /repo)"). A file your user expects Claude to follow can go in a user message. Text they wouldn't expect Claude to trust, such as a file other people can edit or stored memory, goes only in a `tool_result`. A fix that changes `system`, `tools` or the opening message is an edit too: running conversations keep those from their last successful request (details and exceptions: `causes.md`, failure modes). Mid-conversation `role: "system"` messages carry system-prompt authority and join the record later blocks are checked against, so a change sent this way is as strong as a re-rendered prompt and invalidates nothing; a plain one needs no beta on Claude Fable 5.2 (only `clear_at` and the tool-change blocks below do). The prompt is rendered again only at deliberate boundaries - a new conversation, a user-invoked reset, a request after compaction that sends no thinking blocks - declared in the logs so a diff there is not mistaken for a bug.
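
A minimal sketch of the freeze-and-append shape. The `Conversation` class is hypothetical; it assumes the facts are text only you control, that facts are added or changed but never removed, and that all three attributes are persisted together.

```python
import copy


class Conversation:
    """Hypothetical store: the prompt is rendered once, later facts go to the tail."""

    def __init__(self, rendered_system: str):
        self.system = rendered_system  # stored as rendered, never rendered again
        self.messages: list[dict] = []
        self.announced: dict[str, str] = {}  # facts the model has already been told

    def add_user_turn(self, text: str, facts: dict[str, str]) -> None:
        self.messages.append({"role": "user", "content": text})
        lines = []
        for name, value in facts.items():
            old = self.announced.get(name)
            if old is None:
                lines.append(f"{name}: {value}")
            elif old != value:
                lines.append(f"{name}: {value} (was {old})")
        if lines:
            # Appended right after the user message; nothing earlier is touched.
            self.messages.append({"role": "system", "content": "\n".join(lines)})
            self.announced.update(facts)

    def request(self) -> dict:
        return {"system": self.system, "messages": copy.deepcopy(self.messages)}


conversation = Conversation("You are a coding assistant.")
conversation.add_user_turn("Start.", {"Primary working directory": "/repo"})
conversation.messages.append({"role": "assistant", "content": "Ready."})
conversation.add_user_turn("Continue.", {"Primary working directory": "/repo/worktrees/x"})
print(conversation.messages[-1]["content"])
# Primary working directory: /repo/worktrees/x (was /repo)
```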

**Declare the initial tool set at the start; never edit an entry; surface late tools and withdrawals by reference.** If tools may ever be used, declare at least one non-deferred tool from the first request: deferring all of them can get a 400.

- **Small fixed set.** Build the full `tools` array before the first request, with `defer_loading: true` on tools that may not be ready; store the array as sent and replay it.
- **Large catalogue the model will mostly never use, or a tool that connects later** (an MCP server, a plugin, a permission granted mid-session). Leave not-yet-enabled tools out of `tools`. On the turn one becomes available, append it to `tools` with `defer_loading: true` (a deferred tool nothing has referenced yet is outside the compared prefix, so appending it is safe, as the docs' tool-change section says) and announce it with a `tool_addition` block in an appended `role: "system"` message (beta `mid-conversation-tool-changes-2026-07-01`). Never append a regular tool.
- **Placement.** The announcing message must follow a user message, such as the `tool_result` turn. Right after a paused assistant turn that ends in a server-tool result, a text-only system message is accepted but a tool change is a 400, so resume that turn first.
- **Withdrawal.** A tool whose provider goes away is never removed from the `tools` array: announce a `tool_removal` block in an appended `role: "system"` message (same beta) and leave the definition in place, returning an ordinary "not available" error if the model still calls it.
- **Tool text.** Freeze each tool's description and schema text for the life of the conversation - a refreshed token, a date, a live listing, or a version string inside a description is a re-render.
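
A minimal sketch of an append-only tool set. The `state` layout and all helper names are hypothetical. The wire shape of `tool_addition` and `tool_removal` blocks is not spelled out here, so the sketch takes a `make_block(kind, name)` callable that you write from the Mid-conversation system messages page.

```python
import copy
from typing import Callable, Optional

BlockMaker = Callable[[str, str], dict]  # hypothetical: (kind, tool name) -> wire block


def _announce(state: dict, block: dict) -> None:
    if state["messages"][-1]["role"] != "user":
        raise ValueError("a tool change must follow a user message")
    state["messages"].append({"role": "system", "content": [block]})


def add_late_tool(state: dict, tool: dict, make_block: BlockMaker) -> None:
    """Announce a tool by reference and, if it is new, append it as deferred."""
    _announce(state, make_block("tool_addition", tool["name"]))
    if all(known["name"] != tool["name"] for known in state["tools"]):
        # The copy freezes the text; a re-listed tool keeps its stored definition.
        state["tools"].append({**copy.deepcopy(tool), "defer_loading": True})
    state["withdrawn"].discard(tool["name"])


def withdraw_tool(state: dict, name: str, make_block: BlockMaker) -> None:
    """Announce the removal; the definition stays in the tools array."""
    _announce(state, make_block("tool_removal", name))
    state["withdrawn"].add(name)


def refuse_if_withdrawn(state: dict, tool_use: dict) -> Optional[dict]:
    """Return an ordinary error result for a call to a withdrawn tool, else None."""
    if tool_use["name"] not in state["withdrawn"]:
        return None
    return {
        "type": "tool_result",
        "tool_use_id": tool_use["id"],
        "content": f"{tool_use['name']} is not available",
        "is_error": True,
    }
```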

**With the tool search tool in the request, keep a tool out of `tools` until it is available.** Search can find and call a deferred tool (the Tool search page), so append the tool with `defer_loading: true` and a `tool_addition` block on the turn it becomes available.

**Keep per-turn reminders in the history.** A reminder that should apply to one turn goes out as a turn-scoped system message, `{"role": "system", "clear_at": "next_user_message", "content": "..."}`, appended after the `tool_result` message it applies to (beta `mid-conversation-system-clear-at-2026-08-21`; a `role: "system"` message must follow a user message, or an assistant message that ends in a server-tool result - anywhere else it is a 400, not a binding failure). **Every earlier copy stays where it is**, byte for byte: a cleared message renders nothing, costs no input tokens, and is still part of the record the thinking is checked against. On Sonnet 5.5, don't send a reminder, in any form, after every tool result. Three details: a turn-scoped message carries `text` content only; it takes no `cache_control` marker, so put the cache breakpoint on the user turn before it; and a user message that holds only `tool_result` blocks counts as the "next user message" that clears it. Without that beta, append the reminder as a `text` block after the `tool_result` blocks in the same user message and leave earlier copies in place; the model acts on the newest one. Rewording, rebuilding from current state, or deleting a copy already sent is an edit like any other. The same rule covers any mid-conversation `role: "system"` message: persist it with the transcript and replay it, including in sub-agent transcripts.
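
A minimal sketch of both reminder forms. `append_tool_results` and its `clear_at_beta` flag are hypothetical; `messages` is assumed to be the persisted transcript, so each reminder is stored at the moment it is first sent.

```python
from typing import Optional


def append_tool_results(
    messages: list[dict],
    results: list[dict],
    reminder: Optional[str] = None,
    clear_at_beta: bool = False,  # hypothetical flag: the clear_at beta is enabled
) -> None:
    """Append the tool_result turn and its reminder; earlier copies are never touched."""
    content = list(results)
    if reminder and not clear_at_beta:
        # Without the beta: a text block after the results, in the same user message.
        content.append({"type": "text", "text": reminder})
    messages.append({"role": "user", "content": content})
    if reminder and clear_at_beta:
        # With the beta: a turn-scoped system message right after the user message.
        messages.append(
            {"role": "system", "clear_at": "next_user_message", "content": reminder}
        )
```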

**Size old messages before they are sent, never after.** Tool results, documents, and images are sized at ingestion - truncate the output, downscale the image, count the tokens - before the first request that carries them, and never touched again. Later trimming goes through server-side context editing (tool-result clearing, thinking clearing) or server-side compaction, which do not count as edits. For images specifically, the options in order of preference:

- (a) **Downscale at ingestion** so that keeping every image in the history is affordable - the only option that loses nothing.
- (b) **Return generated or fetched images inside the `tool_result` of the tool that produced them**, because server-side context editing can clear old tool results without a client edit, whereas there is no server-side way to prune an image that sits in a plain user turn.
- (c) If a client-side cap over user-turn images is unavoidable, make what it strips a deterministic function of the append-only history, stripping down to the cap *minus a headroom* so that a crossing happens once every N images rather than on every request - and say plainly that each crossing is still an edit that costs the reasoning after it.
- (d) The Files API (`file_id`) is for content whose *bytes* would otherwise drift between turns (a re-fetched URL, a re-encoded upload) - it does not reduce the tokens an image costs, so it is not a cap.
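
A minimal sketch of option (c). The helper names and the placeholder text are hypothetical. The number of images stripped depends only on how many the stored history holds, and it moves in steps of `headroom + 1`, so the outgoing prefix is stable between crossings and after a restart.

```python
import copy

PLACEHOLDER = {"type": "text", "text": "[image removed]"}  # hypothetical, fixed text


def images_to_strip(total: int, cap: int, headroom: int) -> int:
    """Oldest images to strip; assumes 0 <= headroom <= cap."""
    if total <= cap:
        return 0
    step = headroom + 1  # going from cap + 1 down to cap - headroom
    crossings = (total - cap - 1) // step + 1
    return crossings * step


def apply_image_cap(history: list[dict], cap: int, headroom: int) -> list[dict]:
    """Build outgoing messages from the append-only history, which is left unchanged."""
    outgoing = copy.deepcopy(history)
    slots = [
        (message["content"], index)
        for message in outgoing
        if message["role"] == "user" and not isinstance(message["content"], str)
        for index, block in enumerate(message["content"])
        if block.get("type") == "image"  # top-level only; tool_result images are skipped
    ]
    for content, index in slots[: images_to_strip(len(slots), cap, headroom)]:
        content[index] = dict(PLACEHOLDER)
    return outgoing


print([images_to_strip(n, cap=5, headroom=2) for n in range(4, 11)])
# [0, 0, 3, 3, 3, 6, 6]
```

With a cap of 5 and a headroom of 2 the prefix changes at the 6th and 9th image; with no headroom it would change on every image past the 5th.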

**Store and echo wire bytes; never rebuild history from a domain model.** Persist the `messages` array exactly as sent and the assistant content exactly as received - in particular `tool_use.input` as the API produced it (keep a normalized copy for your own execution if you need one, but echo the original) and text blocks untrimmed. A round trip through ORM objects, dataclasses, or a "normalize" pass is where interior whitespace, number formatting, key coercion, and string-versus-block shapes drift; the check tolerates only the differences Step 1.2 lists.
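
A minimal sketch of keeping the two copies apart. `record_assistant_turn` and the whitespace-trimming `normalize` step are hypothetical stand-ins for your own execution path; `content` is assumed to be the assistant content parsed straight from the response JSON.

```python
import copy


def normalize(arguments: dict) -> dict:
    """Hypothetical clean-up for local execution only: trim string arguments."""
    return {
        key: value.strip() if isinstance(value, str) else value
        for key, value in arguments.items()
    }


def record_assistant_turn(history: list[dict], content: list[dict]) -> list[dict]:
    """Store the content as received and return separate, normalized tool calls."""
    # The echo copy: same blocks, same order, text untrimmed, input unmodified.
    history.append({"role": "assistant", "content": copy.deepcopy(content)})
    return [
        {
            "id": block["id"],
            "name": block["name"],
            "arguments": normalize(copy.deepcopy(block["input"])),
        }
        for block in content
        if block.get("type") == "tool_use"
    ]
```

Later requests are built from `history` only; the returned calls are executed and then discarded.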

**Compact in a shape the check honours.** Prefer server-side compaction (its `instructions` parameter takes your own summarization prompt; on models with preserved thinking, threshold compaction with custom `instructions` summarizes without the earlier thinking, while on-demand compaction's summarizer always reads it) or context editing - after a threshold compaction block the check on `messages` restarts, while `system` and `tools` stay checked. Threshold compaction writes its summary with the model named in the request; an on-demand compaction request can name another supported model, but kept turns' thinking stays valid only if every compaction request since it was produced ran on a model with preserved thinking.

Client-side, the recommended shape is simple compaction: when the conversation grows too long, summarize it into one message and start the next request with that summary and the new user turn, replaying nothing older - no earlier turns, no earlier thinking. The summary is a plain user message, so there is no thinking left to fail the check. "Summarize the last N turns and drop the rest" is simple compaction too, as long as nothing older than the summary is replayed verbatim. Never compact in the middle of a tool round (an assistant turn whose `tool_use` is still waiting on its `tool_result` goes back with its thinking intact).

If the product keeps a verbatim tail, strip the `thinking` and `redacted_thinking` blocks from the retained turns - text and tool calls stay - and make the strip a deterministic function of the stored compacted transcript (every assistant turn older than the compaction boundary goes out without thinking), so the same bytes go out on every later request and after a restart; a harness that re-derives the transcript from a store that still holds the thinking needs a recorded marker to get the same result. A rolling keep-last-N scheme pays this at every compaction (Step 2.5 compares the strip with `drop_block`). Name compaction in the logs as the one sanctioned boundary where the prefix legitimately changes.
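
A minimal sketch of keep-tail compaction with a recorded marker. The helper names and the `boundary` index are hypothetical; it assumes every retained assistant turn has text or a tool call left after the strip, and that `boundary` is persisted with the transcript.

```python
THINKING_TYPES = {"thinking", "redacted_thinking"}


def in_tool_round(messages: list[dict]) -> bool:
    """True when the last message is an assistant turn still waiting on a tool_result."""
    last = messages[-1]
    if last["role"] != "assistant" or isinstance(last["content"], str):
        return False
    return any(block.get("type") == "tool_use" for block in last["content"])


def compact(messages: list[dict], summary: str, keep: int) -> dict:
    """Hypothetical helper: summary plus the last `keep` messages, with the marker."""
    if in_tool_round(messages):
        raise ValueError("finish the tool round before compacting")
    tail = messages[-keep:] if keep else []
    stored = [{"role": "user", "content": summary}] + tail
    return {"messages": stored, "boundary": len(stored)}  # persist both


def outgoing(state: dict) -> list[dict]:
    """Same stored state in, same messages out: turns before the boundary lose thinking."""
    result = []
    for index, message in enumerate(state["messages"]):
        content = message["content"]
        old = index < state["boundary"]
        if old and message["role"] == "assistant" and not isinstance(content, str):
            kept = [block for block in content if block.get("type") not in THINKING_TYPES]
            message = {**message, "content": kept}
        result.append(message)
    return result
```

Choose `keep` so that the tail does not start with a `tool_result` whose `tool_use` was summarized away.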

**Where the product can use one of two newer betas, its append-only form is one more scheme to measure**: `compact-2026-09-04` (on-demand compaction; the Compaction and preserved thinking page names its models and platforms) for background and keep-tail compaction, `inline-tools-2026-09-15` for tools learned mid-session, same-name tool changes and connectors that re-list. Recipes and rules: "Append-only forms under newer betas" in `shared/preserved-thinking-migration/causes.md`; check the platform pages for availability first.

**Remove thinking only as a contiguous run, and record every strip.** The check accepts any contiguous window of the original thinking blocks (adjacent ones in a turn count as one) - a run dropped from the front (the oldest first; after a compaction block, the oldest after it), a run dropped from the back, or both - and nothing else: a block removed from the middle, or a reorder, fails the block after the gap and every one after that. When a 400 forces a strip-and-retry, strip from the rejected block onward (a trailing run; strip every thinking block if the history holds `role: "system"` messages or two same-role messages in a row) and persist that the strip happened, so later requests send the same stripped history, not the refused blocks. Once a block is removed, leave it out: putting it back invalidates the thinking produced while it was gone.
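
A minimal sketch of both rules. The helper names are hypothetical; `is_window` assumes one id per run of adjacent thinking blocks, and `strip_after_400` assumes the rejected path has the `messages.N.content.M` form from the 400 text.

```python
THINKING_TYPES = {"thinking", "redacted_thinking"}


def is_window(original: list[str], kept: list[str]) -> bool:
    """True when kept is a contiguous, in-order slice of the original block ids."""
    if not kept:
        return True
    if kept[0] not in original:
        return False
    start = original.index(kept[0])
    return original[start : start + len(kept)] == kept


def strip_after_400(messages: list[dict], rejected_path: str) -> list[dict]:
    """Hypothetical helper: return the history to persist and retry with."""
    _, i, _, j = rejected_path.split(".")
    cut = (int(i), int(j))
    roles = [message["role"] for message in messages]
    if "system" in roles or any(a == b for a, b in zip(roles, roles[1:])):
        cut = (0, 0)  # these histories lose every thinking block
    result = []
    for m, message in enumerate(messages):
        content = message["content"]
        if not isinstance(content, str):
            content = [
                block
                for b, block in enumerate(content)
                if not (block.get("type") in THINKING_TYPES and (m, b) >= cut)
            ]
        result.append({**message, "content": content})
    return result
```

Write the returned list back to the store before retrying, so the refused blocks cannot return on a later request.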

**Keep conversations apart.** A block from another conversation fails as `kind=unrelated` / `pattern=foreign_prefix`. That is a session-keying bug, not a prefix edit; fix the key. Reasoning cannot be carried into a new conversation: a branch that replays the history unchanged up to the fork keeps it; anything else starts from a summary.

**When no natural append-only form exists for a shape** - keep-tail or background compaction without the `compact-2026-09-04` beta, a same-name tool definition change or a connector that re-lists without the `inline-tools-2026-09-15` beta (the rename-and-withdraw form above exists but is rarely worth it) - the diff is the decision, not a code change. Measure the cost with Arm 2, choose `"error"` (a mismatch can only mean a bug, fail loudly; not an option while a measured-but-unfixed cause remains) or `"drop_block"` (degrade, keep serving) for production, set it explicitly under the header, and log `input_transformations` or the 400s either way. Record the cause as *measured and decided* in the report, with the setting chosen and what it costs, so the next person doesn't re-litigate it.

**Minimal eval recipe**, for the behavior-affecting fixes when no eval exists: a frozen set of 20-30 real conversations from the capture; a per-conversation judgment that is cheapest for the workload (golden outputs to diff against, a short rubric, or an automated checker); a runner that replays one configuration and reports pass rate beside the probe's break share. Three arms, approved as one budget.

Finally, **the production setting is its own diff, and the last one**. Under the header, choose `"error"` or, as a stopgap, `"drop_block"`, and set it explicitly; do not leave the field unset, because the defaults differ by model and by surface, and an unset field can mean the check is recorded, not applied. Apply that diff only with the user's explicit approval, only after the slice shows zero new drops for every cause that was fixed, and never `"error"` in production while a measured-but-unfixed cause remains - `"error"` belongs in CI, where one multi-turn capture per traffic class replays with it so that a new prefix edit fails the build. In production, alert on the first `prefix_binding_mismatch` entry per conversation, not on the count.
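
A minimal sketch of the two production rules: which settings may be proposed, and alerting once per conversation. All names are hypothetical, and the in-memory `alerted` set stands in for whatever shared store your deployment uses.

```python
from typing import Callable


def allowed_modes(fixed_causes_clean: bool, unfixed_cause_remains: bool) -> set[str]:
    """Hypothetical helper: values that may be proposed for prefix_mismatch_behavior."""
    if not fixed_causes_clean:
        return set()  # too early: fixed causes still show new drops on the slice
    if unfixed_cause_remains:
        return {"drop_block"}  # "error" stays in CI
    return {"error", "drop_block"}


class BreakAlerter:
    """Hypothetical: alert on the first prefix break of each conversation."""

    def __init__(self, send: Callable[[str], None]):
        self.send = send
        self.alerted: set[str] = set()  # assumption: replace with a shared store

    def observe(self, conversation_id: str, turn: int, entries: list[dict]) -> None:
        if conversation_id in self.alerted:
            return  # the same stale blocks repeat on every later request
        for entry in entries:
            if entry.get("reason") == "prefix_binding_mismatch":
                self.alerted.add(conversation_id)
                self.send(f"{conversation_id}: break at turn {turn}, {entry.get('path')}")
                return
```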

Before the report, check the run against "Failure modes to avoid" in `shared/preserved-thinking-migration/causes.md`.

## Step 4: Deliverables

1. **The break profile and plan**: the Step 0 assumptions (scope, traffic classes, platform and model, enforcement status, quality bar), the Step 2 baseline (share of conversations with a break, first-break turn distribution, replayed-thinking coverage of the slice), and the causes found - each with its `pattern`, its site in the code, whether it is deliberate, and the turns of reasoning it costs - ranked by reasoning lost. Causes with no append-only form are listed as *measured and decided*, with the setting chosen.
2. **The changes**: one diff per cause, in the order proposed (and applied, when the user asked for that), each tagged *applied and measured* (break share and first-break turn before and after; Arm 3 score where the eval exists), *proposed* (with the expected effect), or *needs an eval* (the behavior-affecting kinds without one, safety fixes aside). The production setting chosen (`"error"` or `"drop_block"`) is its own, last, explicitly approved diff - applied only once the slice is clean for the fixed causes, and never `"error"` while an unfixed cause remains; state where it is set, along with the CI replay and the alert. "No changes recommended" - the slice replayed thinking on most turns and nothing was dropped - is a successful outcome; say it plainly.

**Report skeleton** (section order and required columns - keep the rest flexible):

- **Scope / traffic classes / platform and model / enforcement status / quality bar** (Step 0)
- **Baseline** - conversations with a break (share), first-break turn (median and range), replayed-thinking coverage of the slice (Step 2)
- **Causes found** - table columns: `Pattern | Site (file:line) | Traffic class | Deliberate? | Conversations affected | First-break turn | Reasoning lost (turns)` - captioned "ranked by reasoning lost"
- **Changes** - one diff per cause, numbered in application order, each tagged *applied and measured* / *proposed* / *needs an eval*, with before-and-after break share
- **Causes measured and decided** - shapes with no append-only form: what was measured, the cost of keeping it, the setting chosen
- **Reasoning lost by routing** - conversations routed to a model that cannot read their thinking (`model_binding_mismatch`), the turns affected, and the routing decision recommended
- **Production setting, CI replay, alert** - what was set where
- **Next step / approvals needed** - measurement budget, eval prerequisite, or "no changes recommended"

## Sources and live references

Facts about the check, the request fields, and the response surfaces above are snapshots; the pages win where they differ. Fetch them when the user needs the full write-ups or current availability:

- **Preserved thinking** - the platform guide (`https://platform.claude.com/docs/en/build-with-claude/preserved-thinking`), on model switches and non-Claude turns, and its pages `/prefix-checks` (the check, `prefix_mismatch_behavior`, `input_transformations`, the result by model), `/fix-bound-to-a-different-conversation` (`#drop-block-cost`) and `/change-tools-or-instructions` (`#saved-sessions`, `#tool-changes` for Step 3's tool recipe, `#server-side-trimming-details` for Tier 3).
- **The Claude Fable 5.2 migration guide** (`https://platform.claude.com/docs/en/models/fable-5-2/migration-guide`): the every-account rule.
- **The three-step check** and the append-only form of each edit: `shared/model-migration.md` § Migrating to Claude Fable 5.1 from Claude Fable 5 -> Breaking change 3, which this guide links to.
- **Extended thinking** (`https://platform.claude.com/docs/en/build-with-claude/thinking#preserved-for-model`): links to Preserved thinking -> Switch models and back.
- **Tool search** (`https://platform.claude.com/docs/en/agents-and-tools/tool-use/tool-search-tool`): `defer_loading` and search.
- **Mid-conversation system messages and tool changes** (`https://platform.claude.com/docs/en/build-with-claude/mid-conversation-system-messages`): `role: "system"` messages, `clear_at`, `tool_addition` / `tool_removal`, and defining a tool inside a message (beta `inline-tools-2026-09-15`).
- **Compaction and context editing** - the platform's server-side compaction and context-management docs (`https://platform.claude.com/docs/en/build-with-claude/compaction`, with its on-demand compaction and "Compaction and preserved thinking" pages): the shapes the check honours, including on-demand compaction (beta `compact-2026-09-04`).
- Per-platform availability of the opt-in controls: `shared/platform-availability.md`.
