# Preserved Thinking - Causes, Fixes, and the Keep List

> **Reference for `shared/preserved-thinking-migration.md`** (the `preserved-thinking-migration` workflow). This file is not a workflow: it holds four lookups that the guide uses - the rules for a conversation that switches models, the "Cause -> detection -> fix" table, the keep list, and the failure modes to avoid - kept apart from the guide so that the guide fits in one Read. Read this file when the guide sends you here (Step 1.4, Step 2, or Step 3), and use the step numbers below as references into that guide.

## Switching models mid-conversation

A harness that routes one conversation to more than one model - a cheaper model for easy turns, a fallback when the primary is unavailable, an upgrade from the model the conversation started on - meets a second check, the model check, whose results arrive in the same response as the prefix check's. The rules below describe the API's current behavior, as observed on the Claude API with `claude-opus-5`, `claude-opus-5-5`, `claude-fable-5`, and `claude-fable-5-1` in both `prefix_mismatch_behavior` modes. The Preserved thinking page (under "Sources and live references" in `shared/preserved-thinking-migration.md`) states the same rules, and its "Which model switches keep the reasoning on the Claude API" section lists which models read which blocks.

**Is the model part of what the signature records?** Yes. A `thinking` block's `signature` records the model that produced it, alongside the conversation record and the previous thinking block. When the block is replayed, the API first runs the *model check*: can the model now reading the block read blocks from the model that produced it (the page's rule: that model, or one of a fixed set of other models)? Only then does it run the *prefix check*: is the conversation before the block unchanged? The `model` field of the request is not part of the conversation record, so changing it is not an edit: **a model switch by itself never fails the prefix check.**

Per the Preserved thinking page, **model switches work the same way on every platform**: where this skill says that one model reads another's blocks on named platforms, that platform list is out of date, and the model reads them on every platform that offers both, Amazon Bedrock and Microsoft Foundry included. The account rules below still apply.
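
The order of the two checks can be sketched as a small mental model, not the API's implementation. `Block`, `judge`, and the digest strings are hypothetical, `READS` holds only a partial row, and the chain and account checks are left out.

```python
from dataclasses import dataclass
from typing import Optional


@dataclass(frozen=True)
class Block:  # hypothetical stand-in for what a signature records
    producer: str          # model that produced the block
    record: Optional[str]  # digest of the earlier conversation; None if it carries none


# Partial table (assumption: fill in the rest from the Preserved thinking page).
READS = {"claude-fable-5-1": {"claude-opus-5", "claude-fable-5"}}


def judge(block: Block, reader: str, current_record: str) -> str:
    """Hypothetical helper: predict the verdict for one replayed block."""
    # Model check first: an unreadable block is dropped and never prefix-checked.
    if block.producer != reader and block.producer not in READS.get(reader, set()):
        return "model_binding_mismatch"
    # Prefix check second, and only when the block carries a record to compare.
    if block.record is not None and block.record != current_record:
        return "prefix_binding_mismatch"
    return "kept"


fable_block = Block("claude-fable-5-1", "digest-a")
print(judge(fable_block, "claude-opus-5", "digest-b"))     # model_binding_mismatch
print(judge(fable_block, "claude-fable-5-1", "digest-b"))  # prefix_binding_mismatch
```

The reader's name never enters the second comparison, which is why a switch alone cannot fail it.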

**Does a switch break the check?** As of 2026-09-03, a model switch does not fail a request: an upgrade, a downgrade, a round trip, and a downgrade combined with an edit all return 200, in `"error"` mode and in `"drop_block"` mode. `"error"` makes *edits* loud; it does not make a *model switch* loud, because the model check has no error setting: a block the current model cannot read is dropped, not rejected. Read the Preserved thinking page for the current rule. What differs by direction is whether the earlier reasoning is used:

- **Upgrade (an older model's blocks replayed to Claude Fable 5.1): nothing to do.** Claude Fable 5.1 reads thinking produced by Claude Opus 5 and Claude Fable 5, among other earlier models (the Preserved thinking page's "Which model switches keep the reasoning on the Claude API" section has the full list). The blocks are kept, fed to the model, and counted in input tokens, and `input_transformations` is `[]`. A block from one of these earlier models carries no conversation record for Claude Fable 5.1 to compare, so an edit made before such a block does not invalidate it; a conversation migrated from Claude Opus 5 can only break on the turns Claude Fable 5.1 produces from then on.
- **Downgrade (Claude Fable 5.1's blocks replayed to Claude Opus 5 or Claude Fable 5): the reasoning is lost for that request, not the request.** The older model cannot read them, so the API leaves them out of that call, reports each one as `{"type": "thinking_dropped", "reason": "model_binding_mismatch", "path": ...}` when the beta header is on, and does not bill the dropped tokens. As of 2026-09-03 this is not a 400 in either mode, and there is no diagnosis header (that header belongs to the prefix check). Your `messages` array is never edited: the blocks stay in your history.
- **Round trip (Claude Fable 5.1, then an older model, then Claude Fable 5.1 again): nothing is lost, provided the client keeps the history intact.** Back on Claude Fable 5.1 every block is read again - the ones from before the switch, the older model's own thinking block, and the ones minted after the return. Observed through four turns: a Claude Fable 5.1 block minted after the older model's turn is valid, and the chain of Claude Fable 5.1 blocks is unaffected by a turn from another model between them. Sending the same four-turn history back to the older model drops exactly the Claude Fable 5.1 blocks and keeps the older model's own.
- **Claude Opus 5.5 runs the same prefix check, and sits beside Claude Fable 5.1, not under it.** Everything in this file that names Claude Fable 5.1 as the model that runs the prefix check holds for Claude Opus 5.5 too (observed 2026-09-23: an edited history is a 400 in `"error"` mode, a `prefix_binding_mismatch` drop in `"drop_block"` mode, and a `thinking_mismatch_allowed` entry with the field unset). What differs is who reads whose blocks, per the Preserved thinking and Thinking pages:
  - *What it reads*: thinking from Claude Opus 5, from earlier Opus, Sonnet and Haiku models, and, on the Claude API and Google Cloud Vertex AI, from Claude Sonnet 5.5 and Claude Haiku 5.5, but not from Claude Fable or Claude Mythos models.
  - *Who reads its blocks*: on the Claude API, Claude Fable 5.1 and Claude Mythos 5.1; Claude Fable 5.2 and Claude Mythos 5.2 (platforms: `shared/model-migration.md` -> Migrating to Claude Fable 5.2 -> Breaking change 2); Claude Opus 5.6 and Claude Sonnet 5.6 (below); and no other model.
  - *Moves that keep the reasoning (`[]`)*: Claude Opus 5 to Claude Opus 5.5; Claude Sonnet 5.5 or Claude Haiku 5.5 up to Claude Opus 5.5 on the Claude API and Google Cloud Vertex AI; Claude Opus 5.5 up to Claude Fable 5.1 on the Claude API; and, per those pages, a move up to Claude Fable 5.2 or Claude Mythos 5.2 on the platforms in `shared/model-migration.md` -> Migrating to Claude Fable 5.2 -> Breaking change 2 (observed 2026-11-25 on the Claude API for Claude Fable 5.2: `[]`).
  - *Downgrades in the sense above*: Claude Fable 5.1 to Claude Opus 5.5, or Claude Opus 5.5 to a model that doesn't read its blocks - `model_binding_mismatch` drops, 200 in both modes.
- **Claude Sonnet 5.5 runs the same prefix check too, and reads a different set of blocks.** Observed 2026-09-29: an edited history is a 400 in `"error"` mode, a `prefix_binding_mismatch` drop in `"drop_block"` mode, and a `thinking_mismatch_allowed` entry with the field unset.
  - *What it reads* (per the Preserved thinking and Thinking pages): thinking from Claude Sonnet 5, Claude Opus 4.8, Claude Haiku 4.5 and earlier models, and, on the Claude API and Google Cloud Vertex AI, from Claude Haiku 5.5, but not from Claude Opus 5, Claude Opus 5.5, or any Claude Fable or Claude Mythos model.
  - *Who reads its blocks*: on the Claude API and Google Cloud Vertex AI, Claude Opus 5.5; Claude Fable 5.2 and Claude Mythos 5.2 (platforms: `shared/model-migration.md` -> Migrating to Claude Fable 5.2 -> Breaking change 2); Claude Opus 5.6 and Claude Sonnet 5.6 (below); and no other model.
  - *Moves that keep the reasoning*: Claude Sonnet 5 to Claude Sonnet 5.5; Claude Sonnet 5.5 up to Claude Opus 5.5 on those platforms (observed 2026-10-14 on the Claude API: `[]`); and Claude Sonnet 5.5 up to Claude Fable 5.2 or Claude Mythos 5.2 on the platforms named there.
  - *Downgrades in the sense above*: a move onto Claude Sonnet 5.5 from an Opus 5-series, Fable or Mythos model, or a move from Claude Sonnet 5.5 to a model that doesn't read its blocks (a server-side fallback to Claude Sonnet 5, for example) - `model_binding_mismatch` drops, 200 in both modes.
  - *Specific to it, the thinking type*: `"between_tools"` (it takes the place of `"disabled"`) does not accept `block_binding` - sending both is a 400 - so in that mode there is no `drop_block`: keep the history append-only, or strip the thinking blocks from the edited turn on. On a request that gets no error, the beta header alone still lists the blocks that failed as `thinking_mismatch_allowed`.
  - *Specific to it, the account rule*: its blocks stay with the account that produced them, or one linked to it. Another account sending one gets the block dropped before the model sees it and the request succeeds, reported on the Claude API and Google Cloud Vertex AI, with the beta header, as `{"type": "thinking_dropped", "reason": "organization_binding_mismatch", "path": ...}` (silent without the header); blocks from earlier models are not affected. That is routing between accounts, not a history edit, and `prefix_mismatch_behavior` has no effect on it.
- **Claude Haiku 5.5 runs the same prefix check as well.** Observed 2026-10-14: an edited history is a 400 in `"error"` mode, a `prefix_binding_mismatch` drop in `"drop_block"` mode, and a `thinking_mismatch_allowed` entry with the field unset. Claude Haiku 4.5 doesn't run this check, so a harness that was fine there can fail here.
  - *What it reads* (per the Preserved thinking and Thinking pages): thinking from Claude Sonnet 5, Claude Opus 4.8, Claude Haiku 4.5 and earlier models, but not from Claude Opus 5, Claude Opus 5.5, Claude Sonnet 5.5, or any Claude Fable or Claude Mythos model.
  - *Who reads its blocks*: on the Claude API and Google Cloud Vertex AI, Claude Opus 5.5 and Claude Sonnet 5.5; Claude Fable 5.2 and Claude Mythos 5.2 (platforms: `shared/model-migration.md` -> Migrating to Claude Fable 5.2 -> Breaking change 2); Claude Opus 5.6 and Claude Sonnet 5.6 (below); and no other model.
  - *Moves that keep the reasoning*: Claude Haiku 4.5 to Claude Haiku 5.5; Claude Haiku 5.5 up to Claude Opus 5.5 or Claude Sonnet 5.5 on those platforms; and Claude Haiku 5.5 up to Claude Fable 5.2 or Claude Mythos 5.2 on the platforms named there.
  - *Downgrades in the sense above*: a move onto Claude Haiku 5.5 from an Opus 5-series model, Claude Sonnet 5.5, or a Fable or Mythos model, or a move from Claude Haiku 5.5 to a model that doesn't read its blocks - `model_binding_mismatch` drops, 200 in both modes.
  - *Carried over from Claude Sonnet 5.5, the thinking type*: `block_binding` works only with `thinking: {"type": "adaptive"}`. With `{"type": "disabled"}` (which Claude Haiku 5.5 accepts at effort `high` or below) sending both is a 400, so in that mode there is no `drop_block`, and the check still covers the thinking blocks already in the history (observed: an edited history sent with thinking disabled and the beta header alone lists `thinking_mismatch_allowed`) - keep the history append-only, or strip the thinking blocks from the edited turn on.
  - *Carried over from Claude Sonnet 5.5, the account rule*: its blocks stay with the account that produced them, or one linked to it, dropped and reported the same way (`organization_binding_mismatch`).
- **Claude Fable 5.2 and Claude Mythos 5.2 are checked on every account.** Observed 2026-11-25 on the Claude API with Claude Fable 5.2: an edited history is a 400 in `"error"` mode and with the field unset (with or without the beta header), and a `prefix_binding_mismatch` drop in `"drop_block"` mode; Claude Fable 5.1, Opus 5.5, Sonnet 5.5, Haiku 5.5 and Opus 5 drop its blocks (`model_binding_mismatch`, 200), and it reads theirs (`[]`).
  - *Enforcement*: everything in this file that names Claude Fable 5.1 as the model that runs the prefix check holds for them, with one difference. Per the Prefix checks page, the prefix check is enforced for **every** account on both models (on Claude Fable 5.1 a 400 is possible but not certain), so an edited history is a 400 unless the request sets `"drop_block"`, and the record-only mode (`thinking_mismatch_allowed` with the field unset) is not available.
  - *Who reads whose blocks*: on the platforms in `shared/model-migration.md` -> Migrating to Claude Fable 5.2 -> Breaking change 2 they read each other's blocks and those from Claude Opus 5.5, Claude Sonnet 5.5, Claude Haiku 5.5, Claude Fable 5.1, Claude Mythos 5.1, Claude Opus 5, Claude Fable 5, Claude Mythos 5 and earlier Opus, Sonnet and Haiku models; **no model released earlier reads theirs**.
  - *Moves*: every move from those models onto Claude Fable 5.2 or Claude Mythos 5.2 there is an upgrade in the sense above, and every move from them to an earlier model - to Claude Fable 5.1, to Claude Opus 5.5, to a refusal-fallback model - is a downgrade (`model_binding_mismatch` drops, 200 in both modes).
  - *Account rule*: their blocks also work only in the account that produced them, or one linked to it (`organization_binding_mismatch` on the Claude API and, where offered, Google Cloud Vertex AI).
- **Claude Opus 5.6 and Claude Sonnet 5.6 are checked on every account too,** and their blocks work only in the account that produced them, or one linked to it. Not yet observed directly. Both read thinking from Claude Opus 5.5, Claude Sonnet 5.5, Claude Haiku 5.5, Claude Opus 5 and earlier Opus, Sonnet and Haiku models, and Claude Opus 5.6 also reads Claude Sonnet 5.6's, Claude Fable 5.2's and Claude Mythos 5.2's. No other model reads their blocks, so every other move away from either is a downgrade in the sense above.
- **Another account's block can also be left out because of that account's standing.** Per the Preserved thinking page, the API can leave out a thinking block produced by another account that is no longer in good standing. This applies to requests to Claude Fable and Claude Mythos models, Claude Opus 5, Claude Opus 5.6, Claude Opus 5.5, Claude Sonnet 5.6, Claude Sonnet 5.5, and Claude Haiku 5.5. The request still succeeds, and the model answers without that block's reasoning. Like the account rule above, this is about where a block came from, not a history edit, so no fix in this workflow applies to it.
- **A model that reads another model's block runs the prefix check on it too.** Observed 2026-10-14: a Claude Sonnet 5.5 or Claude Haiku 5.5 block replayed to Claude Opus 5.5 is `[]` on an unchanged history and a `prefix_binding_mismatch` drop after an edit to the first user message. Moving a conversation up does not clear an edit made before the switch.
- **A downgrade can hide an edit for one request.** The model check runs first, so a block the older model cannot read is never prefix-judged: a request that switches down *and* edits earlier content reports only `model_binding_mismatch`, even in `"error"` mode. The edit is still there; it surfaces on the next Claude Fable 5.1 turn as an ordinary prefix break (a 400 in `"error"` mode, `prefix_binding_mismatch` in `"drop_block"` mode). Scan and measure every turn of a mixed-model conversation, not only the turn where the switch happened.
- **Turns from a non-Claude model** do not invalidate earlier thinking, provided they are appended after the existing history as ordinary assistant messages (`text` and `tool_use` content, no `thinking` blocks) and nothing earlier changes. Claude Fable 5.1 thinking minted after such a turn stays valid.
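
Because a downgrade can hide an edit until a later turn, it helps to bucket the `input_transformations` entries of every turn. A minimal sketch, assuming that a prefix drop carries `prefix_binding_mismatch` in `reason` and that `thinking_mismatch_allowed` is a `type` value; the helper and bucket names are hypothetical.

```python
from collections import defaultdict

# Hypothetical bucket names for the drop reasons listed above.
BUCKETS = {
    "model_binding_mismatch": "routing",
    "organization_binding_mismatch": "account",
    "prefix_binding_mismatch": "edit",  # assumption: reported in "reason"
}


def bucket(entry: dict) -> str:
    # Assumption: the record-only entry is identified by its "type".
    if entry.get("type") == "thinking_mismatch_allowed":
        return "edit"
    return BUCKETS.get(entry.get("reason"), "other")


def turns_by_bucket(turns: list) -> dict:
    """Map each bucket to the indexes of the turns that reported it."""
    found = defaultdict(list)
    for index, entries in enumerate(turns):
        for name in sorted({bucket(entry) for entry in entries}):
            found[name].append(index)
    return dict(found)


turns = [
    [],  # first turn, nothing replayed
    [{"type": "thinking_dropped", "reason": "model_binding_mismatch"}],   # downgrade plus edit
    [{"type": "thinking_dropped", "reason": "prefix_binding_mismatch"}],  # back on the newer model
]
print(turns_by_bucket(turns))  # {'routing': [1], 'edit': [2]}
```

In `"error"` mode an edit is a 400 rather than an entry, so count those responses separately.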
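
Where the thinking type rules out `drop_block`, the fallback of stripping thinking from the edited turn on might look like this. It is a sketch assuming `messages` holds plain dicts in wire shape; `strip_thinking_from` and `edited_index` are hypothetical names.

```python
def strip_thinking_from(messages: list, edited_index: int) -> list:
    """Hypothetical helper: drop thinking and redacted_thinking blocks at or after the edited message."""
    result = []
    for index, message in enumerate(messages):
        content = message["content"]
        if index >= edited_index and isinstance(content, list):
            content = [
                block for block in content
                if block["type"] not in ("thinking", "redacted_thinking")
            ]
        # Build a new dict so the caller's list is left untouched.
        result.append({**message, "content": content})
    return result


history = [
    {"role": "user", "content": "first"},
    {"role": "assistant", "content": [
        {"type": "thinking", "thinking": "a", "signature": "s1"},
        {"type": "text", "text": "one"},
    ]},
    {"role": "user", "content": "second (edited)"},
    {"role": "assistant", "content": [
        {"type": "thinking", "thinking": "b", "signature": "s2"},
        {"type": "text", "text": "two"},
    ]},
]
stripped = strip_thinking_from(history, edited_index=2)
```

Apply the strip once and store the result as the history, so later requests replay it identically and blocks minted afterwards are not stripped too.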

**Does changing a tool description break the check?** Yes. Tools are compared as their full definitions - name, description, and `input_schema` - so changing even one tool's description invalidates every thinking block minted before the change, reported as `prefix_binding_mismatch` with `pattern=tool_schema_changed` (the API reports a description edit and a schema edit with the same word). Adding or removing a plain tool has the same effect, reported as `tool_set_changed`. Reordering tools is fine, and a `defer_loading: true` tool is outside the comparison until something references it. The fix is the `tool_schema_changed` and `tool_set_changed` rows: freeze each tool's text for the life of the conversation, and add or withdraw tools by reference - or, under `inline-tools-2026-09-15`, append a `tool_addition` carrying the new definition ("Append-only forms under newer betas", below).
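
The comparison can be approximated client-side before a request goes out. A minimal sketch, not the logic of the API or of `prefix_diff.py`: `classify_tool_change` and `referenced` are hypothetical, and a change of JSON key order is ignored, as the keep list says.

```python
from typing import Optional


def classify_tool_change(before: list, after: list, referenced=frozenset()) -> Optional[str]:
    """Hypothetical helper. `referenced` names the deferred tools that were
    already referenced as of the earlier request."""

    def compared(tools: list) -> dict:
        # Keyed by name, so reordering the array makes no difference.
        # Dict equality ignores key order, and 1 == 1.0.
        return {
            tool["name"]: (tool.get("description"), tool.get("input_schema"))
            for tool in tools
            if not tool.get("defer_loading") or tool["name"] in referenced
        }

    old, new = compared(before), compared(after)
    if old.keys() != new.keys():
        return "tool_set_changed"
    if old != new:
        return "tool_schema_changed"  # description or schema edit
    return None


search = {"name": "search", "description": "Search notes", "input_schema": {"type": "object"}}
late = {"name": "late", "description": "Added later", "input_schema": {"type": "object"}}
print(classify_tool_change([search], [search, late]))                             # tool_set_changed
print(classify_tool_change([search], [search, {**late, "defer_loading": True}]))  # None
```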

**Cause -> detection -> fix.** A model switch produces findings in two shapes, and only the second is a harness bug:

1. **The conversation is routed to a model that cannot read its thinking.** *Detection*: `model_binding_mismatch` entries on the older model's turns; the probe prints them as `model_drops=N` per turn and `model_drop_turns` per conversation, apart from the prefix-break count, and `prefix_diff.py` prints `model_switch=A->B` on the pair where the `model` field changed (never as a MISMATCH). *Fix*: a routing decision, not a history edit. Send the same `messages` - thinking blocks included - to every model (2(c) below has the one exception), and leave the beta header and `block_binding` field in place across the switch (the object is accepted wherever the request's `thinking` type allows it, which on every model that runs the check means `adaptive`). If the product needs the reasoning on those turns, keep the conversation on the model that produced it and switch models at conversation boundaries; if it needs the older model on those turns, accept that they run without the newer reasoning. Report it as *reasoning lost by routing* - conversations and turns affected - beside the prefix breaks, so the owner can decide.
2. **The switch triggers an edit.** Three kinds, each an ordinary prefix break with the switch as its trigger:
   - (a) The harness strips thinking blocks on a switch, or rebuilds the history from what each model was shown - the diff shows the blocks removed (`predecessor_missing` if from the middle), and the reasoning is gone for good when the conversation returns. *Fix*: stop stripping; the API already leaves out what the current model cannot read.
   - (b) A re-rendered system prompt or tool list that *persists* past the switch - a fallback banner that stays in `system` from then on, a prompt that depends on which model answered last - reaches Claude Fable 5.1 together with blocks minted under the old text: `system_rerendered`, `tool_set_changed`, or `tool_schema_changed` on the first Claude Fable 5.1 turn after it (on a downgrade the older model's turn in between reports only the model drop).

     Giving each model its own fixed prompt or tool set is the same break whenever one model that runs the prefix check reads blocks from another that runs it. Observed 2026-12-16 on the Claude API, in `"error"` mode: Claude Sonnet 5.5 to Claude Opus 5.5 is a 400 on the switch, and Opus 5.5 to Sonnet 5.5 and back is a 400 on the return, both on Sonnet 5.5's block (`"drop_block"` drops only the other model's blocks). It passes when the other model's blocks carry no conversation record (observed with Claude Opus 5), and blocks a model cannot read are never prefix-checked.

     `prefix_diff.py` passes a round trip through a model that doesn't run the check (by its Claude API ID) when the return undoes a change to `system` or `tools`. Otherwise it doesn't know which models read each other's blocks: it flags the first switch, and a return that replays new blocks from the other model, even where the API accepts them, so confirm with the probe.

     *Fix*: send the same `system` and `tools` to any two models where one checks the other's blocks; any other model can keep its own, unchanged across its turns. Deliver per-model instructions (saying that they replace the last model's), and anything that must change mid-conversation, as an appended `role: "system"` message. If the route switches inside a tool loop, where Claude Sonnet 5.5 can ignore such messages, put each model's instructions, labeled, in the shared `system` instead.
   - (c) A request shape the target model does not accept - a `thinking` configuration it rejects (a 400 from request validation whose text names the field, not a binding failure), or mid-conversation `role: "system"` messages, and with them `tool_addition`, `tool_removal` and `clear_at`, on a model the Mid-conversation system messages page does not list (Claude Sonnet 5, for example). *Fix*: the same `messages`, with a `thinking` setting and message shapes that each model in the route accepts. The exception is a model that doesn't accept `role: "system"` messages: leave them out of its requests only (instructions and tools still in force go in its top-level `system` and `tools`), keep them in the stored history, and send the full history again on a model that accepts them. The pair diff can flag those switch pairs; when these messages are the only difference, that is not a finding.
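
The rule in 2(b) for when two models need the same `system` and `tools` can be sketched as a predicate. The function is hypothetical, the labels are short names rather than API IDs, and both tables are partial copies of the bullets above.

```python
# Partial tables (assumption: extend them from the Preserved thinking page).
RUNS_CHECK = {"Fable 5.1", "Opus 5.5", "Sonnet 5.5", "Haiku 5.5"}
READS = {
    "Fable 5.1": {"Opus 5", "Opus 5.5"},
    "Opus 5.5": {"Opus 5", "Sonnet 5.5", "Haiku 5.5"},
    "Sonnet 5.5": {"Haiku 5.5"},
}


def must_share_prompt(a: str, b: str) -> bool:
    """Hypothetical helper: True when one model prefix-checks the other's blocks."""
    # Assumption: only models that run the check mint blocks with a record.
    if a not in RUNS_CHECK or b not in RUNS_CHECK:
        return False
    # One direction is enough; unreadable blocks are never prefix-checked.
    return b in READS.get(a, set()) or a in READS.get(b, set())


print(must_share_prompt("Sonnet 5.5", "Opus 5.5"))  # True
print(must_share_prompt("Opus 5", "Opus 5.5"))      # False
```

Treat a `False` as a prediction and confirm it with the probe.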
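
The exception in 2(c) filters the request, never the stored history. A minimal sketch, assuming a string `system` and a caller that knows which instructions are still in force; `build_request`, `in_force`, and the model IDs are hypothetical, and tools still in force would be handled the same way.

```python
# Hypothetical ID: fill this from the Mid-conversation system messages page.
REJECTS_SYSTEM_MESSAGES = {"model-b"}


def build_request(model: str, system: str, history: list, in_force=()) -> dict:
    """Hypothetical helper: returns only the fields relevant to the switch."""
    if model not in REJECTS_SYSTEM_MESSAGES:
        # Full history, thinking blocks and system messages included.
        return {"model": model, "system": system, "messages": list(history)}
    return {
        "model": model,
        # Instructions still in force move to this model's top-level prompt.
        "system": "\n\n".join([system, *in_force]),
        "messages": [m for m in history if m["role"] != "system"],
    }


history = [
    {"role": "user", "content": "hello"},
    {"role": "system", "content": "Answer briefly."},
]
to_b = build_request("model-b", "Base prompt.", history, in_force=["Answer briefly."])
back_to_a = build_request("model-a", "Base prompt.", history)
```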

## Cause -> detection -> fix

The `pattern` column is the word the API's diagnosis header and the diff script both use. "Diff shows" is the attribution line from `prefix_diff.py`; "scan lead" is the heuristic `--scan` reports; the fix is the append-only form from Step 3 of `shared/preserved-thinking-migration.md`. One caution on reading the pattern word: for a summary-plus-tail compaction the header's word depends on how much was removed - the same code path reports `tail_kept`, `compaction_summary`, or `unknown` with `kind=blocks_replaced` on different conversations - so identify that cause by the kind (`blocks_removed` or `blocks_replaced`) together with the diff's attribution lines, not by one pattern word.
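
That caution can be sketched as a check on the kind plus the attribution lines. It assumes the header value follows the `kind=...; pattern=...` shape quoted in the `predecessor_missing` row and that attribution lines carry numeric indexes; both helper names are hypothetical.

```python
import re

# Assumption: lines look like "messages[1..4] removed".
RANGE_LINE = re.compile(r"messages\[\d+\.\.\d+\] (removed|replaced by \d+ message\(s\))")


def parse_diagnosis(value: str) -> dict:
    """Hypothetical helper: split 'key=value; key=value' into a dict."""
    pairs = (part.strip().split("=", 1) for part in value.split(";") if "=" in part)
    return {key: val for key, val in pairs}


def history_was_shortened(header_value: str, attribution: list) -> bool:
    """Hypothetical helper: ignores the pattern word on purpose."""
    kind = parse_diagnosis(header_value).get("kind")
    if kind not in {"blocks_removed", "blocks_replaced"}:
        return False
    # The kind alone is not enough: a stripped reminder is also blocks_removed.
    return any(RANGE_LINE.match(line) for line in attribution)


print(history_was_shortened("kind=blocks_replaced; pattern=unknown",
                            ["messages[1..4] replaced by 1 message(s)"]))  # True
```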

| Tier | `pattern` (and `kind`) | What the harness did | Diff shows | Scan lead | Fix |
|---|---|---|---|---|---|
| 1 | `system_rerendered` (`system_changed`) | The system prompt was rebuilt with per-request content: time, cwd, account line, memory or instruction files, flags, version strings | `system[i] changed at char N` | time and environment reads near prompt builders; templates rendered per request | Render once, store the bytes with the conversation, replay; per-session facts go into the first turn; changes go out as appended `role: "system"` messages. A file goes in a system message only if you alone control it; one your user expects Claude to follow can go in a user message; a file or stored memory they wouldn't expect Claude to trust goes only in a `tool_result` |
| 2 | `tool_set_changed` (`tools_changed`) | A tool was added or removed after the first request: a plugin or MCP server connected late, a provider disconnected, a permission changed | `tools: X added` / `removed` | `tools` mutated after session start; a tool listing fetched per request | Declare the full set at start; append a late tool with `defer_loading: true` (safe while unreferenced) and announce it with `tool_addition` in an appended system message - never append a regular tool; never remove one from the array - withdraw it with a `tool_removal` block and leave the definition in place, returning an ordinary "not available" error if the model still calls it |
| 2 | `tool_schema_changed` (`tools_changed`) | Same tool names, different description or schema text: a date, a refreshed token, a live listing, a version inside a description | `tools: X description changed at char N` | descriptions or schemas built from templates or state | Freeze each tool's text for the conversation; store and replay the definitions as sent. Without the `inline-tools-2026-09-15` beta no append-only form expresses a same-name change - a new name is the only way to offer changed text; under it, append a `tool_addition` carrying the new definition instead (the betas section below) |
| 1-2 | `system_and_tools_changed` (`multiple`) | Both re-rendered, messages untouched: a connector landing on request 2, or a restart or resume re-deriving both | both of the above | startup, resume, reconnect paths | Replay the stored prompt and tool text across restarts, and across model switches (a switch is not a boundary: a re-render that persists into later requests on the model that minted the blocks is this break, with the switch as its trigger; a fixed prompt per model can be too: 2(b) above); the only declared boundaries are a new conversation, a user-invoked reset, and a request after compaction that sends no thinking blocks |
| 1 | `first_message_rewritten` (`blocks_modified` / `blocks_removed`, often with `system` in `sections`) | The opening user message carried context rebuilt from live state: environment, instructions, a session date | `messages[0] (user) content[j] changed at char N` | `messages[0]` assigned after creation; a context header rendered per request | Announce context once and freeze it; send later changes as an appended message describing the delta (a file or stored memory your user wouldn't expect Claude to trust goes only in a `tool_result` block, the first version included). Moving text out of a running conversation's opening message is this same break: see "Moving a file out of a running conversation" below |
| 3 | `rolling_truncation` (`blocks_removed`) | The oldest turns were dropped whole - a sliding window | `messages[0..k] removed` | `messages[-N:]`, keep-last, window size | Without the `compact-2026-09-04` beta no client-side form keeps the thinking (with it, on-demand compaction does, but the window must summarize rather than only drop - the betas section below). The choices: server-side compaction or context editing; simple compaction (summary plus new turn, nothing older); or keep the window and strip the retained turns' thinking as a deterministic, recorded strip, or send `drop_block` (equivalent in effect) - measured |
| 3 | `tail_kept` (`blocks_removed`) | A run of older turns removed (or replaced by a summary the record can't see) with the first message kept and the newest turns verbatim - keep-tail compaction or keep-first truncation | `messages[i..j] removed`, `messages[0]` intact | `summarize(messages[:-k])` plus `messages[-k:]` | Same as above; the retained turns' thinking cannot pass the check without the `compact-2026-09-04` beta (it passes behind an on-demand compaction block - the betas section below). Send `drop_block` from the compaction onward or strip that thinking, never mid tool-round; measure, decide, and record the decision |
| 3 | `compaction_summary` (`blocks_replaced`) | Older turns replaced in place by a shorter summary, the tail intact | `messages[i..j] replaced by 1 message(s)` | same | Same; or move the summary to simple compaction (replay nothing older than the summary); or, under `compact-2026-09-04`, on-demand compaction (the betas section below) |
| 4 | `tool_results_rewritten` (`blocks_modified`) | Old `tool_result` content trimmed or cleared after it was sent | `messages[i] (user) content[j] (tool_result) changed at char N` | tool-result truncation applied to earlier turns | Bound outputs before the first send; later clearing through server-side context editing (`clear_tool_uses_20250919`, beta `context-management-2025-06-27`); a client-side prune only at a declared boundary, as a pure function of the growing history |
| 1 | `tool_use_rewritten` (`blocks_modified`) | Old `tool_use.input` re-encoded or normalized on replay | `content[j] (tool_use) changed` | input normalizers, `to_dict` on tool calls | Echo `tool_use.input` exactly as received; normalize a copy for execution only |
| 1 | `reserialized` (`blocks_modified`) | Many blocks differ slightly across types: a lossy round trip through the app's own message model (interior whitespace, number formatting, coerced keys, trimmed text) | many `changed at char N` lines across messages | `from_dict`/`to_dict`, JSON re-encoding of history, `.strip()` on content | Persist and replay the wire JSON; never rebuild messages from domain objects |
| 2 | `reminder_stripped` / `history_block_stripped` / `block_inserted` (`blocks_removed` / `blocks_inserted`) | A per-turn text block injected into a user turn and removed on the next request (or added after the fact) | `messages[i] (user) content[j] (text) removed` / `inserted` | regex strips of reminder tags; inject-then-strip helpers | Turn-scoped system message (`clear_at: "next_user_message"`) appended after the tool results, every earlier copy left in place; without the beta, a text block after the `tool_result` blocks, left in place. On Claude Sonnet 5.5, don't send either form after every tool result |
| 2 | `system_block_rerendered` / `system_blocks_stripped` | A mid-conversation `role: "system"` message re-rendered in place, or several dropped (a sub-agent transcript replayed without them) | `messages[i] (system) changed` / `removed` | transcript stores that don't keep system messages | Persist them with the transcript and replay verbatim |
| 3 | `media_stripped` (`blocks_removed` / `blocks_modified`) | Images or documents in earlier turns dropped, downsized, or replaced by a placeholder - a client media cap | `content[j] (image) removed` | image caps, resizing of stored turns | Downscale at ingestion; return images inside the producing tool's `tool_result` so server-side context editing can clear them; if a user-turn cap is unavoidable, strip deterministically to cap-minus-headroom and accept that each crossing is an edit; `file_id` only for bytes that would drift |
| 1 | `image_url_resigned` (pattern) / `media_content_changed` (kind) | A URL-sourced image or document whose block changed, or whose bytes differ from the first fetch | `content[j] (image) changed` | URL re-signing, re-uploads | The check compares the bytes, not the URL string: a rotated URL to the same bytes is fine; for content referenced across turns use a `file_id` or base64 from the first request, because switching an earlier block from a `url` source is itself an edit |
| 4 | `predecessor_missing` / `predecessor_reordered` (kinds of the chain check; the header reads `kind=predecessor_missing; pattern=not_applicable`) | A thinking block removed from the middle, or re-ordered, with the rest of the prefix intact | `! messages[i] re-sent with a different set of thinking blocks` | filters on `type == "thinking"`; serializers that drop unknown block types or skip empty `thinking` blocks (one that keeps the block but drops its empty `thinking` field gets a 400 instead); a hand-rolled stream parser that loses the `signature_delta`; strip-and-retry without a record | Keep the replayed thinking blocks a contiguous window of the original (drop from the front or the back, never the middle); make any forced strip deterministic and recorded so it replays identically |
| 3 | `unknown` with kind `blocks_removed` or `blocks_replaced` | A shortening of the history that the API does not name more specifically, or several edits at once | `messages[i..j] removed` / `replaced by 1 message(s)` | the same leads as the truncation and compaction rows | Read the attribution lines; the fix is the truncation or compaction one above |
| - | `foreign_prefix` (`unrelated`) | A block from another conversation replayed (on a long conversation; a short one reports an ordinary `multiple` / `system_and_tools_changed`) | no pair diff (it is a different conversation) | session keys, multiplexed stores | Fix the session keying |
| - | (no pattern) | A drop or 400 on a pair where nothing you sent differs - the diff shows no change and the digests match | no diff | - | Not a harness bug; report the request id to Anthropic |
| 4 | `thinking_modified` (a separate 400, "cannot be modified") | A replayed thinking block's text differs from what the API returned - truncated, summarized, re-wrapped | `! the thinking text of the block in messages[i] differs` | stores that trim or reformat thinking text | Store and replay thinking blocks byte for byte |
| 0 | `model_binding_mismatch` (model check; no `pattern`, no header) | The conversation was routed to a model that cannot read its earlier thinking - a downgrade, a cheaper-model route, a fallback | `model_switch=A->B` on the pair, verdict unchanged; the probe's `model_drops` | model ids chosen per turn; fallback or router code | Not a history edit: send the same `messages` to every model (without `role: "system"` messages for a model that rejects them), keep the field and header in place, and decide the routing - pin the conversation to the producing model, or accept that the older model's turns run without the newer reasoning; report it as reasoning lost by routing |
| 1-2 | `system_rerendered` / `tool_set_changed` / `tool_schema_changed` / `predecessor_missing`, triggered by a switch | A re-rendered prompt or tool list that persists past the switch (a fallback banner, a prompt keyed to the last responder), or thinking stripped on the switch; on a downgrade the edit is reported only on the next Claude Fable 5.1 turn. A fixed prompt or tool set per model is this break too when one model prefix-checks another's blocks (2(b) above) | the row for that pattern, on the pair after the switch (with per-model prompts the diff can flag a pair the API accepts and pass one it rejects - confirm with the probe) | prompts or tool lists that change with the route; thinking filtered on a switch | The row for that pattern: the same `system` and `tools` where one model checks another's blocks, per-model instructions and changes as in 2(b) above, and never strip thinking on a switch |
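
The `predecessor_missing` / `predecessor_reordered` and `thinking_modified` rows can be approximated locally, before a request is sent. A minimal sketch, assuming the stored history holds the blocks exactly as the API returned them and that a block can be identified by its `signature` (or by `data` for a `redacted_thinking` block). The function names are hypothetical, and this is not the server's check: it does not test adjacent thinking blocks or blocks put back after a removal.

```python
THINKING_TYPES = ("thinking", "redacted_thinking")


def thinking_blocks(messages):
    """Every thinking block in order; string content holds none."""
    return [
        block
        for message in messages
        if not isinstance(message["content"], str)
        for block in message["content"]
        if block.get("type") in THINKING_TYPES
    ]


def block_id(block):
    # Assumption: signature (or data, when redacted) identifies a block.
    return block.get("signature") or block.get("data")


def is_contiguous_window(returned, replayed):
    """Hypothetical helper: True when the replayed blocks are an unbroken,
    in-order run of the returned ones (dropping all of them also passes)."""
    full = [block_id(b) for b in thinking_blocks(returned)]
    kept = [block_id(b) for b in thinking_blocks(replayed)]
    size = len(kept)
    return any(full[i:i + size] == kept for i in range(len(full) - size + 1))


def modified_blocks(returned, replayed):
    """Hypothetical helper: ids of replayed blocks whose text changed."""
    original = {block_id(b): b.get("thinking") for b in thinking_blocks(returned)}
    return [
        block_id(b)
        for b in thinking_blocks(replayed)
        if block_id(b) in original and original[block_id(b)] != b.get("thinking")
    ]
```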

With the MCP connector, a tool list that changes between requests is an edit for Claude Fable 5.2 thinking blocks, but not for Claude Fable 5.1 or Claude Opus 5.5 blocks. On any model with preserved thinking, test the integration, or pin the list where that's supported (`https://platform.claude.com/docs/en/agents-and-tools/mcp-connector.md`, Pin an MCP server's tool list).

## Append-only forms under newer betas

Two newer betas add an append-only form for shapes that the table above marks as having none.

On-demand compaction (`compact-2026-09-04`) has this form, in which thinking in the kept turns stays valid, on the Claude API, Claude Platform on AWS, Google Cloud Vertex AI, Microsoft Foundry and Claude in Amazon Bedrock (`bedrock-mantle`). The models differ by platform: treat the form as not available for a model the docs don't list on that platform, such as Claude Fable 5.2, Claude Mythos 5.2 and Claude Mythos 5.1 on Amazon Bedrock. The Availability section of `https://platform.claude.com/docs/en/build-with-claude/compaction-thinking-blocks` names the form's models and platforms. The Models API's `capabilities.compaction`, read with the beta header, reports on-demand compaction itself, not this form.

Defining a tool inside a message (`inline-tools-2026-09-15`) is documented for the Claude API, Claude Platform on AWS, Claude Models on Google Cloud (Anthropic managed) and Microsoft Foundry; by-reference tool changes under `mid-conversation-tool-changes-2026-07-01` are documented for those and for Claude in Amazon Bedrock (`bedrock-mantle`) and Google Cloud Vertex AI.

Where a beta is not available, treat those shapes as the table says: measure and decide, freeze and replay.

**Background and keep-tail compaction, the append-only way: on-demand compaction (beta `compact-2026-09-04`, `"compaction": {"type": "summarize"}`; the on-demand compaction page, `https://platform.claude.com/docs/en/build-with-claude/compaction-on-demand`).** Send a compaction request that carries exactly the `messages` of a request you already sent, on the conversation's model and under its `system`, `tools` and `thinking` settings, with the `compaction` field and a `max_tokens` large enough for a summary; send the beta header on it and on every request that carries the block. The messages must match exactly because the kept turns must directly follow the summarized messages, and the first kept message must not be one the API would merge into the last summarized one (the same role, or a `role: "system"` message).

A compaction request whose last assistant turn is still waiting on a tool result is rejected, so send the results first. Leave out `output_config.format`, `stop_sequences` and a `tool_choice` of type `any` or `tool` (the API rejects a compaction request that carries them), and never send `output_config.task_budget.remaining` on the compaction request or on any request that carries the block (a 400).

The response holds one signed `compaction` block and nothing else (`stop_reason: "compaction"`). When no summary could be written there is no block: the response is still a 200 with empty `content`, and `stop_reason` is the summarization call's own - `max_tokens` (cut off), `model_context_window_exceeded` (no room for the summarization prompt), `refusal`, `tool_use`, or `end_turn` (no text). Set `max_tokens` to 16,000 or more (on a streamed request, 64,000 at `xhigh` effort and the model's output limit at `max`); when no block comes back, resend with more room or fewer messages as the reason suggests, or continue without a summary.

Custom `instructions` replace the server's summarization prompt whole (a blank value counts as absent), so ask for text only and no tool call yourself; the summarizer reads the whole conversation either way, earlier thinking included (unlike threshold compaction with custom instructions on models with preserved thinking, which leaves earlier thinking out). Keep taking turns against the full history while the compaction request runs, and do not edit anything already sent.
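
A minimal sketch of deriving the compaction request from a request body already sent, assuming plain JSON dicts and a non-streamed response. The field names come from the rules in this section; the function names are hypothetical, and sending the body with the `compact-2026-09-04` header is left to the caller.

```python
import copy


def build_compaction_request(sent, max_tokens=16_000):
    """Hypothetical helper: same model, system, tools, thinking and messages
    as `sent`, minus the fields a compaction request must not carry."""
    body = copy.deepcopy(sent)  # never mutate what was already sent
    body.pop("stop_sequences", None)
    body.pop("context_management", None)  # not allowed alongside `compaction`
    if body.get("tool_choice", {}).get("type") in ("any", "tool"):
        del body["tool_choice"]
    output_config = body.get("output_config")
    if output_config is not None:
        output_config.pop("format", None)
        output_config.get("task_budget", {}).pop("remaining", None)
        if not output_config:
            del body["output_config"]
    body["compaction"] = {"type": "summarize"}
    body["max_tokens"] = max_tokens
    return body


def read_compaction_block(response):
    """Hypothetical helper: the block, or None when no summary was written.
    Assumption: `response` is the parsed, non-streamed JSON body."""
    if response["stop_reason"] == "compaction":
        return response["content"][0]
    return None
```

Keep the `messages` of the returned body: they are the range to drop once the block is adopted.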

On the first request after the block arrives, drop exactly the messages you sent to the compaction request from the front of the history and put the block first, as an `assistant` message of its own. The request that does this adopts the block. (The API also accepts the block as the first content block of the first kept message, but `prefix_diff.py` checks the kept turns only in the message-of-its-own form.) Everything appended since stays, thinking included, and keeps verifying. Keep nothing else from the dropped messages: summarized messages re-sent after the block can pass without an error - the model sees them twice, summary then verbatim - and on a model with preserved thinking the thinking already in them and after them becomes invalid, so drop them yourself.

Keep the block first on every later request. To compact again, send `compaction` on a request that starts with the current block, and from then on send only the newest block (a request that carries more than one `compaction` block is a 400). Do not send `compaction` and `context_management` in the same request.

Text instructions in `role: "system"` messages and `tool_addition` / `tool_removal` blocks that sat inside the summarized messages stop applying at adoption (except tool changes when the block carries `tool_changes`, covered in the next paragraph). Re-declare them in a `role: "system"` message on the first request that adopts the block, directly after that request's new `user` turn (which comes after the kept turns - a system message between the block and the kept turns breaks their thinking), and leave it there afterward. A per-message effort level set inside the summarized messages isn't carried over either: until a later message sets a level, turns run at the request's top-level `output_config.effort`, or the model's default if you don't set one.

Where the compaction request also carried `inline-tools-2026-09-15`, the block records the summarized messages' net tool changes in a `tool_changes` field: send the block back unmodified, with that header on every request that includes it, and the changes carry over by themselves, so re-declare no tool change. A block without that field carries none, so re-declare as above.

The block is accepted on any model that supports the beta, with any later `system` or `tools`, but the kept turns' thinking verifies only when all of these hold:

- The request runs on a model that can read it.
- Every compaction request since that thinking was produced ran on a model with preserved thinking.
- `system` and `tools` stay what the compaction request had (except a `defer_loading: true` tool that nothing has referenced).

Changing `system` or `tools` can invalidate the kept turns' thinking and has no other effect, so to change them without losing any, compact the whole conversation first (keeping no turns), then change them on the next request.

Nothing before the block is sent, but the kept turns are still checked against the summarized messages as they stood when you sent the compaction request, so do not touch them in between. `prefix_diff.py` compares them against the earlier request by aligning on a kept thinking block both carry; when the compaction request itself is in the capture, it also checks that request's `system` and `tools` against the conversation's, compares the adopting request's `system` and `tools` against that request, and checks that the dropped range is the messages it carried.
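
The adoption step can be sketched as one function over the message list. It assumes `history` is everything sent so far plus the turns appended while the compaction ran, and that a `role: "system"` message takes a list of blocks as its content; `adopt_compaction` and its parameters are hypothetical names.

```python
TOOL_CHANGE_TYPES = ("tool_addition", "tool_removal")


def adopt_compaction(history, summarized, block, new_user_turn, redeclare=()):
    """Hypothetical helper: `messages` for the request that adopts the block.

    summarized: the exact messages the compaction request carried.
    redeclare:  blocks (text, tool changes) that must keep applying.
    """
    count = len(summarized)
    if history[:count] != summarized:
        raise ValueError("summarized messages changed since the compaction request")
    kept = history[count:]
    if kept and kept[0]["role"] in (summarized[-1]["role"], "system"):
        raise ValueError("first kept message would merge into the summarized range")
    if "tool_changes" in block:
        # The block already carries the net tool changes.
        redeclare = [b for b in redeclare if b["type"] not in TOOL_CHANGE_TYPES]
    # The block goes first, unmodified, as an assistant message of its own.
    messages = [{"role": "assistant", "content": [block]}, *kept, new_user_turn]
    if redeclare:
        # Assumption: system content is a list of blocks. It follows the new
        # user turn, never sitting between the block and the kept turns.
        messages.append({"role": "system", "content": list(redeclare)})
    return messages
```

On a second compaction, `summarized` starts with the previous block, so dropping that range leaves only the newest block in the request.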

**Tool changes by value (beta `inline-tools-2026-09-15`; the Mid-conversation system messages and tool changes page, "Define tools in a message").** Keep `tools` exactly as the first request sent it, on every request, and make every later change by appending one `role: "system"` message that holds:

- A `tool_addition` whose `tool` is `{"type": "tool_definition", "definition": {...}}` with the full `tools` entry (name, description, `input_schema`) inside `definition`, for a new tool or for a same-name tool whose description or schema changed. A different definition replaces the tool from that message on; an identical one changes nothing (safe to resend on a retry).
- A `tool_removal` by reference, to withdraw a tool.

Nothing already sent moves, so earlier thinking keeps verifying; rewording or deleting a definition message already sent is an edit like any other. The header also covers changes by reference, so you don't need to send `mid-conversation-tool-changes-2026-07-01` as well; the placement rules are the same, including no tool change directly after a paused assistant turn.

A tool added this way may itself be `defer_loading: true` (inside `definition`); a tool already known at the first request belongs in `tools` with `defer_loading: true`, shown later by reference. Keep at least one non-deferred tool in `tools` (a tool search tool counts): if every tool is deferred, the request is a 400 unless it sends this beta's header and `messages` holds a `tool_addition` block, and then the first tool defined by value costs one full cache miss. `cache_control` goes on the block or in the definition, not both, and never on a deferred definition. Reusing a name for a different type of tool is a 400, and during the beta the computer use and browser use tools cannot be defined in a message - declare those in `tools` and add them by reference. A definition stays in the history after the tool is replaced or withdrawn, so a beta header that a dated tool `type` needs goes on every later request of the conversation.

For an MCP connector server, add `mcp-client-2026-09-15` (Claude API and Claude Models on Google Cloud (Anthropic managed); in place of `mcp-client-2025-11-20`, which it includes): the `definition` can then be an `mcp_toolset` (connection details stay in `mcp_servers`), and a response for which the API fetched a server's tool list starts with one `mcp_tool_listing` block per server fetched (code that reads `content[0]` must skip them). Send the assistant message back as it came, those blocks included, and keep the header on every request that carries one; later requests reuse that list instead of asking the server again.
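
A minimal sketch of a by-value tool change and of reading past `mcp_tool_listing` blocks. The `tool` shape is the one given above; wrapping it as a `{"type": "tool_addition", ...}` block in a list-valued system message is an assumption to confirm against the page, and the function names are hypothetical.

```python
def append_tool_definition(messages, definition):
    """Hypothetical helper: add or replace a tool without touching `tools`
    or any message already sent. `definition` is a full `tools` entry."""
    if definition.get("defer_loading") and "cache_control" in definition:
        raise ValueError("no cache_control on a deferred definition")
    # Assumption: block wrapper and list-valued system content.
    block = {
        "type": "tool_addition",
        "tool": {"type": "tool_definition", "definition": definition},
    }
    return [*messages, {"role": "system", "content": [block]}]


def first_content_block(content):
    """Hypothetical replacement for content[0]. It only reads: the listing
    blocks stay in the stored message and are sent back as they came."""
    return next((b for b in content if b["type"] != "mcp_tool_listing"), None)
```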

## Keep list - what never to flag

The scan and the diff will tempt you to report things the check does not care about. These stay out of the report (or go in a "checked, fine" line):

- Reordering tools in the `tools` array without changing them - compared as a name-keyed set.
- Adding a `defer_loading: true` tool that nothing has referenced yet.
- Adding, moving, or removing `cache_control` markers anywhere.
- Changing `model`, `max_tokens`, `temperature` and other sampling parameters, `tool_choice`, `metadata`, `stop_sequences`, `stream`, `service_tier`, `output_config` (including effort), or the `thinking` configuration itself - none is part of the compared prefix today (a model change triggers the separate model check, reported as `model_binding_mismatch`, not this one). Request headers are not part of it either, except that a beta which makes the API inject a tool server-side (code execution, the web-search fallback) changes the tool set with an identical body.
- String content versus a single text block of the same text; leading or trailing whitespace of a text block; whitespace-only text blocks; JSON key order; `1` versus `1.0`.
- A rotated or re-signed URL for an image or document that serves the same bytes.
- Removing thinking blocks from the start of the history (oldest first), from the end, or all of them - allowed, and the docs' "Leave out thinking" section documents all three. The kept blocks must stay an unbroken run of the original sequence; the removal costs the reasoning in the removed blocks, not the validity of the kept ones. Thinking blocks with no other block between them in a turn are checked together, so leave out all of them or none (`prefix_diff.py` doesn't test this). An assistant turn whose `tool_use` still awaits its `tool_result` should keep its thinking, as the same section asks. Two things are not on this list: removing a block from the middle, which invalidates every block after it, and putting a removed block back, which invalidates the blocks produced while it was gone.
- In a turn that holds a `fallback` block, leaving out the `thinking`, `redacted_thinking`, client-side `tool_use` and unpaired `server_tool_use` blocks before the final `fallback` block, from the first time the turn is sent back. The Refusals and fallback page ("Continuing the conversation") asks for this and has the full list. The `fallback` block stays where it appeared.
- Anything the API itself adds or rewrites server-side (server-side compaction, context editing, thinking clearing, its own injected text) - the check runs on the request as you sent it.
- Mid-conversation `role: "system"` messages and cleared turn-scoped messages that are left in place and replayed verbatim.
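
Several keep-list items amount to normalizing both requests before comparing them. A partial sketch, not the logic of `prefix_diff.py` or of the server: it covers tool order, `cache_control`, the request parameters outside the prefix, and the string, whitespace, key-order and `1` versus `1.0` items, and leaves out deferred tools, rotated URLs, and removed thinking. It also leaves out toolset entries that have no `name`, and does not normalize content nested inside a `tool_result`; the function names are hypothetical.

```python
def canonical_blocks(content):
    """String content becomes one text block; markers and padding go."""
    if isinstance(content, str):
        content = [{"type": "text", "text": content}]
    blocks = []
    for block in content:
        block = {k: v for k, v in block.items() if k != "cache_control"}
        if block.get("type") == "text":
            block["text"] = block["text"].strip()
            if not block["text"]:
                continue  # whitespace-only text block
        blocks.append(block)
    return blocks


def canonical_prefix(request):
    """Only system, tools and messages; model, max_tokens and the rest are
    never read, so changing them cannot show up as a difference."""
    return {
        "system": canonical_blocks(request.get("system", "")),
        # Name-keyed, so order is ignored. Entries without a name are skipped.
        "tools": {
            tool["name"]: {k: v for k, v in tool.items() if k != "cache_control"}
            for tool in request.get("tools", [])
            if "name" in tool
        },
        "messages": [
            (m["role"], canonical_blocks(m["content"])) for m in request["messages"]
        ],
    }


def is_append_only(earlier, later):
    """Hypothetical helper. Dict equality ignores key order, and 1 == 1.0."""
    a, b = canonical_prefix(earlier), canonical_prefix(later)
    return (
        a["system"] == b["system"]
        and a["tools"] == b["tools"]
        and b["messages"][: len(a["messages"])] == a["messages"]
    )
```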

## Failure modes to avoid

- **Measuring on a slice that never replays thinking.** The first request of every conversation replays nothing; short turns may return no thinking block; a harness that strips thinking has nothing to check. Read the replayed-thinking count before the drop count, every run.
- **Counting entries instead of breaks.** A stale block re-fails on every later request. Report conversations with a first break and the turn it happened at; an entries-per-request number only ever goes up with conversation length.
- **Trusting the header over the body.** The diagnosis header is best-effort and unpublished; `input_transformations` is the contract. A drop with no header is still a drop; a header-only pipeline misses every drop where the header did not arrive.
- **Reading a header-only run as an enforcement test.** On a request that gets no error, the beta header alone records failures as `thinking_mismatch_allowed` and drops nothing: good for finding edits in production, no measure of what enforcement costs. Set `prefix_mismatch_behavior` to measure that.
- **Misspelling the field.** `block_binding.prefix_mismatch_behavior` is the only documented name, and production code should write it. The probe removes any other key it finds under `block_binding` and says which.
- **Reading the capture from the app's own objects.** A capture rebuilt from ORM or domain objects hides the re-serialization the check catches. Capture at the HTTP layer.
- **Replaying someone else's conversation.** A capture from another organization still gets its blocks dropped, but it is not diagnosed, and the drop teaches nothing about the harness. Replay with a key from the organization that produced the capture.
- **Bundling fixes.** Two causes fixed in one diff cannot be attributed or reverted separately. One cause per diff, re-measured each time.
- **Prescribing a compaction rewrite as if it were required.** Keep-tail and background compaction have no append-only client-side form without the `compact-2026-09-04` beta (on-demand compaction); measure the scheme the product has, choose `error` or `drop_block`, and record the decision. That choice does not contradict the stopgap warning in the next item: for a summary you write yourself, the docs' "If your own code summarizes or cuts older turns" says to remove the kept turns' thinking or send `drop_block`, and "What dropping thinking costs" counts a planned drop after your own summary among its uses.
- **Setting `drop_block` and calling it done.** The docs' "What dropping thinking costs": `"drop_block"` keeps requests succeeding, but it doesn't fix the edit. Claude can spend more output tokens working out reasoning it can no longer read (on every turn, if something changes on every turn), and dropping invalidates the prompt cache from the first dropped block onward. Use it while you fix a change, and for a planned drop such as after your own summary; don't leave it on to hide a change your code keeps making. The fix page adds that it can affect output quality and latency. The page says to run evals on your own workload before relying on `"drop_block"` (Step 2.4). Use `drop_block` to measure (Step 2) and as a recorded stopgap, count the responses in each session whose `input_transformations` has a `prefix_binding_mismatch` entry, and fix the edit.
- **Resending the refused body, or fixing a broken session per request.** The docs' "Handle the error in code" (the page on fixing the 400): retry once with the beta header and `prefix_mismatch_behavior: "drop_block"`, and store that choice with the session so every later request sends it too, including after a restart. Where the setting cannot be sent, where thinking is off, or after removing a secret, personal data or injected text (`"drop_block"` leaves that thinking in the stored history), the same page's "Remove the invalid thinking by hand" says to strip the block the error names and every later `thinking` and `redacted_thinking` block, and leave them out. If the history holds `role: "system"` messages or two messages of the same role in a row, strip every such block instead. A saved session that now fails on every request has the edit stored in it: the same remedy applies, thinking produced from then on stays valid as long as nothing before it changes again, and the edit still has to be found so new sessions do not hit it.
- **A library, proxy or gateway that rewrites what it forwards.** Its rewrites are edits its users cannot see or fix. Forward the caller's `anthropic-beta` values and `thinking.block_binding` unchanged and return `input_transformations` to them (an options schema that rejects unknown keys stops a caller from choosing `"drop_block"`). Leave a `role: "system"` message where the caller put it - moving it into the top-level `system` field invalidates every thinking block in the conversation. Turn tool use off with `tool_choice: {"type": "none"}`, never by removing `tools`. Do not hide the 400: code that catches it, strips thinking and retries on the caller's behalf must log that it did.
- **A beta name that never arrives.** Beta names are the same on every platform that accepts them, but not every platform accepts every beta, and how they are sent differs (the Beta headers page, "Beta features on other platforms", `https://platform.claude.com/docs/en/api/beta-headers#beta-features-on-other-platforms`). Claude Platform on AWS, Microsoft Foundry, Google Cloud and Claude in Amazon Bedrock (`bedrock-mantle` endpoints) take them in the `anthropic-beta` header, as the Claude API does; Amazon Bedrock's InvokeModel API reads them from the request body, not from a header - list them in the body's `anthropic_beta` array, one name per element. To send several betas, put their names in one header, separated by commas: Google Cloud reads only one `anthropic-beta` header and ignores the rest. Without `thinking-binding-controls-2026-08-01` the response has no `input_transformations` and drops are silent, which is no evidence of a clean history.
- **Relaying the user's words as a system message on Claude Sonnet 5.5 or Claude Haiku 5.5.** The Mid-conversation system messages page: these models are trained to resist prompt injection through tool results, so they can treat a system message placed right after a tool result as untrusted text and ignore it. Append the user's words as a `text` block after the last `tool_result` in the same `user` message; keep harness notices, such as reminders, in a separate mid-conversation system message after that `user` message, and never put a notice and the user's words in the same block. Both forms are append-only, so the choice does not affect the check. Claude Sonnet 5.5 can also ignore your own instructions and reminders if they come after every tool result, so don't send a reminder after each one there.
- **Putting text other people can edit where Claude reads it as an instruction.** An instruction file that others can change (an `AGENTS.md` or `CLAUDE.md`), or stored memory, that your user would not expect Claude to trust goes only in a `tool_result` block, the first version included (the Change tools or instructions page, "Text that other people can edit"): not in a system message, which Claude follows as your own instruction, not in the text of a user message, and, in new conversations, not in `system`. Moving it into a `tool_result` is a safety fix; for conversations already running, see the next item. Tell Claude to read the file with a tool, without including its text; or, after the next user message, append the call yourself - an `assistant` message with a `tool_use` block for a declared file-reading tool, then directly a `user` message whose `tool_result` has the matching `tool_use_id` - leave both in place, and append a new pair with a new `id` for each new version. A file the user expects Claude to follow can go in a user message, and an instruction file that only you control can go in a system message.
- **Moving a file out of a running conversation.** Taking a file or stored memory out of the opening message, or out of `system`, is an edit that invalidates all the conversation's earlier thinking (observed 2026-12-16 on the Claude API: a 400 in `"error"` mode). Use the `tool_result` form from the start in new conversations. In a running one, either keep the opening message and `system` as last sent and append each new version as a `tool_use` / `tool_result` pair, which keeps the thinking produced since they last changed but leaves the old text where Claude reads it as an instruction (if they changed earlier in the conversation, also send `"drop_block"`, which needs `adaptive` thinking); or move the text and delete all earlier `thinking` and `redacted_thinking` blocks, once and between tool rounds, as a recorded strip. If the text holds a secret, injected text or personal data you must delete, remove that as the next item says. Adding the file-reading tool to `tools` is an edit too: append it with `defer_loading: true` and announce it with a `tool_addition` block (beta `mid-conversation-tool-changes-2026-07-01`). That needs a non-deferred tool already in `tools`; without one, take the second option and add a regular tool in the same request.
- **Keeping a secret to keep the thinking.** Safety and privacy come first. The Change tools or instructions page, "Remove secrets, personal data, or injected text": remove a secret or personal data you must delete from every message and summary that holds it, and from `system` and `tools`; for a tool result with injected instructions, replace the content with a short note and keep the `tool_result` block, because its `tool_use` needs one; if a compaction block holds the text, delete the block and start from your own summary. Then delete every `thinking` and `redacted_thinking` block after the first place the text appeared (all of them if it was in `system` or `tools`): each block can repeat the text, and you can't read or edit what is inside. `"drop_block"` is not enough, because it leaves those blocks in the stored history. After an injected result, check the tool calls made since and undo what you need to. This removal is not a finding to undo; if the harness redacts sent turns routinely, have it redact before the first send.
- **Shipping the fix into conversations already running.** A release that changes `system` or `tools` is a change in those conversations, and the fix that makes the code append-only can be one too. The Change tools or instructions page, "Save, resume, or fork a conversation": keep sending each running conversation the `system` and `tools` of its last successful request, because its newest thinking was produced after that version and going back to an earlier one makes that thinking invalid; use the new ones in new conversations. Keep a running conversation's opening message as last sent too; moving a file out of it or out of `system` is the exception (above). A tool removed or an instruction changed for safety reaches running conversations too, as an appended `tool_removal` block or system message. Don't keep sending a secret, injected text or personal data you must delete: remove it from `system` and `tools` in running conversations too, and delete all their thinking blocks. If each model in a conversation already has its own `system` or `tools`, keep each model's last version; that setup still fails where one model runs the prefix check on another's blocks ("Switching models mid-conversation", above), so send `"drop_block"` on that model's requests. `"drop_block"` needs `adaptive` thinking; without it, move to one shared `system` and `tools` and delete all earlier thinking once.
- **An unrecorded strip.** Stripping thinking after a 400 without making the strip deterministic and recorded re-sends the refused blocks on the next turn and fails again, every turn, for the rest of the conversation.
- **Leaving the production value unset.** Defaults differ by model and by surface; an unset field can mean the check is only recorded (`thinking_mismatch_allowed`), and a later request can get the 400 instead. Set it, and monitor the entries or the 400s.
- **Assuming no error today means none tomorrow.** Except on Claude Opus 5.6, Claude Sonnet 5.6, Claude Fable 5.2, Claude Mythos 5.2 and Claude Mythos 5.1, a request with the field unset might or might not get the 400 (on Bedrock and Vertex, the 400 applies to accounts and projects that first used Claude there on or after August 31, 2026; earlier ones might or might not get it). One result promises nothing about later requests, including ones moved to a new organization or cloud account. A harness whose edits went unnoticed can start returning 400s, so fix the edits, or set the field explicitly.
- **Mistaking the model check for this one.** `model_binding_mismatch` entries after a model switch are expected and unbilled; only `prefix_binding_mismatch` is a harness finding.
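
The measurement items above (replayed thinking first, breaks rather than entries, model-check entries excluded) can be sketched as one report. The record layout is hypothetical: one record per request, with `reasons` holding the entry names your capture code already extracted from `input_transformations`.

```python
def summarize_run(records):
    """Hypothetical record keys: conversation, turn, replayed_thinking
    (a count of blocks), reasons (entry names from input_transformations)."""
    replayed = sum(r["replayed_thinking"] for r in records)
    first_break = {}
    for record in sorted(records, key=lambda r: r["turn"]):
        # model_binding_mismatch is expected after a switch and is not counted.
        if "prefix_binding_mismatch" in record["reasons"]:
            # setdefault keeps the earliest turn; later re-failures are ignored.
            first_break.setdefault(record["conversation"], record["turn"])
    return {
        "replayed_thinking": replayed,
        "measured": replayed > 0,  # zero drops mean nothing when this is False
        "first_break": first_break,
    }
```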
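
The retry in "Resending the refused body" can be sketched as a choice stored with the session. `PrefixMismatch`, `send` and `save` are hypothetical stand-ins for your own error mapping, HTTP call and session store, and the sketch assumes the body has a `thinking` object and that `thinking-binding-controls-2026-08-01` is the beta header the retry needs.

```python
import copy

BINDING_BETA = "thinking-binding-controls-2026-08-01"  # assumed retry header


class PrefixMismatch(Exception):
    """Hypothetical: raised by `send` for the prefix-check 400."""


def send_turn(session, body, send, save):
    """Retry once with drop_block, and keep that choice for later requests."""

    def attempt():
        request = copy.deepcopy(body)
        betas = list(session.get("betas", []))
        if session.get("drop_block"):
            binding = request["thinking"].setdefault("block_binding", {})
            binding["prefix_mismatch_behavior"] = "drop_block"
            if BINDING_BETA not in betas:
                betas.append(BINDING_BETA)
        return send(request, betas)

    try:
        return attempt()
    except PrefixMismatch:
        if session.get("drop_block"):
            raise  # already dropping: a second retry would resend the same body
        session["drop_block"] = True
        save(session)  # persist before retrying so a restart keeps the choice
        return attempt()
```

The stored flag is the stopgap; the edit that caused the 400 still has to be found.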
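
A minimal sketch of the by-hand strip described under "Resending the refused body". It assumes you have already parsed the position the error names into a `(message index, block index)` pair; `strip_invalid_thinking` is a hypothetical name.

```python
THINKING_TYPES = ("thinking", "redacted_thinking")


def strip_invalid_thinking(messages, named):
    """Hypothetical helper. Assumption: `named` is the (message, block)
    index pair parsed from the error."""
    roles = [m["role"] for m in messages]
    # System messages or two same-role messages in a row: strip every block.
    strip_all = "system" in roles or any(a == b for a, b in zip(roles, roles[1:]))
    start = (0, 0) if strip_all else tuple(named)
    stripped = []
    for i, message in enumerate(messages):
        content = message["content"]
        if not isinstance(content, str):
            content = [
                block
                for j, block in enumerate(content)
                if not (block.get("type") in THINKING_TYPES and (i, j) >= start)
            ]
        stripped.append({**message, "content": content})
    return stripped
```

Store the result as the session's history so the strip is recorded and replays identically. The sketch does not handle a message that held only thinking, which comes out with empty `content`.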
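
"A beta name that never arrives" comes down to one branch on the transport. A small sketch, where the `invoke_model` flag and the function name are hypothetical and the header and field names are the ones given in that item:

```python
def apply_betas(betas, headers, body, invoke_model=False):
    """Hypothetical helper: return (headers, body) copies carrying the betas.
    invoke_model is True only for Amazon Bedrock's InvokeModel API."""
    headers, body = dict(headers), dict(body)
    if not betas:
        return headers, body
    if invoke_model:
        body["anthropic_beta"] = list(betas)  # one name per element
    else:
        # One header: Google Cloud ignores any further anthropic-beta header.
        headers["anthropic-beta"] = ",".join(betas)
    return headers, body
```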
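
The appended pair from "Putting text other people can edit where Claude reads it as an instruction" can be sketched as below. The tool name `read_file`, its `path` input and the id format are hypothetical; use the file-reading tool your `tools` actually declares.

```python
import uuid


def append_file_version(messages, path, text, tool_name="read_file"):
    """Hypothetical helper: deliver editable text in a tool_result block.
    tool_name and the `path` input stand in for your declared tool."""
    if messages[-1]["role"] != "user":
        raise ValueError("append the pair after the next user message")
    call_id = f"toolu_{uuid.uuid4().hex}"  # assumed format; new id per version
    call = {"type": "tool_use", "id": call_id, "name": tool_name,
            "input": {"path": path}}
    result = {"type": "tool_result", "tool_use_id": call_id, "content": text}
    # Earlier pairs stay in place, so the history remains append-only.
    return [
        *messages,
        {"role": "assistant", "content": [call]},
        {"role": "user", "content": [result]},
    ]
```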
