# Prompt Caching - Design & Optimization

This file covers how to design prompt-building code for effective caching. For language-specific syntax, see the `## Prompt Caching` section in each language's README or single-file doc.

## The one invariant everything follows from

**Prompt caching is a prefix match. Any change anywhere in the prefix invalidates everything after it.**

The cache key is derived from the exact bytes of the rendered prompt up to each `cache_control` breakpoint. A single byte difference at position N - a timestamp, a reordered JSON key, a different tool in the list - invalidates the cache for all breakpoints at positions >= N.

Render order is: `tools` -> `system` -> `messages`. A breakpoint on the last system block caches both tools and system together.

Design the prompt-building path around this constraint. Get the ordering right and most caching works for free. Get it wrong and no amount of `cache_control` markers will help.
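
A toy model of the prefix match, to show how far one changed byte reaches. The rolling SHA-256 and the `prefix_keys` helper are illustrative assumptions, not how the API derives its cache keys.

```python
import hashlib
import json


def prefix_keys(tools, system, messages):
    """Hypothetical model: one rolling hash per item, in render order."""
    digest = hashlib.sha256()  # assumption: stands in for the real cache key
    keys = []
    for item in [*tools, *system, *messages]:
        # No sort_keys, so reordered JSON keys change the hash too
        digest.update(json.dumps(item).encode())
        keys.append(digest.hexdigest())
    return keys


tools = [{"name": "search"}]
messages = [{"role": "user", "content": "Hi"}]
monday = prefix_keys(tools, [{"type": "text", "text": "Today is Monday."}], messages)
tuesday = prefix_keys(tools, [{"type": "text", "text": "Today is Tuesday."}], messages)

shared = [a == b for a, b in zip(monday, tuesday)]
print(shared)  # [True, False, False]
```

The message is byte-identical in both requests, yet its key differs because the system block ahead of it changed.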

---

## Workflow for optimizing existing code

When asked to add or optimize caching:

1. **Trace the prompt assembly path.** Find where `system`, `tools`, and `messages` are constructed. Identify every input that flows into them.
2. **Classify each input by stability:**
   - Never changes -> belongs early in the prompt, before any breakpoint
   - Changes per-session -> belongs after the global prefix, cache per-session
   - Changes per-turn -> belongs at the end, after the last breakpoint
   - Changes per-request (timestamps, UUIDs, random IDs) -> **eliminate or move to the very end**
3. **Check rendered order matches stability order.** Stable content must physically precede volatile content. If a timestamp is interpolated into the system prompt header, everything after it is uncacheable regardless of markers.
4. **Place breakpoints at stability boundaries.** See placement patterns below.
5. **Audit for silent invalidators.** See anti-patterns table.
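
Steps 2-4 can be sketched as a small audit over a hand-labeled list of prompt inputs in rendered order. The `Stability` levels mirror step 2; the helper and input names are hypothetical.

```python
from enum import IntEnum


class Stability(IntEnum):
    STATIC = 0
    SESSION = 1
    TURN = 2
    REQUEST = 3


def misplaced(inputs):
    """Names of inputs rendered ahead of something more stable (step 3)."""
    return [
        name
        for i, (name, level) in enumerate(inputs)
        if any(later < level for _, later in inputs[i + 1:])
    ]


def breakpoint_candidates(inputs):
    """Last input of each static or per-session run (step 4)."""
    return [
        name
        for (name, level), (_, nxt) in zip(inputs, inputs[1:])
        if level < nxt and level < Stability.TURN
    ]


# Hypothetical inputs, listed in rendered order
before = [
    ("tools", Stability.STATIC),
    ("timestamp_header", Stability.REQUEST),
    ("instructions", Stability.STATIC),
    ("user_profile", Stability.SESSION),
    ("new_turn", Stability.TURN),
]
# Same inputs with the timestamp moved to the very end
after = [before[0], *before[2:], before[1]]

print(misplaced(before))             # ['timestamp_header']
print(breakpoint_candidates(after))  # ['instructions', 'user_profile']
```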

---

## Placement patterns

### Large system prompt shared across many requests

Put a breakpoint on the last system text block. If there are tools, they render before system - the marker on the last system block caches tools + system together.

```json
"system": [
  {"type": "text", "text": "<large shared prompt>", "cache_control": {"type": "ephemeral"}}
]
```

### Multi-turn conversations

Put a breakpoint on the last content block of the most-recently-appended turn. Each subsequent request reuses the entire prior conversation prefix. Earlier breakpoints remain valid read points, so hits accrue incrementally as the conversation grows.

```json
// Last content block of the last user turn
messages[-1].content[-1].cache_control = {"type": "ephemeral"}
```
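
Adding a marker every turn without clearing old ones exceeds the 4-breakpoint limit after a few turns. A minimal sketch that moves one marker forward instead, assuming the last message is a user turn with block-list content (`with_moving_breakpoint` is a hypothetical helper):

```python
import copy


def with_moving_breakpoint(messages):
    """Hypothetical helper: copy `messages` with one marker, on the final block."""
    marked = copy.deepcopy(messages)  # leave the stored history untouched
    for message in marked:
        if isinstance(message["content"], list):
            for block in message["content"]:
                block.pop("cache_control", None)  # drop markers from earlier turns
    # Assumption: the last message has a non-empty list of blocks
    marked[-1]["content"][-1]["cache_control"] = {"type": "ephemeral"}
    return marked


history = [
    {"role": "user", "content": [
        {"type": "text", "text": "First", "cache_control": {"type": "ephemeral"}},
    ]},
    {"role": "assistant", "content": "Reply"},
    {"role": "user", "content": [{"type": "text", "text": "Second"}]},
]
request_messages = with_moving_breakpoint(history)
```

This clears every marker in `messages`, so adjust it if you also place intermediate ones (§ 20-block lookback window).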

### Shared prefix, varying suffix

Many requests share a large fixed preamble (few-shot examples, retrieved docs, instructions) but differ in the final question. Put the breakpoint at the end of the **shared** portion, not at the end of the whole prompt - otherwise every request writes a distinct cache entry and nothing is ever read.

```json
"messages": [{"role": "user", "content": [
  {"type": "text", "text": "<shared context>", "cache_control": {"type": "ephemeral"}},
  {"type": "text", "text": "<varying question>"}  // no marker - differs every time
]}]
```

### Mid-conversation system messages

**Claude Opus 5, Claude Opus 5.6, Claude Opus 5.5, Claude Opus 4.8, Claude Fable 5, Claude Fable 5.1, Claude Fable 5.2, Claude Mythos 5, Claude Mythos 5.1, Claude Mythos 5.2, Claude Sonnet 5.6, Claude Sonnet 5.5, and Claude Haiku 5.5; no beta header. Not available on Claude Sonnet 5** - use top-level `system` there. When an operator instruction arrives mid-conversation - a mode switch, updated context, dynamically injected state - send it as `{"role": "system", "content": "..."}` appended to `messages[]`, rather than editing top-level `system`. Editing top-level `system` changes the prefix ahead of the entire conversation history, so every cached turn is re-processed uncached; a `role: "system"` message sits after the history and leaves the cached prefix intact.

```json
// Top-level system stays byte-identical; new instruction goes after the cached history
"system": [{"type": "text", "text": "<stable core>", "cache_control": {"type": "ephemeral"}}],
"messages": [
  ...history,
  {"role": "user", "content": "..."},
  {"role": "system", "content": "Terse mode enabled - keep responses under 40 words."}
]
```

This is also the prompt-injection-safe replacement for embedding operator instructions as text inside a user turn (the `<system-reminder>` pattern): both have the same caching profile, but `role: "system"` is the non-spoofable operator channel, whereas text inside user/tool content can be forged by anything that writes to user-visible input.

A system message must follow a `role: "user"` message (or an `assistant` message ending in server-tool use), and must either be the last entry in `messages` or be followed by an `assistant` turn. It cannot be `messages[0]` - use top-level `system` for the initial prompt. Content is text-only. Decide whether to send one from the model ID and the platform (`shared/platform-availability.md`), not by catching an error; where system messages aren't supported, put the instruction in a user-turn `<system-reminder>` block. Two model-specific caveats:

- Claude Opus 5.6 might ignore a system message that follows tool results unless it names its source, so open the application's own text with a line such as "This app received the following while you were working."
- On Claude Sonnet 5.6, a system message placed right after a question that asks only for a calculation's result ("Number only") can make the model skip thinking and get the answer wrong, so put that text in the user message, before the question.
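
The placement rules can be checked before sending. A partial sketch with a hypothetical `placement_errors` helper: it does not model the server-tool-use exception or effort-only system messages, so it flags those even where the API accepts them.

```python
def placement_errors(messages):
    """Hypothetical pre-send check for role: "system" placement (common cases only)."""
    errors = []
    for i, message in enumerate(messages):
        if message["role"] != "system":
            continue
        if i == 0:
            errors.append((i, "cannot be messages[0]"))
            continue
        # Simplification: ignores assistant turns that end in server-tool use
        if messages[i - 1]["role"] != "user":
            errors.append((i, "must follow a user message"))
        if i + 1 < len(messages) and messages[i + 1]["role"] != "assistant":
            errors.append((i, "must be last or followed by an assistant turn"))
    return errors


user = {"role": "user", "content": "Summarize the report."}
system = {"role": "system", "content": "Terse mode enabled."}

print(placement_errors([user, system]))  # []
print(placement_errors([system, user]))  # [(0, 'cannot be messages[0]')]
```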

**Per-turn reminders in a tool loop: turn-scoped messages, never deleted.** A reminder injected into history and removed on the next request is a history edit - the cache misses from that point and, on Claude Fable 5.2, Claude Mythos 5.2, Claude Fable 5.1, Claude Mythos 5.1, Claude Opus 5.6, Claude Opus 5.5, Claude Sonnet 5.6, Claude Sonnet 5.5, and Claude Haiku 5.5, every later thinking block is invalidated. Instead give the `role: "system"` message `clear_at: "next_user_message"` (beta `mid-conversation-system-clear-at-2026-08-21`; same models and platforms as mid-conversation system messages): it renders for one turn, then stays in the transcript cleared - costing no input tokens, not cache-eligible (`cache_control` on it is a 400; put the breakpoint on the preceding user turn), and still part of the prefix. Append a fresh copy after each `tool_result` message and leave earlier copies in place. Without the beta, add a `text` block after the `tool_result` blocks in the same user message, again keeping earlier copies. On Claude Sonnet 5.5, don't send either form after every tool result, because the model can ignore them.

**Per-message effort.** A `role: "system"` message with `content: []` and `output_config: {effort: ...}` changes effort for later turns **without** the messages-cache invalidation that a top-level `effort` change causes (beta `mid-conversation-output-config-2026-07-01`; Claude Fable 5.2, Claude Mythos 5.2, Claude Fable 5.1, Claude Mythos 5.1, Claude Opus 5, Claude Opus 5.6, Claude Opus 5.5, Claude Sonnet 5.6, Claude Sonnet 5.5, and Claude Haiku 5.5 with thinking on; platforms: `shared/platform-availability.md`). A change placed after a turn of only `tool_result` blocks waits for the next user turn with new input. On its own the message is exempt from the placement rules: it is accepted anywhere, but add it after everything already sent and keep it in place. Next to a system message with content, both follow the placement rules. See the Invalidation hierarchy below and `shared/model-migration.md` -> Migrating to Claude Fable 5.1 from Claude Fable 5 -> New API features.
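
Both techniques are append-only. A minimal sketch of the message shapes, assuming hypothetical helper names and tool IDs; beta headers and `cache_control` markers are left out.

```python
def append_tool_round(messages, results, reminder, turn_scoped):
    """Hypothetical helper: add tool results plus a reminder, editing nothing already sent."""
    blocks = [
        {"type": "tool_result", "tool_use_id": tool_id, "content": output}
        for tool_id, output in results
    ]
    if turn_scoped:
        # With the clear-at beta; a breakpoint belongs on the user turn, not the reminder
        return messages + [
            {"role": "user", "content": blocks},
            {"role": "system", "content": reminder, "clear_at": "next_user_message"},
        ]
    # Without the beta: a text block after the tool_result blocks
    return messages + [
        {"role": "user", "content": blocks + [{"type": "text", "text": reminder}]},
    ]


def append_effort_change(messages, effort):
    """Hypothetical helper: change effort for later turns via an empty system message."""
    return messages + [{"role": "system", "content": [], "output_config": {"effort": effort}}]


def tool_call(tool_id):
    """An assistant turn calling a hypothetical `search` tool."""
    return {"role": "assistant", "content": [
        {"type": "tool_use", "id": tool_id, "name": "search", "input": {}},
    ]}


start = [{"role": "user", "content": "Find the bug."}, tool_call("t1")]
round_1 = append_tool_round(start, [("t1", "no match")], "Stay on task.", True)
round_2 = append_tool_round(round_1 + [tool_call("t2")], [("t2", "found")], "Stay on task.", True)
```

`round_1` reappears unchanged at the front of `round_2`, earlier reminder included, which is what keeps the cached prefix valid.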

### Prompts that change from the beginning every time

Don't cache. If the first 1K tokens differ per request, there is no reusable prefix. Adding `cache_control` only pays the cache-write premium with zero reads. Leave it off.

---

## Architectural guidance

These are the decisions that matter more than marker placement. Fix these first.

**Keep the system prompt frozen.** Don't interpolate "current date: X", "mode: Y", "user name: Z" into the system prompt - those sit at the front of the prefix and invalidate everything downstream. Inject dynamic context later in `messages` instead - as a `{"role": "system", ...}` message where supported (see § Mid-conversation system messages above), or as text in a user message otherwise. A message at turn 5 invalidates nothing before turn 5.

**Don't change tools or model mid-conversation.** Tools render at position 0; adding, removing, or reordering a tool invalidates the entire cache. Same for switching models (caches are model-scoped). If you need "modes", don't swap the tool set - give Claude a tool that records the mode transition, or pass the mode as message content. Serialize tools deterministically (sort by name).

**Fork operations must reuse the parent's exact prefix.** Side computations (summarization, compaction, sub-agents) often spin up a separate API call. If the fork rebuilds `system` / `tools` / `model` with any difference, it misses the parent's cache entirely. Copy the parent's `system`, `tools`, and `model` verbatim, then append fork-specific content at the end.
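
A minimal sketch of the last two rules: sort tools once when building the parent request, then derive forks by copying that request rather than rebuilding it. `fork_request` and the tool names are hypothetical, and the parent's `messages` are assumed to end on an assistant turn.

```python
import copy


def fork_request(parent, instruction, max_tokens):
    """Hypothetical helper: reuse the parent's prefix, append fork content at the end."""
    fork = copy.deepcopy(parent)  # model, tools, system, and history carry over verbatim
    fork["max_tokens"] = max_tokens
    # Assumption: the parent's history ends on an assistant turn
    fork["messages"].append({"role": "user", "content": instruction})
    return fork


schema = {"type": "object", "properties": {}}
tools = [{"name": "search", "input_schema": schema}, {"name": "fetch", "input_schema": schema}]

parent = {
    "model": "claude-opus-5-6",
    "max_tokens": 4096,
    "tools": sorted(tools, key=lambda tool: tool["name"]),  # deterministic order
    "system": [{"type": "text", "text": "<stable core>", "cache_control": {"type": "ephemeral"}}],
    "messages": [
        {"role": "user", "content": "Review this repo."},
        {"role": "assistant", "content": "Found three issues."},
    ],
}
summary = fork_request(parent, "Summarize the conversation so far.", max_tokens=512)
```

Copying the whole request also carries over settings such as `thinking` and `effort`, which a hand-rebuilt fork can easily miss.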

---

## Silent invalidators

When reviewing code, grep for these inside anything that feeds the prompt prefix:

| Pattern | Why it breaks caching |
|---|---|
| `datetime.now()` / `Date.now()` / `time.time()` in system prompt | Prefix changes every request |
| `uuid4()` / `crypto.randomUUID()` / request IDs early in content | Same - every request is unique |
| `json.dumps(d)` without `sort_keys=True` / iterating a `set` | Non-deterministic serialization -> prefix bytes differ |
| f-string interpolating session/user ID into system prompt | Per-user prefix; no cross-user sharing |
| Conditional system sections (`if flag: system += ...`) | Every flag combination is a distinct prefix |
| `tools=build_tools(user)` where set varies per user | Tools render at position 0; nothing caches across users |

Fix by moving the dynamic piece after the last breakpoint, making it deterministic, or deleting it if it's not load-bearing.
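
A sketch of the first two fixes together, with hypothetical config and flag values: serialization is made deterministic, and the timestamp moves after the breakpoint.

```python
import json


def build_prompt(config, flags, question, now):
    """Hypothetical builder: stable bytes before the marker, volatile bytes after it."""
    # sort_keys fixes dict order; sorted() fixes set iteration order
    stable = json.dumps({"config": config, "flags": sorted(flags)}, sort_keys=True)
    return {
        "system": [{"type": "text", "text": stable, "cache_control": {"type": "ephemeral"}}],
        "messages": [{"role": "user", "content": f"Current time: {now}\n\n{question}"}],
    }


first = build_prompt({"tone": "brief", "lang": "en"}, {"beta", "audit"}, "Status?", "09:00")
second = build_prompt({"lang": "en", "tone": "brief"}, {"audit", "beta"}, "Status?", "09:01")
print(first["system"] == second["system"])  # True
```

In a multi-turn conversation, leave each turn's timestamp in the history as sent; refreshing it later is a history edit.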

---

## API reference

```json
"cache_control": {"type": "ephemeral"}              // 5-minute TTL (default)
"cache_control": {"type": "ephemeral", "ttl": "1h"} // 1-hour TTL
```

- Max **4** `cache_control` breakpoints per request.
- A marker can go on system text blocks, tool definitions, and message content blocks (`text`, `image`, `tool_use`, `tool_result`, `document`).
- Top-level `cache_control` on `messages.create()` auto-places on the last cacheable block - simplest option when you don't need fine-grained placement (§ Automatic vs explicit breakpoints).
- Caches are isolated per workspace on the Claude API, Claude Platform on AWS, and Microsoft Foundry (per organization on Amazon Bedrock and Google Cloud), and never shared across organizations. Traffic for the same prompt split across workspaces writes and reads separate entries - check this before blaming a low hit rate on the prompt.
- Minimum cacheable prefix is model-dependent. Shorter prefixes silently won't cache even with a marker - no error, just `cache_creation_input_tokens: 0`:

| Model | Minimum |
|---|---:|
| Claude Opus 5.6, Claude Opus 5.5, Claude Opus 5, Claude Fable 5, Claude Mythos 5, Claude Fable 5.1, Claude Mythos 5.1, Claude Fable 5.2, Claude Mythos 5.2, Claude Sonnet 5.6, Claude Sonnet 5.5 and Claude Haiku 5.5 (check the prompt caching docs before relying on their values) | 512 tokens |
| Opus 4.8, Claude Sonnet 5, Sonnet 4.6, Sonnet 4.5, Opus 4.1, Opus 4, Sonnet 4 | 1024 tokens |
| Opus 4.7, Mythos Preview, Haiku 3.5 | 2048 tokens |
| Opus 4.6, Opus 4.5, Haiku 4.5 | 4096 tokens |

**The minimum is not monotonic across generations** - 512 on the newest models, but 4096 on Opus 4.6/4.5 and Haiku 4.5. A 3K-token prompt caches on Claude Opus 5, Opus 4.8, and Sonnet 4.6, and silently won't on Opus 4.6 or Haiku 4.5. Claude Opus 5 halves the Opus 4.8 minimum (1024 -> 512), so prompts previously too short to cache now create entries with no code change.

These minimums apply on every platform where the model is available, but the docs also send Amazon Bedrock users to AWS's prompt caching documentation for per-model minimums, failure behavior, and usage-field names.

**Economics:** Cache reads cost ~0.1× base input price on most models, **0.025× on Claude Fable 5.2 / Claude Mythos 5.2** ($0.20/MTok) **and Claude Fable 5.1 / Claude Mythos 5.1** ($0.25/MTok), and 0.05× on Claude Opus 5.6 / Claude Opus 5.5 ($0.20/MTok) and Claude Sonnet 5.6 / Claude Sonnet 5.5 ($0.10/MTok); on those models, substitute the lower multiplier for 0.1× in the sums that follow. Cache writes cost **1.25× for 5-minute TTL, 2× for 1-hour TTL**. Break-even depends on TTL: with 5-minute TTL, the second request already puts caching ahead (1.25× + 0.1× = 1.35× vs 2× uncached); with 1-hour TTL, you need at least three requests (2× + 0.2× = 2.2× vs 3× uncached). The 1-hour TTL keeps entries alive across gaps in bursty traffic, but the higher write cost means it needs more reads to pay off.
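
In general, one write plus `n - 1` reads beats `n` uncached requests when `write + (n - 1) * read < n`, i.e. `n > (write - read) / (1 - read)`. A quick sketch, assuming a fixed prefix that is read before it expires (`break_even_requests` is a hypothetical helper):

```python
import math


def break_even_requests(write, read):
    """Smallest request count n where write + (n - 1) * read < n (multiples of base price)."""
    # Assumption: one write, and every later request is a full read of the same prefix
    return math.floor((write - read) / (1 - read)) + 1


for read in (0.1, 0.05, 0.025):
    print(read, break_even_requests(1.25, read), break_even_requests(2.0, read))
# 0.1 2 3
# 0.05 2 3
# 0.025 2 3
```

Cheaper reads increase the saving on each request past that point.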

### Choosing the TTL

A cache read refreshes the entry's timer at no additional cost, on either TTL. The lifetime is measured from the **start** of the request that writes or reads the entry - generation time counts against it, so a 4-minute generation leaves about 1 minute for the next request to start before a 5-minute entry expires. Requests that share a prefix and start less than 5 minutes apart keep the 5-minute cache warm indefinitely - the 1-hour TTL buys nothing there except the doubled write price. Choose by the start-to-start gap between requests that share the prefix:

| Start-to-start gap between requests sharing the prefix | TTL |
|---|---|
| Under 5 minutes (continuous traffic; agent loops whose turns generate well under 5 minutes) | 5-minute - every request refreshes it; strictly cheaper |
| 5-60 minutes (a user who replies after 20 minutes; an agentic side-task or a generation that runs past 5 minutes between reads) | 1-hour - the only window where the 2× write pays off |
| Over an hour | Neither helps directly - re-warm on a schedule (§ Pre-warming the cache) or accept the cold miss |
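
The table as a sketch, with a hypothetical `choose_cache_control` helper. It assumes sequential requests, so the start-to-start gap is generation time plus idle time.

```python
from datetime import timedelta


def choose_cache_control(generation, idle):
    """Hypothetical helper: pick a marker from the start-to-start gap."""
    gap = generation + idle  # generation time counts against the TTL
    if gap < timedelta(minutes=5):
        return {"type": "ephemeral"}
    if gap < timedelta(hours=1):
        return {"type": "ephemeral", "ttl": "1h"}
    return None  # neither TTL spans the gap: re-warm on a schedule or accept the miss


# A 2-minute pause is short, but a 4-minute generation pushes the gap to 6 minutes
marker = choose_cache_control(timedelta(minutes=4), timedelta(minutes=2))
print(marker)  # {'type': 'ephemeral', 'ttl': '1h'}
```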

**Claude Fable 5.2 / Claude Fable 5.1 (and the Mythos counterparts): a keep-alive is usually cheaper than the 1-hour TTL.** With cache reads at 0.025x on these models (versus 0.05x on Claude Opus 5.6 / Claude Opus 5.5 and Claude Sonnet 5.6 / Claude Sonnet 5.5, and 0.1x elsewhere - see Economics above) a miss is much more expensive *relative to a hit*, and a read is nearly free - so for the 5-60 minute gap, instead of paying the 2x write for the 1-hour TTL, stay on the default 5-minute TTL and, while idle, re-send the previous request with `max_tokens: 0` shortly before the entry would expire. That request refreshes the entry's timer and bills only a cheap cache read (no output tokens). At their prices this beats the 1-hour TTL unless pauses regularly approach an hour. `max_tokens: 0` follows § Pre-warming's rejected combinations; on these models the ones that can arise are `stream: true`, structured outputs, and Batches (forced `tool_choice` and `thinking.type: "enabled"` are already 400s here). Send the keep-alive with `stream` off - streaming is a transport option, not part of the cached prefix, so dropping it for this one request costs nothing - and where the request can't be reshaped that way, with structured outputs (`output_config.format`) or inside a Message Batches request, use the 1-hour TTL instead. The Cost Optimization page (`shared/live-sources.md`) has a cost comparison on a sample workload and an example keep-alive request.
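
A minimal sketch of deriving and scheduling the keep-alive. The helper names, the placeholder model ID, and the 30-second safety margin are assumptions.

```python
TTL_SECONDS = 5 * 60


def keep_alive_request(previous, in_batch=False):
    """Hypothetical helper: the previous request reshaped for max_tokens: 0, or None."""
    if in_batch or "format" in previous.get("output_config", {}):
        return None  # cannot be reshaped: use the 1-hour TTL instead
    request = {key: value for key, value in previous.items() if key != "stream"}
    request["max_tokens"] = 0
    return request


def keep_alive_due(last_start, margin=30):  # margin is an assumed value
    """When to send the next keep-alive; the TTL runs from the last request's start."""
    return last_start + TTL_SECONDS - margin


previous = {
    "model": "<model-id>",  # placeholder
    "max_tokens": 4096,
    "stream": True,
    "cache_control": {"type": "ephemeral"},
    "messages": [{"role": "user", "content": "Plan the migration."}],
}
ping = keep_alive_request(previous)
print(keep_alive_due(last_start=0))  # 270
```

Each keep-alive is itself a read, so its own start time becomes the next `last_start`.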

On the Claude API, cache reads also do not count toward input-token rate limits on most models (Haiku 3.5 is the documented exception - see the rate-limits doc), so keeping entries alive across gaps can raise effective throughput as well as cut cost.

---

## Automatic vs explicit breakpoints

Automatic caching is a top-level `cache_control` field on the request, not on any content block. The API places the breakpoint on the last cacheable block and moves it forward as the conversation grows; if the last block isn't an eligible target, it silently walks backward to the nearest eligible one, and skips caching if none is found. The automatic breakpoint defaults to the 5-minute TTL (the top-level field accepts `ttl: "1h"`) and consumes one of the 4 breakpoint slots. It composes with explicit markers in the same request, with two documented 400s: all 4 slots already taken by explicit markers, and an explicit marker on the last block whose TTL differs from the top-level field's (an explicit marker there with the same TTL makes automatic caching a no-op).

Automatic is the right default for multi-turn conversations - the multi-turn placement pattern above with no marker bookkeeping. Use explicit breakpoints when:

| Situation | Why automatic is the wrong tool |
|---|---|
| The prompt ends in unique per-request content (retrieved rows, per-request context, the one-off question) | The automatic breakpoint lands after the unique tail, so every request pays the write premium on bytes that are never read back - a pure surcharge. The signature: `cache_creation_input_tokens` on every request while `cache_read_input_tokens` never covers the full shared prefix. Put an explicit marker at the end of the shared portion instead (§ Shared prefix, varying suffix). |
| Sections change at different frequencies (tools never, context daily, conversation per-turn) | Automatic places exactly one breakpoint; multiple stability boundaries need explicit markers. |
| One block should be 1-hour TTL and another 5-minute | Per-block TTL requires explicit markers - and entries with the longer TTL must appear before shorter ones (a 1-hour entry must appear before any 5-minute entries). |
| A single turn appends more than 20 positions (a run of consecutive `tool_use` blocks, or of `tool_result` blocks, collapses to one position) | The lookback can miss the previous entry - § 20-block lookback window. |
| A model or platform without automatic caching (check `shared/platform-availability.md`) | The top-level field is rejected there - use explicit markers only. |

**The robust combination for agent loops:** one explicit breakpoint on the last block of the static system prefix - the expensive shared part gets a guaranteed read point that survives whatever happens later in `messages` - plus top-level automatic caching for the growing conversation tail (where automatic caching is available - `shared/platform-availability.md`). If § Choosing the TTL puts you on the 1-hour TTL, set `ttl: "1h"` on the explicit marker as well as on the top-level field. Both default to 5 minutes, and a 1-hour automatic entry after a 5-minute marker breaks the ordering rule above: longer TTLs must come first. The reverse, a 1-hour marker with a 5-minute tail, is allowed.
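
A minimal sketch of that combination, with the ordering rule enforced up front. `agent_request`, its boolean flags, and the `max_tokens` value are assumptions.

```python
def agent_request(model, system_text, messages, prefix_1h=False, tail_1h=False):
    """Hypothetical builder: explicit marker on system, automatic caching for the tail."""
    if tail_1h and not prefix_1h:
        raise ValueError("a 1-hour tail cannot follow a 5-minute system marker")

    def marker(one_hour):
        return {"type": "ephemeral", "ttl": "1h"} if one_hour else {"type": "ephemeral"}

    return {
        "model": model,
        "max_tokens": 4096,  # example value
        "cache_control": marker(tail_1h),  # automatic: follows the conversation tail
        "system": [{"type": "text", "text": system_text, "cache_control": marker(prefix_1h)}],
        "messages": messages,
    }


request = agent_request(
    "claude-opus-5-6",
    "<large shared prompt>",
    [{"role": "user", "content": "Start the task."}],
    prefix_1h=True,  # 1-hour prefix with a 5-minute tail is allowed
)
```

This uses two of the 4 breakpoint slots, leaving two for intermediate markers in long turns.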

---

## Verifying cache hits

The response `usage` object reports cache activity:

| Field | Meaning |
|---|---|
| `cache_creation_input_tokens` | Tokens written to cache this request (billed at the write premium: 1.25×, or 2× for 1-hour TTL) |
| `cache_read_input_tokens` | Tokens served from cache this request (billed at ~0.1×, less on some models - see Economics above) |
| `input_tokens` | Tokens processed at full price (not cached) |

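If `cache_read_input_tokens` is zero across repeated requests whose prefixes should be identical, first rule out a prefix below the model's minimum, an expired TTL, and traffic split across workspaces. Otherwise a silent invalidator is at work - diff the rendered prompt bytes between two requests to find it.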

**`input_tokens` is the uncached remainder only.** Total prompt size = `input_tokens + cache_creation_input_tokens + cache_read_input_tokens`. If your agent ran for hours but `input_tokens` shows 4K, the rest was served from cache - check the sum, not the single field.

Language-specific access: `response.usage.cache_read_input_tokens` (Python/TS/Ruby/Rust), `$message->usage->cacheReadInputTokens` (PHP), `resp.Usage.CacheReadInputTokens` (Go/C#), `.usage().cacheReadInputTokens()` (Java).

**Verify after every change, not just at setup.** The costliest caching failure in production is silent: requests keep succeeding, the bill is just higher - no error, nothing announces it. The typical shape is a regression, not a bad first implementation: caching works when written, then a later change to prompt assembly (a new dynamic field in the system prompt, a history-rewriting feature, a tool list that stopped being deterministic) misses on every request and goes unnoticed for months. The `usage` fields are the only ground truth that caching is working. Re-check them whenever prompt-assembly code changes, and prefer a standing check - an integration-test assertion that a second identical request shows `cache_read_input_tokens > 0`, or monitoring on the usage fields - over a one-time look.
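
A sketch of that standing check. `send` is a hypothetical callable that submits a request and returns its `usage` object (for example `lambda r: client.messages.create(**r).usage`); the stub and its token counts are made up so the block runs offline.

```python
from types import SimpleNamespace


def total_prompt_tokens(usage):
    """Uncached remainder + cache writes + cache reads."""
    return (
        usage.input_tokens
        + (usage.cache_creation_input_tokens or 0)
        + (usage.cache_read_input_tokens or 0)
    )


def assert_second_request_hits(send, request):
    """Send the same request twice; fail if the second one reads nothing from cache."""
    send(request)
    usage = send(request)
    assert (usage.cache_read_input_tokens or 0) > 0, "prompt cache regression"
    return usage


# Offline stand-in for the API with made-up counts: a write, then a read
responses = iter([
    SimpleNamespace(input_tokens=20, cache_creation_input_tokens=5000, cache_read_input_tokens=0),
    SimpleNamespace(input_tokens=20, cache_creation_input_tokens=0, cache_read_input_tokens=5000),
])
usage = assert_second_request_hits(lambda request: next(responses), request={})
print(total_prompt_tokens(usage))  # 5020
```

To catch per-request values such as timestamps, have `send` call the production prompt-assembly code each time instead of replaying a fixed payload.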

**The healthy-loop signature.** Writes bill only the delta past the highest cache hit, so in a steady multi-turn loop each request should read everything accumulated so far and write only what the last turn added:

- `cache_read_input_tokens` - the whole prior prefix; grows turn over turn
- `cache_creation_input_tokens` - roughly the previous assistant output plus the newly appended input; small relative to the conversation
- `input_tokens` - just the tail after the last breakpoint

If `cache_creation_input_tokens` is instead near the full conversation size on every request, either the prefix is being rewritten upstream of the breakpoint, or the write has a cause that payload diffing and cache diagnostics can't localize. Two cases show nothing in a diff, so rule them out first from the model and the turn shape:

- With thinking enabled on a model that strips prior-turn thinking blocks, the invalidation is server-side (§ Invalidation hierarchy).
- A single turn that appends more than 20 positions (parallel tool-call runs collapse to one position) pushes the previous entry out of the lookback, so every request rewrites the whole conversation even though the payloads are byte-identical where they overlap (§ 20-block lookback window).

Reads can only land on positions where a previous request wrote a breakpoint, so the usage fields say *that* the prefix broke (reads collapse, often to zero) but not where - the payload diff or cache diagnostics below localizes the exact point.
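
The healthy-loop signature can be monitored from logged `usage` alone: each turn should read about what the previous turn read plus what it wrote. A sketch with a hypothetical `broken_turns` helper, an assumed 90% tolerance, and made-up token counts:

```python
def broken_turns(usages, tolerance=0.9):  # tolerance is an assumed value
    """Indices of turns that failed to read back what the previous turn had cached."""
    broken = []
    for i in range(1, len(usages)):
        prev, curr = usages[i - 1], usages[i]
        cached = prev["cache_read_input_tokens"] + prev["cache_creation_input_tokens"]
        if curr["cache_read_input_tokens"] < tolerance * cached:
            broken.append(i)
    return broken


# Made-up (read, write) counts; the last turn rewrites the whole conversation
log = [
    {"cache_read_input_tokens": read, "cache_creation_input_tokens": write}
    for read, write in [(0, 5000), (5000, 400), (5400, 350), (0, 6100)]
]
print(broken_turns(log))  # [3]
```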

**Finding the invalidator.** Log several consecutive request payloads (the full JSON body) and diff adjacent pairs. In a growing conversation, adjacent payloads legitimately differ at the end (the newly appended turn); what must be byte-identical is the overlap - the previous request's prompt should reappear unchanged as a prefix of the next. Strip `cache_control` markers before diffing: the moving marker always differs between adjacent requests and is not an invalidator (previously-marked blocks are still cache hits). The first remaining divergence inside the overlapping region is the invalidation point. This catches the class of bug code review misses - nondeterministic serialization, a library reordering keys or fields, a value that changes between requests but not within one.

Where the platform has it (`shared/platform-availability.md`), cache diagnostics does this comparison server-side once you opt in, with no payload logging needed: include a `diagnostics` object on **every** request, with `previous_message_id: null` on the first and the previous response's `id` after that. On later turns:

- `diagnostics.cache_miss_reason.type` names where the two requests diverged (model, system, tools, or message history).
- `previous_message_not_found` (typically because the previous request left the object out, ran in another workspace, or is too old) and `unavailable` mean no comparison was made.
- `diagnostics: null` means nothing diverged before the last breakpoint, not that the cache hit.
- `{"cache_miss_reason": null}` means the comparison wasn't ready, so check the next turn.
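
Where diagnostics aren't available, the manual payload diff can be sketched as follows. The helper names and sample payloads are hypothetical, and it compares only `model`, `tools`, `system`, and `messages`.

```python
import json


def strip_markers(value):
    """Recursively drop cache_control keys, preserving key order."""
    if isinstance(value, dict):
        return {k: strip_markers(v) for k, v in value.items() if k != "cache_control"}
    if isinstance(value, list):
        return [strip_markers(v) for v in value]
    return value


def first_divergence(prev, curr):
    """Hypothetical helper: first point where prev is not a prefix of curr, else None."""
    prev, curr = strip_markers(prev), strip_markers(curr)
    # json.dumps without sort_keys, so reordered keys count as a difference
    for field in ("model", "tools", "system"):
        if json.dumps(prev.get(field)) != json.dumps(curr.get(field)):
            return field
    for i, old in enumerate(prev["messages"]):
        if i >= len(curr["messages"]) or json.dumps(old) != json.dumps(curr["messages"][i]):
            return f"messages[{i}]"
    return None


block = {"type": "text", "text": "Hi"}
marked = {**block, "cache_control": {"type": "ephemeral"}}
turn_1 = {"system": "Core", "messages": [{"role": "user", "content": [marked]}]}
turn_2 = {"system": "Core", "messages": [
    {"role": "user", "content": [block]},  # marker moved on: not a divergence
    {"role": "assistant", "content": "Hello"},
    {"role": "user", "content": [marked]},
]}

print(first_divergence(turn_1, turn_2))                           # None
print(first_divergence(turn_1, {**turn_2, "system": "Core v2"}))  # system
```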

**Unexplained writes:** `usage.cache_creation` breaks `cache_creation_input_tokens` down by TTL (`ephemeral_5m_input_tokens` / `ephemeral_1h_input_tokens`). Server tools such as web search automatically insert a 5-minute cache write after tool results when the request already uses caching - writes at a position you didn't mark; expected behavior, not an invalidator.

---

## Invalidation hierarchy

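Not every parameter change invalidates everything. The API has three cache tiers, and a change invalidates only its own tier and the tiers rendered after it. "Yes" means that tier's cache survives the change:

| Change | Tools cache survives? | System cache survives? | Messages cache survives? |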
|---|:---:|:---:|:---:|
| Tool definitions (add/remove/reorder) | No | No | No |
| Model switch | No | No | No |
| `speed`, web-search, citations toggle | Yes | No | No |
| System prompt content | Yes | No | No |
| `tool_choice`, images | Yes | Yes | No |
| `thinking` or `effort` change | model-specific | model-specific | No |
| Message content | Yes | Yes | No |

Implication: you can change `tool_choice` per-request without losing the tools+system cache, and message-content changes never touch it. Thinking and `effort` changes always invalidate the messages cache, and on models that render the thinking configuration ahead of tools and system they invalidate those caches too - pin thinking and effort settings per route rather than varying them per request. Only tool-definition and model changes force a full rebuild on every model.
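
A partial sketch of the hierarchy for top-level fields, useful for reviewing a per-request override. `tiers_lost` and its `thinking_renders_first` flag are hypothetical; it ignores the citations, images, and message-content rows, and treats any change to `tools` (including a web-search toggle) or `output_config` conservatively.

```python
TIERS = ("tools", "system", "messages")  # render order
FIRST_TIER_LOST = {
    "model": "tools",
    "tools": "tools",
    "speed": "system",
    "system": "system",
    "tool_choice": "messages",
}


def tiers_lost(prev, curr, thinking_renders_first=True):
    """Hypothetical helper: cache tiers invalidated by top-level field changes."""
    # Model-specific; the default assumes the worst case
    config_tier = "tools" if thinking_renders_first else "messages"
    rules = {**FIRST_TIER_LOST, "thinking": config_tier, "output_config": config_tier}
    hit = [TIERS.index(tier) for field, tier in rules.items() if prev.get(field) != curr.get(field)]
    # A change invalidates its own tier and every tier after it
    return TIERS[min(hit):] if hit else ()


base = {"model": "claude-opus-5-6", "system": "Core", "tool_choice": {"type": "auto"}}
print(tiers_lost(base, {**base, "tool_choice": {"type": "none"}}))  # ('messages',)
print(tiers_lost(base, {**base, "system": "Core v2"}))              # ('system', 'messages')
```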

**Three of these rows have a cache-preserving escape hatch** - the tools row, the system-prompt row, and (on Claude Fable 5.2 / Claude Mythos 5.2 / Claude Fable 5.1 / Claude Mythos 5.1 / Claude Opus 5.6 / Claude Opus 5.5 / Claude Opus 5 / Claude Sonnet 5.6 / Claude Sonnet 5.5 / Claude Haiku 5.5) the `effort` row - each by moving the change out of the top-level request and into a system message inside `messages[]`, after the cached prefix. The inject-then-delete reminder pattern has its own hatch: a text block appended after the `tool_result` blocks in the user message, never deleted. **Availability differs per row** - they are not gated together:

| Top-level change that invalidates | Cache-preserving form | Available on |
|---|---|---|
| Tool definitions (add/remove) | `tool_addition` / `tool_removal` blocks - see `shared/tool-use-concepts.md` § Mid-conversation tool changes | Claude Opus 5, Claude Opus 5.6, Claude Opus 5.5, Claude Opus 4.8, Claude Fable 5, Claude Fable 5.1, Claude Fable 5.2, Claude Mythos 5, Claude Mythos 5.1, Claude Mythos 5.2, Claude Sonnet 5.6, Claude Sonnet 5.5, Claude Haiku 5.5 (not Claude Sonnet 5), behind `mid-conversation-tool-changes-2026-07-01` or `inline-tools-2026-09-15` |
| System prompt content | A `{"role": "system", "content": "..."}` message - see § Mid-conversation system messages above | Claude Opus 5, Claude Opus 5.6, Claude Opus 5.5, Claude Opus 4.8, Claude Fable 5, Claude Fable 5.1, Claude Fable 5.2, Claude Mythos 5, Claude Mythos 5.1, Claude Mythos 5.2, Claude Sonnet 5.6, Claude Sonnet 5.5, Claude Haiku 5.5, no beta header |
| Per-turn reminder (inject, then delete next request) | A turn-scoped `clear_at: "next_user_message"` system message, left in the transcript - see § Mid-conversation system messages above (without the beta: a text block after the `tool_result` blocks, earlier copies kept) | Same models as mid-conversation system messages, behind `mid-conversation-system-clear-at-2026-08-21` |
| `effort` change | A `{"role": "system", "content": [], "output_config": {"effort": ...}}` message - see `shared/model-migration.md` -> Migrating to Claude Fable 5.1 from Claude Fable 5 | Claude Fable 5.2, Claude Mythos 5.2, Claude Fable 5.1, Claude Mythos 5.1, Claude Opus 5.6, Claude Opus 5.5, Claude Opus 5, Claude Sonnet 5.6, Claude Sonnet 5.5 and Claude Haiku 5.5 (thinking on only), behind `mid-conversation-output-config-2026-07-01` |
| Dropped thinking blocks (any block the API drops on that request: for example one replayed to a model that can't read it - no model released earlier reads Claude Fable 5.2's or Claude Mythos 5.2's, and `shared/model-migration.md` says who reads the others' - or a history-editing-check `drop_block`) | None - the API drops the block on that request and the messages cache changes from its position onward; tools and system caches are intact. Blocks the receiving model can read, passed back unchanged, keep the cache intact | - |

Model switch has no escape hatch: caches are model-scoped. Keep the main loop on one model and spawn a subagent for cheaper sub-tasks (see `agent-design.md` § Caching for Agents).

**Thinking blocks and the messages cache (model-specific).** On Claude Fable 5, Claude Fable 5.1, Claude Fable 5.2, Claude Mythos 5, Claude Mythos 5.1, Claude Mythos 5.2, Mythos Preview, Opus 4.5 and later (Claude Opus 5.6 included), Sonnet 4.6 and later, and Claude Haiku 5.5, previous-turn thinking blocks are preserved by default, so passing a regular (non-tool-result) user message with thinking enabled leaves the messages cache valid. On earlier Opus and Sonnet models and Haiku models through Haiku 4.5, that same request strips previously-cached thinking blocks from context, and every message after the first stripped block falls out of cache - in an agent loop this shows up as a `cache_creation_input_tokens` spike on turns where a plain user message follows tool use. (Toggling thinking on/off between requests is a separate, all-models invalidator of the messages cache - see the hierarchy table above. Changing `output_config.effort` behaves the same as changing thinking parameters; setting the model's default effort explicitly is equivalent to omitting it, so pinning the default costs nothing.)

---

## 20-block lookback window

Each breakpoint walks backward **at most 20 positions** to find a prior cache entry. On the Claude API a run of consecutive `tool_use` blocks counts as one position, and so does a run of consecutive `tool_result` blocks, so a turn with many *parallel* tool calls doesn't push the previous request's entry out of the window; a turn that adds more than 20 positions of other content (long sequential tool loops, many text/image blocks) still can - the next request's breakpoint won't find the previous cache and silently misses.

Fix: place an intermediate breakpoint every ~15 positions in long turns, or put the marker on a block that's within 20 positions of the previous turn's last cached block.
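
A sketch of counting positions and picking intermediate markers, assuming `blocks` is the flattened list of content blocks appended since the previous request. The helper names and the two-slot budget are assumptions.

```python
def position_ends(blocks):
    """Index of the last block in each position; tool_use / tool_result runs collapse."""
    ends = []
    for i, block in enumerate(blocks):
        kind = block["type"]
        if kind in ("tool_use", "tool_result") and i > 0 and blocks[i - 1]["type"] == kind:
            ends[-1] = i  # extend the current run
        else:
            ends.append(i)
    return ends


def intermediate_breakpoints(blocks, every=15, slots=2):  # slots is an assumed budget
    """Block indices to mark, in addition to the usual marker on the final block."""
    ends = position_ends(blocks)
    if len(ends) <= 20:
        return []  # the final marker can still reach the previous entry
    # Keep the earliest picks: the first one is what finds the previous entry
    return ends[every - 1:-1:every][:slots]


use, result = {"type": "tool_use"}, {"type": "tool_result"}
parallel = [use] * 30 + [result] * 30  # 60 blocks, 2 positions
sequential = [use, result] * 20        # 40 blocks, 40 positions

print(intermediate_breakpoints(parallel))    # []
print(intermediate_breakpoints(sequential))  # [14, 29]
```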

---

## Concurrent-request timing

A cache entry becomes readable only after the first response **begins streaming**. N parallel requests with identical prefixes all pay full price - none can read what the others are still writing.

For fan-out patterns: send 1 request, await the first streamed token (not the full response), then fire the remaining N-1. They'll read the cache the first one just wrote.
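
A minimal `asyncio` sketch of that ordering. `stream` is a hypothetical async generator that wraps your streaming call and yields text chunks; the stub stands in for it so the block runs offline.

```python
import asyncio


async def fan_out(stream, requests):
    """Start requests[0]; release the rest once its first chunk arrives."""
    first_chunk = asyncio.Event()

    async def consume(request, is_leader):
        if not is_leader:
            await first_chunk.wait()
        chunks = []
        try:
            async for chunk in stream(request):
                first_chunk.set()
                chunks.append(chunk)
        finally:
            first_chunk.set()  # don't strand the others if the leader yields nothing or fails
        return "".join(chunks)

    return await asyncio.gather(*(consume(r, i == 0) for i, r in enumerate(requests)))


events = []


async def fake_stream(request):
    """Offline stand-in for a streaming API call."""
    events.append(("start", request))
    await asyncio.sleep(0.01)
    events.append(("chunk", request))
    yield f"{request}-done"


results = asyncio.run(fan_out(fake_stream, ["a", "b", "c"]))
print(results)  # ['a-done', 'b-done', 'c-done']
```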

The same arithmetic shapes multi-agent designs: N parallel workers each assembling a slightly different prompt over the same context write N separate cache entries and read none of each other's. When input cost dominates, fewer lanes over a byte-identical shared prefix - or one worker making N sequential passes - turn those writes into reads.

---

## Pre-warming the cache

To eliminate the cache-miss latency on the *first* real request, send a **`max_tokens: 0`** request at startup (or on an interval). The API runs prefill - writing the cache at your `cache_control` breakpoint - and returns immediately with `content: []`, `stop_reason: "max_tokens"`, and a populated `usage` block (zero output tokens billed; normal cache-write charge on `cache_creation_input_tokens`).

**When to pre-warm** - pre-warming trades a cache-write charge *now* for lower TTFT on the *next* real request. It's worth it when all three hold: (a) first-request latency is user-visible (chat/voice/interactive - not background jobs), (b) the shared prefix is large enough that a cold write is noticeably slow, and (c) there's a moment *before* traffic to fire it - app startup, worker boot, post-deploy, start of a scheduled window.

| Skip pre-warming when... | Because |
|---|---|
| Traffic is continuous (requests <= TTL apart) | The first real request warms the cache and every subsequent one hits it; a separate warm call is a pure extra write |
| The prefix is small or below the cacheable minimum | The cold-write penalty is negligible |
| The prefix varies per request/user | Nothing shared to pre-warm |
| You'd pre-warm many distinct prefixes speculatively | Each is a ~1.25× write; cost can exceed the latency you save |

**Scheduled re-warms:** only needed when traffic has gaps longer than the TTL. If real requests arrive more often than every 5 minutes, they keep the cache warm on their own - don't add an interval re-warm. For bursty traffic with long idle gaps, either re-warm just under the TTL or switch to `ttl: "1h"` and re-warm less often.

```python
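import anthropic

client = anthropic.Anthropic()
SYSTEM_PROMPT = "<large shared prompt>"  # placeholder - must be byte-identical to real traffic

client.messages.create(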
    model="claude-opus-5-6",
    max_tokens=0,
    # Example values - send the same thinking and effort settings as your real traffic (see below)
    thinking={"type": "adaptive"},
    output_config={"effort": "high"},
    system=[{
        "type": "text",
        "text": SYSTEM_PROMPT,
        "cache_control": {"type": "ephemeral"},
    }],
    messages=[{"role": "user", "content": "warmup"}],
)
```

**Breakpoint placement:** put `cache_control` on the **last block shared with the real request** (the system prompt or tool definitions) - **not** on the placeholder user message, and **not** via top-level automatic caching (which would key the cache to the placeholder). The placeholder can be any non-whitespace string; it's read during prefill but never answered.

**Match the real traffic's thinking and effort settings.** Both are rendered into the prompt (see § Invalidation hierarchy), so a pre-warm with different settings can write a cache entry your real traffic never hits. For adaptive-thinking traffic, send the same `thinking` and `effort` values in the pre-warm. Traffic that uses extended thinking (`thinking.type: "enabled"`, accepted only on Claude 4.6 and earlier models and on Claude Mythos Preview) can't be matched, because `max_tokens: 0` rejects that setting (see Rejected combinations below). Whether a pre-warm still helps that traffic depends on where the model renders the thinking configuration, which the docs don't state per model - check `cache_read_input_tokens` on the first real request.

**Rejected combinations:** `max_tokens: 0` is an `invalid_request_error` with `stream: true`, `thinking.type: "enabled"`, `output_config.format`, `tool_choice` of `{"type":"tool"}` or `{"type":"any"}`, or inside a Message Batches request.
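
Deriving the pre-warm from a real request keeps the settings matched by construction. A sketch with a hypothetical `prewarm_request` helper, assuming the real request already carries an explicit marker on its system prompt or tools; it refuses the settings it can't match rather than guessing.

```python
def prewarm_request(real):
    """Hypothetical helper: a max_tokens: 0 request sharing the real request's prefix."""
    if real.get("thinking", {}).get("type") == "enabled":
        raise ValueError("extended thinking is rejected with max_tokens: 0")
    if "format" in real.get("output_config", {}):
        raise ValueError("structured outputs are rejected with max_tokens: 0")
    # Allowlist: leaves out stream, tool_choice, and top-level automatic caching
    shared = ("model", "tools", "system", "speed", "thinking", "output_config")
    warm = {key: real[key] for key in shared if key in real}
    warm["max_tokens"] = 0
    warm["messages"] = [{"role": "user", "content": "warmup"}]
    return warm


real = {
    "model": "claude-opus-5-6",
    "max_tokens": 4096,
    "stream": True,
    "cache_control": {"type": "ephemeral"},
    "thinking": {"type": "adaptive"},
    "output_config": {"effort": "high"},
    # Assumption: the explicit marker already sits on the last shared block
    "system": [{"type": "text", "text": "<large shared prompt>", "cache_control": {"type": "ephemeral"}}],
    "messages": [{"role": "user", "content": "Real question"}],
}
warm = prewarm_request(real)
```

Dropping `tool_choice` is safe here because it only affects the messages cache (§ Invalidation hierarchy), which the pre-warm doesn't target.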

**TTL still applies** - re-warm at least every 5 minutes for the default cache, or use the 1-hour TTL. `max_tokens: 0` replaces the older `max_tokens: 1` workaround: there is no single-token reply to discard, no output tokens are billed, and the intent is unambiguous.
