# Terraform Provider

In a project that doesn't already use Terraform, `ant apply` is the recommended way to manage Managed Agents resources (`shared/anthropic-cli.md`).

The provider is in beta, so expect breaking changes. For setup and how each resource behaves, start at the [Terraform provider docs](https://platform.claude.com/docs/en/cli-sdks-libraries/sdks/terraform.md) and follow their links. Take arguments from each resource's page on the [Terraform Registry](https://registry.terraform.io/providers/anthropics/anthropic/latest/docs) or in `docs/resources/` in the [provider's repository](https://github.com/anthropics/terraform-provider-anthropic), which also has working configurations in `examples/`. Don't copy API request bodies, because the shapes can differ: an agent's `tools` entries are keyed by type, as in `{ agent_toolset_20260401 = {} }`.

## Provider block

```hcl
terraform {
  required_version = ">= 1.11.0" # write-only secrets need 1.11 or later

  required_providers {
    anthropic = {
      source  = "anthropics/anthropic"
      version = "~> 0.3.0" # replace with the newest minor version on the Registry
    }
  }
}

variable "organization_id" {
  type = string
}

provider "anthropic" {
  organization_id = var.organization_id
}
```

- Only `anthropics/anthropic` is official. A provider runs with the user's credentials, so don't accept a look-alike. Each module that uses the provider must repeat this `required_providers` entry, without `version`, which belongs in the root module. Otherwise `terraform init` looks for `hashicorp/anthropic` instead and stops.
- Use Terraform 1.11 or later, which write-only secrets need, and commit `.terraform.lock.hcl`.
- On the Claude API, `organization_id` is required and can be set only in the provider block, so pass it through a declared variable (`TF_VAR_organization_id`). The ID is the UUID on the Claude Console's Organization settings page, which `ant auth status` also shows after a login. `workspace_id` is optional and doesn't choose the workspace: the credential does, and the provider stops if the two differ. The exception, from provider 0.2.0, is an API key (not an Admin API key) that isn't scoped to a workspace. Such a key acts in the workspace that `workspace_id` names.
- For Claude Platform on AWS, set `platform = "aws"`, `aws_region`, `aws_account_id` and `workspace_id`. For Claude Models on Google Cloud (Anthropic managed), set `platform = "google_cloud"`, `google_cloud_project` and `workspace_id`. On both platforms, the provider refuses `organization_id` and `profile`, uses the cloud's credentials instead of the Claude API credentials described below, and offers fewer resources: see the Terraform provider docs.
- For [Claude Managed Agents on Amazon Bedrock](https://platform.claude.com/docs/en/managed-agents/amazon-bedrock.md), set `platform = "bedrock"`, `aws_region` and `aws_account_id`, leave out `organization_id`, and use only the Amazon Bedrock types listed below. Unset `AWS_BEARER_TOKEN_BEDROCK`, or the provider stops. Run Terraform as an IAM role, not an IAM user. An agent's model is an inference profile ID, such as `us.anthropic.claude-sonnet-5-5`. For the agent to use a memory store, add `{ memory_toolset_20261030 = {} }` to its `tools`.
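
A minimal sketch of the entry a child module repeats. The file path is hypothetical.

```hcl
# modules/agent/versions.tf (hypothetical path)
terraform {
  required_providers {
    anthropic = {
      # Same source as the root module. The version constraint stays in the root.
      source = "anthropics/anthropic"
    }
  }
}
```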
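
A sketch of the provider blocks for Claude Platform on AWS and for Google Cloud, assuming the same `required_providers` entry. The variable names, aliases and region are placeholders. The aliases only let both blocks share one file, so a real configuration would usually keep one block and drop its `alias`.

```hcl
# Placeholder variable names.
variable "aws_account_id" { type = string }
variable "aws_workspace_id" { type = string }
variable "google_cloud_project" { type = string }
variable "google_cloud_workspace_id" { type = string }

# Neither block sets organization_id or profile: both platforms refuse them.
provider "anthropic" {
  alias          = "aws"
  platform       = "aws"
  aws_region     = "us-east-1" # placeholder region
  aws_account_id = var.aws_account_id
  workspace_id   = var.aws_workspace_id
}

provider "anthropic" {
  alias                = "google_cloud"
  platform             = "google_cloud"
  google_cloud_project = var.google_cloud_project
  workspace_id         = var.google_cloud_workspace_id
}
```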
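
A sketch of an Amazon Bedrock agent that can use a memory store. Check the Registry page for `anthropic_beta_bedrock_agent` for its other arguments. The region and names are placeholders.

```hcl
variable "aws_account_id" { type = string }

provider "anthropic" {
  platform       = "bedrock"
  aws_region     = "us-east-1" # placeholder region
  aws_account_id = var.aws_account_id
  # organization_id is left out on this platform
}

resource "anthropic_beta_bedrock_agent" "assistant" {
  name  = "Bedrock Assistant"                       # placeholder name
  model = { id = "us.anthropic.claude-sonnet-5-5" } # an inference profile ID
  tools = [{ memory_toolset_20261030 = {} }]        # lets the agent use a memory store
}
```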

## Credentials on the Claude API

- **In a pipeline,** use a Workload Identity Federation profile, selected with `ANTHROPIC_PROFILE`. Don't use the federation environment variables (`ANTHROPIC_FEDERATION_RULE_ID` and the others) in its place. `terraform apply` connects twice, and a profile saves the access token for the second connection. The variables fail wherever the API accepts an identity token only once, as on GitHub Actions by default.
- **At a terminal,** have the user sign in with `ant auth login` (`shared/anthropic-cli.md`).
- **Use an API key** only if neither of those works. Keep keys and tokens out of the provider block: a saved plan would hold them.
- **An exported `ANTHROPIC_API_KEY` or `ANTHROPIC_AUTH_TOKEN`** silently beats every profile, unless the block sets `profile`. The [Terraform provider docs](https://platform.claude.com/docs/en/cli-sdks-libraries/sdks/terraform/behavior#credential-lookup-order) have the full lookup order.
- **Organization resources** need an organization-level credential. A provider block that uses one can't set `workspace_id`, apart from the API key exception above.
  - At a terminal, run `ant auth login --profile admin --scope org:admin --base-url https://api.anthropic.com`, which works only for an organization admin. It also makes `admin` the active profile, so first note the profile that `ant profile list` marks `*`. An existing profile keeps the base URL of its first login, so afterwards also run `ant profile set base_url https://api.anthropic.com --profile admin`.
  - If `ANTHROPIC_BASE_URL` names a proxy or gateway, start each Terraform command with `env -u ANTHROPIC_BASE_URL`, or the provider can send the admin token there.
  - In a pipeline, use a federation rule with the `org:admin` scope, which only the Claude Console can create, targeting a service account whose `organization_role` is `admin`.
  - Of the organization types listed below, an Admin API key covers only workspaces, workspace members and external keys.
  - A login or federation profile without `org:admin` can't see service account or federation resources, so a plan, apply or destroy that reaches them stops with an error and keeps them in state. The error doesn't mean they're gone, so don't clear it with `terraform state rm`. Give the provider block that manages them a credential with `org:admin` and plan again: if any really are gone, the plan proposes to create them.
- **Managed Agents resources** need a credential that acts in one workspace: a plain `ant auth login`, a federation profile with the `workspace:developer` scope, a workspace-scoped API key, or an unscoped API key with `workspace_id` set. After an admin login, run `ant profile activate <profile>` with the profile you noted. If no profile was marked, or the marked one was `admin`, activate another workspace login instead. If there is no workspace login, run `ant auth login --profile default`.
- **For both kinds in one configuration,** when the workspace already exists, add a second provider block with `alias = "admin"`, `organization_id` and a `profile` that names the organization-level profile (`admin` after the login above), and set `provider = anthropic.admin` on each organization resource and data source. At a terminal, the block without an alias uses the active profile, so that must be the workspace login.
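
A minimal sketch of a workspace provider block that holds no secrets but can still guard against the wrong credential. The variable names other than `organization_id` are placeholders.

```hcl
variable "organization_id" { type = string }
variable "workspace_id" { type = string } # placeholder name

# Placeholder name. null leaves the provider argument unset.
variable "profile" {
  type    = string
  default = null
}

provider "anthropic" {
  organization_id = var.organization_id
  workspace_id    = var.workspace_id # the provider stops if the credential acts elsewhere
  profile         = var.profile      # when set, wins over an exported key or token
}
```

A pipeline can leave `profile` unset and select its federation profile with `ANTHROPIC_PROFILE`. At a terminal, setting `TF_VAR_profile` keeps a stray `ANTHROPIC_API_KEY` from taking over.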
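
A sketch of both kinds of resource in one configuration, assuming the workspace already exists and the organization-level profile is named `admin`. The resource names are placeholders. Take the arguments of `anthropic_service_account` from the Registry.

```hcl
variable "organization_id" { type = string }

# Default block: at a terminal it uses the active profile, which must be the workspace login.
provider "anthropic" {
  organization_id = var.organization_id
}

# Aliased block: uses the organization-level profile and doesn't set workspace_id.
provider "anthropic" {
  alias           = "admin"
  organization_id = var.organization_id
  profile         = "admin"
}

# Organization resource: selects the admin block explicitly.
resource "anthropic_service_account" "ci" {
  provider = anthropic.admin
  # Add this type's arguments from the Registry.
}

# Managed Agents resource: no provider argument, so it uses the default block.
resource "anthropic_beta_environment" "ci" {
  name   = "ci-env" # placeholder name
  config = { cloud = { networking = { limited = {} } } }
}
```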

## Example: an agent and its environment

Where the API takes `{"type": "auto"}`, the provider takes `{ auto = {} }`. The toolset's `configs` entries are keyed by tool name in the same way. Under `auto`, a tool call can pause until your client approves or denies it (`shared/managed-agents-client-patterns.md` Pattern 4).

```hcl
resource "anthropic_beta_environment" "dev" {
  name   = "my-dev-env"
  config = { cloud = { networking = { limited = {} } } } # add allowed_hosts, allow_package_managers or allow_mcp_servers only if the job needs them
}

resource "anthropic_beta_agent" "assistant" {
  name  = "Coding Assistant"
  model = { id = "claude-opus-5-6" }
  tools = [{
    agent_toolset_20260401 = {
      default_config = { permission_policy = { auto = {} } }
      configs = [
        { web_fetch = { enabled = false } },
        { web_search = { enabled = false } },
      ]
    }
  }]
}

output "agent_id" { value = anthropic_beta_agent.assistant.id }
output "environment_id" { value = anthropic_beta_environment.dev.id }
```

## Resources

| Kind | Resource types (the Registry lists the other types and the data sources) |
| --- | --- |
| Managed Agents | `anthropic_beta_agent`, `anthropic_beta_environment`, `anthropic_beta_vault`, `anthropic_beta_vault_credential`, `anthropic_beta_memory_store`, `anthropic_beta_memory`, `anthropic_beta_deployment`, `anthropic_skill` |
| Managed Agents on Amazon Bedrock | `anthropic_beta_bedrock_agent`, `anthropic_beta_bedrock_memory_store`, `anthropic_beta_bedrock_memory` |
| Organization | `anthropic_workspace`, `anthropic_workspace_member`, `anthropic_service_account`, `anthropic_workspace_service_account`, `anthropic_federation_issuer`, `anthropic_federation_rule`, `anthropic_federation_rule_workspace`, `anthropic_external_key` |

- Terraform doesn't create sessions. The application starts them, or a deployment does on its schedule, so output the IDs a session needs.
- One `terraform apply` can't both create a workspace and manage Managed Agents resources in it, because the provider signs in before it plans and the credential decides the workspace. Split them into two configurations. Run the second with a credential for the new workspace, and set `workspace_id` in its provider block so the provider stops if the credential acts anywhere else. That credential can come from `ant auth login --profile <new name> --workspace-id <id>`, or from a federation rule the first configuration creates for that workspace. With a rule, the first configuration must also add the rule's service account to the workspace with `anthropic_workspace_service_account`.
- Show the user the plan first. Run `terraform apply` or `terraform destroy`, or turn deletion protection off, only once they agree.
- [`deletion_protection`](https://platform.claude.com/docs/en/cli-sdks-libraries/sdks/terraform/behavior#deletion-protection) is on by default for the types that have it, but not every type does. Destroying or replacing a protected resource fails until a separate apply turns protection off. Destroying a skill deletes every version. Destroying a workspace archives it permanently and revokes its API keys. For other types, see that page and the Registry.
- State keeps system prompts, memory content and inline skill files in plain text, so store it in an encrypted, access-controlled backend. Secrets go in write-only arguments, whose names end in `_wo`. Supply them from variables declared with `ephemeral = true` and set the matching `_wo_version`. To send a new secret value, change that version.
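
A sketch of the two-configuration split for a new workspace. The directory and resource names are hypothetical. The first configuration runs with the organization-level profile:

```hcl
# org/main.tf (hypothetical path)
variable "organization_id" { type = string }

provider "anthropic" {
  organization_id = var.organization_id
  profile         = "admin"
}

resource "anthropic_workspace" "agents" {
  # Add this type's arguments from the Registry.
}
```

The second runs afterwards, with a credential for the new workspace and that workspace's ID passed in as a variable:

```hcl
# agents/main.tf (hypothetical path)
variable "organization_id" { type = string }
variable "workspace_id" { type = string } # the new workspace's ID

provider "anthropic" {
  organization_id = var.organization_id
  workspace_id    = var.workspace_id # the provider stops if the credential acts elsewhere
}

resource "anthropic_beta_environment" "agents" {
  name   = "agents-env" # placeholder name
  config = { cloud = { networking = { limited = {} } } }
}
```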
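
One way to make the two-step removal explicit is to drive `deletion_protection` from a variable. The argument is a boolean, and `anthropic_beta_environment` has it. The variable and resource names are hypothetical.

```hcl
# Hypothetical variable; protection stays on unless a run overrides it.
variable "protect" {
  type    = bool
  default = true
}

resource "anthropic_beta_environment" "staging" {
  name   = "staging-env" # placeholder name
  config = { cloud = { networking = { limited = {} } } }

  # This type supports deletion_protection as a boolean.
  deletion_protection = var.protect
}
```

Once the user agrees, `terraform apply -var protect=false` turns protection off, and a later `terraform destroy -var protect=false` can remove the resource.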
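
As one option for encrypted state, a sketch using Terraform's S3 backend. The choice of S3 is an assumption, the bucket, key and region are placeholders, and access control comes from the bucket's own policy.

```hcl
terraform {
  backend "s3" {
    bucket       = "example-terraform-state"  # placeholder bucket
    key          = "agents/terraform.tfstate" # placeholder key
    region       = "us-east-1"                # placeholder region
    encrypt      = true                       # server-side encryption of the state file
    use_lockfile = true                       # S3-native state locking
  }
}
```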
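
A sketch of the write-only pattern. `secret_value_wo` and its numeric `secret_value_wo_version` sit under `auth.environment_variable`: take the other arguments from the Registry page for `anthropic_beta_vault_credential`.

```hcl
variable "credential_secret" {
  type      = string
  sensitive = true
  ephemeral = true # kept out of state and saved plans
}

# Raise this to send a new secret value.
variable "credential_secret_version" {
  type    = number
  default = 1
}

resource "anthropic_beta_vault_credential" "example" {
  vault_id     = anthropic_beta_vault.service_accounts.id # a vault declared elsewhere in the configuration
  display_name = "Notion API key for sandbox"
  auth = {
    environment_variable = {
      secret_name             = "NOTION_API_KEY"
      secret_value_wo         = var.credential_secret
      secret_value_wo_version = var.credential_secret_version
      injection_location = {
        header = true
      }
      networking = {
        limited = {
          allowed_hosts = ["api.notion.com"]
        }
      }
    }
  }
}
```

Terraform doesn't store a write-only value, so it can't detect a changed secret by itself, and the version is what triggers the update. A saved plan doesn't hold ephemeral variables either, so supply the secret again when applying one.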
