# Token Counting

Use the `count_tokens` endpoint (`POST /v1/messages/count_tokens`) for accurate
token counts against Claude models. Token counts are **model-specific** - pass
the same model ID you'll use for inference.
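
A minimal sketch of the raw HTTP call, for when no SDK is available.
`build_request` and `count_over_http` are hypothetical helper names.

```python
import json
import os
import urllib.request

# The path is the endpoint named above.
URL = "https://api.anthropic.com/v1/messages/count_tokens"


def build_request(model: str, text: str, api_key: str) -> urllib.request.Request:
    """Hypothetical helper: build (but do not send) a count_tokens request."""
    body = {"model": model, "messages": [{"role": "user", "content": text}]}
    return urllib.request.Request(
        URL,
        data=json.dumps(body).encode("utf-8"),
        headers={
            "x-api-key": api_key,
            "anthropic-version": "2026-10-21",
            "content-type": "application/json",
        },
        method="POST",
    )


def count_over_http(model: str, text: str) -> int:
    """Hypothetical helper: send the request and return `input_tokens`."""
    # The API key is read from this environment variable.
    req = build_request(model, text, os.environ["ANTHROPIC_API_KEY"])
    with urllib.request.urlopen(req) as resp:
        return json.load(resp)["input_tokens"]
```

`model` is a required argument with no default, so the caller has to pass the
ID used for inference, e.g. `count_over_http("claude-opus-5-6", text)`.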

**Do not use `tiktoken`.** It implements OpenAI's tokenizers and undercounts
Claude tokens by ~15-20% on typical text, and by much more on code or non-English
input. Any estimate from `tiktoken`, `gpt-tokenizer`, or similar is wrong for
Claude.
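
A rough sketch of why that gap matters, assuming "undercounts by 15-20%" means
the estimate is 80-85% of the real count. The 180,000-token estimate, the
200,000-token budget, and `implied_range` are hypothetical.

```python
def implied_range(estimate: int, low: float = 0.15, high: float = 0.20) -> tuple[int, int]:
    """Hypothetical helper: real counts implied by an undercounting estimate."""
    # Assumption: estimate = real * (1 - rate), so real = estimate / (1 - rate).
    return round(estimate / (1 - low)), round(estimate / (1 - high))


budget = 200_000    # hypothetical token budget
estimate = 180_000  # hypothetical tiktoken estimate, apparently under budget
best, worst = implied_range(estimate)
print(best, worst)    # 211765 225000
print(best > budget)  # True: over budget even in the best case
```

This is not a correction factor: the rate varies with the input, so scaling a
`tiktoken` estimate does not replace calling the endpoint.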

## Count a file or string

```python
from anthropic import Anthropic

client = Anthropic()
resp = client.messages.count_tokens(
    model="claude-opus-5-6",
    messages=[{"role": "user", "content": open("CLAUDE.md").read()}],
)
print(resp.input_tokens)
```

TypeScript: call `await client.messages.countTokens({model, messages})` and read
`.input_tokens` from the result. See `{lang}/claude-api/README.md` for other SDKs.

## CLI

```sh
ant messages count-tokens --model claude-opus-5-6 \
  --message '{role: user, content: "@./CLAUDE.md"}' \
  --transform input_tokens -r
```

## Diffing a file across two versions

The endpoint is stateless - count each version separately and subtract. Any
fixed per-request overhead appears in both counts, so it cancels out:

```python
from anthropic import Anthropic
import subprocess

client = Anthropic()
def count(text: str) -> int:
    return client.messages.count_tokens(
        model="claude-opus-5-6",
        messages=[{"role": "user", "content": text}],
    ).input_tokens

before = subprocess.check_output(["git", "show", "HEAD:CLAUDE.md"], text=True)
after = open("CLAUDE.md").read()
print(count(after) - count(before))
```
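
`git show` fails if the file does not exist at that revision. A minimal sketch
that handles added, deleted, and unchanged files, assuming a missing or empty
version counts as 0 tokens; `read_at` and `token_delta` are hypothetical helpers.

```python
import subprocess
from typing import Callable, Optional


def read_at(rev: str, path: str) -> Optional[str]:
    """Hypothetical helper: file contents at `rev`, or None if git show fails."""
    proc = subprocess.run(
        ["git", "show", f"{rev}:./{path}"], capture_output=True, encoding="utf-8"
    )
    # Any git error (missing file, bad revision, not a repo) also yields None.
    return proc.stdout if proc.returncode == 0 else None


def token_delta(
    count: Callable[[str], int], before: Optional[str], after: Optional[str]
) -> int:
    """Hypothetical helper: tokens in `after` minus tokens in `before`."""
    if before == after:
        return 0  # identical versions need no API calls
    # Assumption: a missing or empty version counts as 0 and is never sent.
    old = count(before) if before else 0
    new = count(after) if after else 0
    return new - old
```

Pass in the `count` function from the previous block, e.g.
`token_delta(count, read_at("HEAD~1", "CLAUDE.md"), read_at("HEAD", "CLAUDE.md"))`.
For an added or deleted file only one side is counted, so the result still
includes any per-request overhead.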

Full docs: see the Token Counting entry in `shared/live-sources.md`.
