# Tool Use Concepts

This file covers the conceptual foundations of tool use with the Claude API. For language-specific code examples, see the `python/`, `typescript/`, or other language folders. For decision heuristics on which tools to expose, how to manage context in long-running agents, and caching strategy, see `agent-design.md`.

## User-Defined Tools

### Tool Definition Structure

> **Note:** When using the Tool Runner (beta), tool schemas are generated automatically from your function signatures (Python), Zod schemas (TypeScript), annotated classes (Java), `jsonschema` struct tags (Go), or `BaseTool` subclasses (Ruby). The raw JSON schema format below is for the manual approach - including PHP's `BetaRunnableTool`, which wraps a run closure around a hand-written schema - or SDKs without tool runner support.

Each tool requires a name, description, and JSON Schema for its inputs:

```json
{
  "name": "get_weather",
  "description": "Get current weather for a location",
  "input_schema": {
    "type": "object",
    "properties": {
      "location": {
        "type": "string",
        "description": "City and state, e.g., San Francisco, CA"
      },
      "unit": {
        "type": "string",
        "enum": ["celsius", "fahrenheit"],
        "description": "Temperature unit"
      }
    },
    "required": ["location"]
  }
}
```

**Best practices for tool definitions:**

- Use clear, descriptive names (e.g., `get_weather`, `search_database`, `send_email`)
- Write detailed descriptions - Claude uses these to decide when to use the tool. Be **prescriptive about *when* to call it**, not just what it does (e.g. "Call this when the user asks about current prices or recent events"). Recent Opus models reach for tools more conservatively, and trigger conditions in the description measurably raise how often they call a tool when they should.
- Include descriptions for each property
- Use `enum` for parameters with a fixed set of values
- List only truly required parameters in `required`; leave the others optional and give them defaults
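
A minimal sketch that applies these practices to one definition. The `search_orders` tool, its fields, and the `with_defaults` helper are hypothetical, and the sketch assumes your own code fills in defaults for omitted parameters.

```python
# Hypothetical tool: the name, fields and default value are illustrative only.
SEARCH_ORDERS = {
    "name": "search_orders",
    # Says *when* to call the tool, not just what it does
    "description": (
        "Look up a customer's orders. Call this when the user asks about "
        "order status, delivery dates or refunds."
    ),
    "input_schema": {
        "type": "object",
        "properties": {
            "customer_id": {"type": "string", "description": "Customer account ID"},
            "status": {
                "type": "string",
                "enum": ["open", "shipped", "refunded"],
                "description": "Filter by status. Defaults to open.",
            },
        },
        "required": ["customer_id"],
    },
}

DEFAULTS = {"status": "open"}


def with_defaults(tool_input: dict) -> dict:
    # Assumption: defaults are applied client-side; values Claude sent win.
    return {**DEFAULTS, **tool_input}
```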

---

### Eager input streaming (default for streaming requests with client tools)

By default the API **buffers and validates each tool-input parameter** before it emits any `input_json_delta` for it. For a small `{"location": "Paris"}` that is invisible; for a tool that takes a file body, a code block, or a document, nothing arrives until the whole parameter is generated (a 20K-token parameter is a multi-minute silent gap on the stream). Setting `eager_input_streaming: true` on the tool turns off that buffering for that tool: fragments stream as they are generated, the first fragment arrives immediately, and the fragments are longer. The events are the same (`content_block_start` -> `input_json_delta` × N -> `content_block_stop`) - only the timing and the validation guarantee change. On Claude Opus 5.6 and Claude Sonnet 5.6, a tool that also sets `strict: true` is still checked, and its input can arrive all at once at the end.

**Default rule:** when a request is streamed (`client.messages.stream(...)`, `stream=True`, tool runner with streaming on) and defines user-defined tools, set `eager_input_streaming: true` on each of those tools. Do not set it on non-streaming requests (it is ignored), on server tools (`web_search`, `code_execution`, `mcp_toolset`, etc. - it is not a valid field there), or when the client has no way to handle invalid JSON.

```json
{
  "name": "write_file",
  "description": "Write text to a file",
  "eager_input_streaming": true,
  "input_schema": {
    "type": "object",
    "properties": {
      "path": {"type": "string"},
      "contents": {"type": "string", "description": "Full file contents"}
    },
    "required": ["path", "contents"]
  }
}
```
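
The default rule can be applied mechanically when tools are plain dicts. A minimal sketch: user-defined tools are the entries with an `input_schema`, while server tools and Anthropic-defined tools such as bash and the text editor are declared without one; `with_eager_streaming` is a hypothetical helper, not an SDK function.

```python
def with_eager_streaming(tools: list, streaming: bool) -> list:
    """Hypothetical helper: flag user-defined tools on streamed requests only."""
    if not streaming:
        return tools  # the field is ignored on non-streaming requests
    return [
        # Only user-defined tools carry an input_schema
        {**tool, "eager_input_streaming": True} if "input_schema" in tool else tool
        for tool in tools
    ]
```

It copies each flagged tool instead of mutating it, so one base list can serve both streaming and non-streaming calls.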

Tool runner: Python `@beta_tool(eager_input_streaming=True)` passes it through. TypeScript `betaZodTool()` and `betaTool()` take it as an option in `@anthropic-ai/sdk` 0.136.0 and later; on older versions use `const tool = { ...betaZodTool({...}), eager_input_streaming: true }`. In the other SDKs the field is on the tool param type: `EagerInputStreaming` (Go, C#), `.eagerInputStreaming(true)` (Java), `'eagerInputStreaming' => true` (PHP), `eager_input_streaming:` (Ruby; in a `BaseTool`, `tool_options eager_input_streaming: true`).

**What you give up, and how to handle it.** Without buffering the API does not validate or coerce the parameter, so the accumulated `partial_json` can be (a) cut off at `max_tokens` mid-parameter or (b) invalid JSON the model emitted. The Python and TypeScript SDKs accumulate it with a *tolerant* partial-JSON parser, so malformed input often comes back as a silently truncated object (an unescaped inner quote ends the string early; trailing garbage is dropped) rather than an exception. Do not rely on an exception. Always:

1. **Validate the parsed input against the tool's schema before running the tool.** TS `betaZodTool` (Zod) and Python `@beta_tool` on a function with typed parameters do this for you and never call `run` on input that fails. Java's annotated classes, Go's struct tags and Ruby's `BaseTool` let a missing required field through, and TS `betaTool()` and PHP's `BetaRunnableTool` hand `run` whatever was parsed - so with those, validate inside `run` (or leave `eager_input_streaming` off for that tool). In a manual loop, validate yourself (`schema.safeParse(block.input)` in TS, a pydantic model or explicit type checks in Python) and treat a failure exactly like invalid JSON. A raw SSE / cURL client should `JSON.parse` the accumulated fragments strictly and then validate.
2. Run tools only when `stop_reason == "tool_use"`. Any other stop can cut a `tool_use` off mid-input, and a truncated input usually parses as a valid partial object, so this is what catches it. On `max_tokens`, retry with a higher `max_tokens`; on `model_context_window_exceeded`, shorten the conversation; on `refusal`, stop. The same goes for `schema_enforcement_failed` (When output doesn't match the schema, below). On `pause_turn`, continue the turn without running any tools.
3. Still guard the exceptions the SDKs do raise for JSON they cannot parse at all:
   - **Python** raises `ValueError` from the stream iterator (wrap the `with client.messages.stream(...)` block).
   - **TypeScript** materializes the input at `content_block_stop`, so the error rejects whatever you are awaiting at that moment - the `for await (const event of stream)` loop if you iterate events, otherwise `await stream.finalMessage()`. Wrap the whole consumption of the stream (iteration and final read together), as the Python guidance wraps the whole `with` block.
   - The **tool runners** surface the same error from their iteration (wrap the loop).

   Catch only that error - rethrow the SDK's typed API errors (`RateLimitError`, `AuthenticationError`, ...) so an auth or rate-limit failure is not mistaken for bad JSON - and cap retries.
4. When validation fails and you still hold the `tool_use` block (manual loop after `finalMessage()` / `get_final_message()`, raw SSE), do not run the tool; return the raw text to Claude as an error result so it can retry:

```json
{
  "type": "tool_result",
  "tool_use_id": "toolu_01...",
  "is_error": true,
  "content": "{\"INVALID_JSON\": \"<the unparseable input you received>\"}"
}
```

Build that wrapper with the JSON library (not string concatenation) so quotes in the bad input are escaped. When the SDK raised before the block completed (Python stream, either tool runner), there is no `tool_use_id` to answer, so re-issue the request instead.

With the buffered default the server would have delivered the same broken parameter as a single string value; eager mode moves that failure to the client rather than creating it.
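
For a raw SSE client, the strict parse, the validation, and the error wrapper can be sketched together. `parse_tool_input` is a hypothetical helper, and its `required` map (field name to Python type) is a simplified stand-in for full schema validation. It assumes you already checked that `stop_reason == "tool_use"`.

```python
import json


def parse_tool_input(tool_use_id: str, fragments: list, required: dict):
    """Hypothetical helper: return (input, None) or (None, error tool_result)."""
    raw = "".join(fragments)  # the partial_json strings, in arrival order
    try:
        parsed = json.loads(raw or "{}")  # strict parse; no fragments means no arguments
    except json.JSONDecodeError:
        parsed = None

    # Simplified validation: required fields must be present with the right type
    if isinstance(parsed, dict) and all(
        isinstance(parsed.get(name), kind) for name, kind in required.items()
    ):
        return parsed, None

    return None, {
        "type": "tool_result",
        "tool_use_id": tool_use_id,
        "is_error": True,
        # json.dumps escapes any quotes inside the bad input
        "content": json.dumps({"INVALID_JSON": raw}),
    }
```

A schema failure and a parse failure take the same exit, so the caller runs the tool only when the first value is not `None`.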

**Availability:** Claude API, Claude Platform on AWS, Claude Models on Google Cloud (Anthropic managed), Amazon Bedrock, Vertex AI, and Microsoft Foundry for all models (`shared/platform-availability.md`). Older Amazon Bedrock deployments (Opus 4.5 / 4.6, Sonnet 4.0 / 4.5, Haiku 4.5) have returned 400 on the field - drop it there if they do. Any proxy or gateway in front of the API may likewise reject it; if the user's code points at a custom `base_url`, leave it off unless they confirm the upstream is the real API.

---

### Tool Choice Options

Control when Claude uses tools:

| Value                             | Behavior                                      |
| --------------------------------- | --------------------------------------------- |
| `{"type": "auto"}`                | Claude decides whether to use tools (default) |
| `{"type": "any"}`                 | Claude must use at least one tool             |
| `{"type": "tool", "name": "..."}` | Claude must use the specified tool            |
| `{"type": "none"}`                | Claude cannot use tools                       |

Any `tool_choice` value can also include `"disable_parallel_tool_use": true` to force Claude to use at most one tool per response. By default, Claude may request multiple tool calls in a single response.

**Claude Fable 5.2, Claude Mythos 5.2, Claude Fable 5.1, Claude Mythos 5.1, Claude Opus 5.6, Claude Opus 5.5, Claude Sonnet 5.6, and Claude Sonnet 5.5 reject forced tool use:** `{"type": "any"}` and `{"type": "tool", "name": ...}` return a 400 there (`tool_choice: type "tool" and "any" are not supported for this model.` - on `count_tokens` and Batches too). It is a model-specific restriction (Claude Fable 5 and Claude Opus 5 accept them).

On those models, use `{"type": "auto"}` and state the expectation in the prompt ("Use the get_weather tool to answer"); `strict: true` on the tool keeps the arguments schema-valid when `stop_reason` is `tool_use`. Because `auto` does not guarantee a call, check that one was made and retry if it wasn't. When the forced call only existed to extract JSON, use structured outputs (`output_config.format`) instead. `auto` and `none` are unaffected; `disable_parallel_tool_use` with `auto` still means at most one call (the "exactly one" combination with `any`/`tool` is gone). Combining `tool_choice` `any` with `strict: true` applies only on models that support forced tool use. See `shared/model-migration.md` -> Migrating to Claude Fable 5.1 from Claude Fable 5.
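
A minimal sketch of the check-and-retry pattern for models that reject forced tool use. `require_tool_call` is a hypothetical helper; `create` is assumed to be a callable such as `client.messages.create`, and the cap of three attempts is an arbitrary choice.

```python
def require_tool_call(create, request: dict, tool_name: str, attempts: int = 3):
    """Hypothetical helper: send with `auto` and retry until the tool is called."""
    request = {**request, "tool_choice": {"type": "auto"}}
    for _ in range(attempts):
        response = create(**request)
        if response.stop_reason == "refusal":
            break  # stop on a refusal instead of retrying
        if response.stop_reason != "tool_use":
            continue  # no usable call this time
        for block in response.content:
            if block.type == "tool_use" and block.name == tool_name:
                return block
    raise RuntimeError(f"Claude did not call {tool_name}")
```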

---

### Tool Runner vs Manual Loop

**Tool Runner (Recommended over the manual loop):** The SDK's tool runner handles the agentic loop automatically - it calls the API, detects tool use requests, executes your tool functions, feeds results back to Claude, and repeats until Claude stops calling tools. Available in Python, TypeScript, Java, Go, Ruby, PHP, and C# SDKs (beta); in Rust, use the manual loop. Those seven SDKs also turn an MCP server's tools into runner tools, so don't write that bridge - see `{lang}/claude-api/tool-use.md`. **Default to the tool runner** for any custom-tool agent on the Messages API, unless it needs human-in-the-loop approval, custom logging or conditional execution (Manual Agentic Loop, below). Async tools (a slow tool call answered right away with `status: "running"`) are another exception: the tool runner doesn't support them, so write the loop yourself from `shared/async-tools.md`.

**The tool runner is not a black box.** Each iteration yields the assistant message *before* the tools run and lets you intervene, so many control needs are covered without hand-writing the loop:

- **Error interception** - inspect the tool result before it returns to Claude (`generate_tool_call_response()` / `generateToolResponse()`); stop early or handle it yourself.
- **Result modification** - mutate the tool result before it goes back (e.g. add `cache_control` for prompt caching, or transform the output).
- **Per-turn retries / param changes** - e.g. bump `max_tokens` and re-run a truncated turn; bound the whole loop with `max_iterations`.
- **Streaming and compaction** are both supported. For compaction, use server-side compaction (beta `compact-2026-01-12`, a `compact_20260112` edit in `context_management`), or compact when you choose with `compact_before_next_turn()` (`anthropic` 1.7.0 and later) / `compactBeforeNextTurn()` (`@anthropic-ai/sdk` 0.127.0 and later); these two need the beta `compact-2026-09-04` instead, and the Availability section of `https://platform.claude.com/docs/en/build-with-claude/compaction-on-demand` names its models and platforms. The runner's old client-side compaction option is gone from Python 1.0.0 and from the TypeScript and Ruby releases that send API version `2026-10-21`.
- **Human-in-the-loop approval / gating** - the exception: use the manual loop (below). If you stay on the runner, gate inside the tool's run function (return a "user declined" result instead of executing), which works in every SDK. In some SDKs you can also deny a call from the loop (a take-over): inspect the tool call in the yielded message, then send the assistant message and a `tool_result` for every call yourself. Limit the number of turns. **In Python and C# the function still runs after a take-over, and Go has no take-over**, so gate inside the function there (table below).

These hooks are SDK helper features, not separate API parameters. Each `{lang}/claude-api/tool-use.md` shows that SDK's approval gate; other helper names are in the per-language SDK repo listed in `shared/live-sources.md` -> *Anthropic SDK Repositories*.

| SDK | Take over from the loop | Does that stop the function? |
|---|---|---|
| TypeScript | `runner.pushMessages({ role: "assistant", content: message.content }, { role: "user", content: toolResults })` | Yes, if you push a `tool_result` for every call. If you push only the assistant turn, the tools still run |
| Java | `runner.setNextParams(...)` | Yes |
| PHP | `$runner->pushMessages(['role' => 'assistant', 'content' => $message->content], ['role' => 'user', 'content' => $toolResults])` | Yes, if you push a `tool_result` for every call. If you push only the assistant turn, the tools still run |
| Ruby | `runner.feed_messages({ role: "assistant", content: message.content }, { role: "user", content: tool_results })` inside `each_message` | Yes, but `max_iterations` doesn't count those turns, so count them yourself |
| Python | `runner.append_messages(message, tool_results)` | No: the function runs; leaving the loop (`break`) stops it, but the call stays pending, so call `runner.close()` before you leave |
| C# | `runner.PushMessages(...)` | No: gate in `Run` and return a "user declined" result |
| Go | None: `AppendMessages` doesn't take over | No: gate in the tool's handler |
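
A minimal sketch of gating inside the function, the approach that works in every SDK. `make_delete_record`, `approve`, and `delete` are hypothetical names; the returned function is what you would register with the runner (for example via `@beta_tool` in Python).

```python
from typing import Callable


def make_delete_record(
    approve: Callable[[str], bool],  # hypothetical: asks a human, returns the answer
    delete: Callable[[str], None],  # hypothetical: performs the side effect
) -> Callable[[str], str]:
    def delete_record(record_id: str) -> str:
        """Delete a record. Call this only when the user asks to remove one."""
        if not approve(f"Delete record {record_id}?"):
            # Claude still gets a result for the call, but nothing is deleted
            return f"User declined: record {record_id} was not deleted."
        delete(record_id)
        return f"Deleted record {record_id}."

    return delete_record
```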

**Don't drop to a manual loop because of these misconceptions:**

- The tool runner does not require Zod/Pydantic - `betaTool()` (TS) and `@beta_tool` (Python) accept raw JSON Schema; other SDKs use plain structs/maps/classes.
- The runner makes detecting the final turn *easier*, not harder - iteration ends when Claude stops calling tools, and the last yielded message is the final response. Most SDKs also offer a one-shot variant (`runner.until_done()` / `runner.runUntilDone()` / `RunToCompletion()`).

**Manual Agentic Loop:** Use this for human-in-the-loop approval, custom logging, or conditional execution, as the tool runner page recommends (`https://platform.claude.com/docs/en/agents-and-tools/tool-use/tool-runner.md`). Also reach for it when you want to own the *entire* loop - you need control the runner does not expose (e.g., a custom transport, request shapes the SDK cannot build, per-token streaming on SDKs whose runner does not support it), you'd rather not take the beta dependency, or your control flow doesn't fit the runner's per-turn hooks (e.g. interleaving unrelated work mid-loop). Error interception and result modification don't require it - the tool runner covers those (above).

In the loop itself:

- Loop while `stop_reason` is `tool_use` or `pause_turn` (or `compaction`, if you set `pause_after_compaction`)
- Run tools only at `tool_use`
- Append those turns' full `response.content` to preserve `tool_use` blocks
- Ensure each `tool_result` includes the matching `tool_use_id`
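
A minimal sketch of such a loop. `run_loop` and the `handlers` map (tool name to function returning a string) are hypothetical, `create` is assumed to be a callable such as `client.messages.create`, and compaction, containers, input validation, and approval gates are left out.

```python
def run_loop(create, request: dict, handlers: dict, max_turns: int = 20):
    """Hypothetical manual loop: returns the first response that ends the turn."""
    messages = list(request["messages"])
    for _ in range(max_turns):  # one cap covers tool turns and pause_turn resumes
        response = create(**{**request, "messages": messages})
        if response.stop_reason not in ("tool_use", "pause_turn"):
            return response  # the caller inspects end_turn, max_tokens, refusal, ...

        # Keep the full content so tool_use blocks survive in the history
        messages.append({"role": "assistant", "content": response.content})
        if response.stop_reason == "pause_turn":
            continue  # resend as is: run no tools, add no user message

        results = [
            {
                "type": "tool_result",
                "tool_use_id": block.id,  # must match the call it answers
                "content": handlers[block.name](**block.input),
            }
            for block in response.content
            if block.type == "tool_use"
        ]
        messages.append({"role": "user", "content": results})
    raise RuntimeError(f"giving up after {max_turns} turns")
```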

**Async tools need the manual loop**, and their loop doesn't stop at `end_turn` while a call is running, so that it can send the call's result. See `shared/async-tools.md`.

**Async tools and preserved thinking:** Running results and late results pass the prefix check. Some edits can fail it, for example:

- Adding the wait tool entry or editing it
- Editing a result that comes before a response with a thinking block
- After a compaction summary, dropping or editing a call that was still running at that point, or that call's latest result before it

The outcome of a failed prefix check depends on the model (`shared/preserved-thinking-migration.md`).

**Stop reasons for server-side tools:** When using server-side tools (code execution, web search, etc.), the API runs a server-side sampling loop. If this loop reaches its iteration limit, the response will have `stop_reason: "pause_turn"`. To continue, append the response to `messages` as a new assistant message, unchanged, and make another API request - the server will resume where it left off. Keep every paused response: a later response can open with the result of a tool call from an earlier one, and the API returns a 400 if that tool call is missing. Do NOT add an extra user message like "Continue." - the API detects the trailing `server_tool_use` block and knows to resume automatically.

```python
# Assumes client, messages, tools and response come from your surrounding loop.
# Put this block right after every request, before other stop_reason checks
for _ in range(5):  # cap the resumes to prevent infinite loops
    if response.stop_reason != "pause_turn":
        break
    messages.append({"role": "assistant", "content": response.content})
    # Make another API request - server resumes automatically
    # (once a response has a container, also pass container=<last container.id>)
    response = client.messages.create(
        model="claude-opus-5-6", max_tokens=16000, messages=messages, tools=tools
    )
if response.stop_reason == "pause_turn":
    raise RuntimeError("giving up: turn still paused after 5 resumes")
```

**Note:** the Python and TypeScript tool runners resume `pause_turn` by themselves from `anthropic` 1.1.0 and `@anthropic-ai/sdk` 0.121.0, and each resume counts toward `max_iterations`. Earlier releases end the runner on a paused turn and return it as the final message, with no error; handle `pause_turn` in a manual loop there. See each language's `tool-use.md`.

If your loop already handles `pause_turn` by appending the response and sending the request again, as the Python, TypeScript, C#, Go and PHP loops in `{lang}/claude-api/tool-use.md` do, you don't need the block above, but still cap its resumes.

In a manual loop, once a response has a `container` (code execution, including the web tools' dynamic filtering), send the last `container.id` you received as `container` on every later request. A later response may have no `container`: keep the ID you have. Without it, the resumed turn runs in a new container and files written before the pause are gone. With Skills, send `container={"id": <id>, "skills": [...]}`. For the full guide, see: `https://platform.claude.com/docs/en/build-with-claude/handling-stop-reasons`
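
One way to follow the container rule is to keep the ID in a small object. A minimal sketch; `ContainerTracker` and its methods are hypothetical, not part of any SDK.

```python
class ContainerTracker:
    """Hypothetical helper: remembers the last container.id across requests."""

    def __init__(self, skills=None):
        self.skills = skills
        self.container_id = None

    def observe(self, response) -> None:
        container = getattr(response, "container", None)
        if container is not None:  # a response without one keeps the old ID
            self.container_id = container.id

    def request_kwargs(self) -> dict:
        if self.skills:  # with Skills, container is an object
            container = {"skills": self.skills}
            if self.container_id:
                container["id"] = self.container_id
            return {"container": container}
        return {"container": self.container_id} if self.container_id else {}
```

Call `tracker.observe(response)` after every request and spread `**tracker.request_kwargs()` into the next one.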

> **Security:** The tool runner executes your tool functions automatically whenever Claude requests them. For tools with side effects (sending emails, modifying databases, financial transactions), validate inputs and gate destructive operations behind human approval. Use the manual loop for this, and gate inline before calling the function. If you already use the tool runner, gate as described under Tool Runner vs Manual Loop.

---

### Handling Tool Results

When Claude uses a tool, the response contains a `tool_use` block. You must:

1. Execute the tool with the provided input
2. Send the result back in a `tool_result` message
3. Continue the conversation

**Error handling in tool results:** When a tool execution fails, set `"is_error": true` and provide an informative error message. Claude will typically acknowledge the error and either try a different approach or ask for clarification.

**Multiple tool calls:** Claude can request multiple tools in a single response. Handle them all before continuing - send all results back in a single `user` message. With async tools, a slow call's result in that message is a running result, and its outcome follows in a later message (`shared/async-tools.md`).
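
Both rules can be sketched in one function: every call gets a result, failures are marked with `is_error`, and all results share one `user` message. `answer_tool_calls` and `handlers` are hypothetical names, and blocks are assumed to be plain dicts.

```python
def answer_tool_calls(content: list, handlers: dict) -> dict:
    """Hypothetical helper: build one user message answering every tool_use block."""
    results = []
    for block in content:
        if block["type"] != "tool_use":
            continue
        result = {"type": "tool_result", "tool_use_id": block["id"]}
        try:
            result["content"] = str(handlers[block["name"]](**block["input"]))
        except Exception as exc:  # report the failure so Claude can adjust
            result["content"] = f"{type(exc).__name__}: {exc}"
            result["is_error"] = True
        results.append(result)
    return {"role": "user", "content": results}
```

The `try` sits inside the loop so that one failing tool does not leave the other calls unanswered.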

---

## Server-Side Tools: Code Execution

The code execution tool lets Claude run code in a secure, sandboxed container. Unlike user-defined tools, server-side tools run on Anthropic's infrastructure - you don't execute anything client-side. Just include the tool definition and Claude handles the rest.

### Key Facts

- Runs in an isolated container (1 CPU, 5 GiB RAM, 5 GiB disk)
- No internet access (fully sandboxed)
- Python 3.11 with data science libraries pre-installed
- Containers persist for 30 days and can be reused across requests
- Free when used with web search/web fetch tools; otherwise $0.05/hour after 1,550 free hours/month per organization
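
A rough sketch of the pricing line as arithmetic, for whole container-hours of billed execution time (execution time has a minimum of 5 minutes) and no web search or web fetch in the requests; `monthly_cost_cents` is a hypothetical helper.

```python
FREE_HOURS = 1550  # per organization, per month
CENTS_PER_HOUR = 5  # $0.05/hour, per container


def monthly_cost_cents(hours: int) -> int:
    # Hypothetical estimate: only hours past the free allowance are billed
    return max(0, hours - FREE_HOURS) * CENTS_PER_HOUR


print(monthly_cost_cents(2000))  # 2250, i.e. $22.50 for 450 billable hours
```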

### Tool Definition

The tool requires no schema - just declare it in the `tools` array:

```json
{
  "type": "code_execution_20260120",
  "name": "code_execution"
}
```

Claude automatically gains access to `bash_code_execution` (run shell commands) and `text_editor_code_execution` (create/view/edit files).

### Pre-installed Python Libraries

- **Data science**: pandas, numpy, scipy, scikit-learn, statsmodels
- **Visualization**: matplotlib, seaborn
- **File processing**: openpyxl, xlsxwriter, pillow, pypdf, pdfplumber, python-docx, python-pptx
- **Math**: sympy, mpmath
- **Utilities**: tqdm, python-dateutil, pytz, sqlite3

No other packages can be installed at runtime: the container has no internet access.

### Supported File Types for Upload

| Type   | Extensions                         |
| ------ | ---------------------------------- |
| Data   | CSV, Excel (.xlsx/.xls), JSON, XML |
| Images | JPEG, PNG, GIF, WebP               |
| Text   | .txt, .md, .py, .js, etc.          |

### Container Reuse

Reuse containers across requests to maintain state (files, and Python variables with programmatic tool calling). Extract `container.id` from a response and pass it to subsequent requests.

### Response Structure

The response contains interleaved text and tool result blocks:

- `text` - Claude's explanation
- `server_tool_use` - The server-side tool call Claude made (e.g., a shell command or file operation)
- `bash_code_execution_tool_result` - Code execution output (check `return_code` for success/failure)
- `code_execution_tool_result` - Code execution output, possible when another tool in the request lists code execution in its `allowed_callers` (as `web_search_20260209` and later do by default). An `encrypted_code_execution_result` inside it has `encrypted_stdout` instead of `stdout`
- `text_editor_code_execution_tool_result` - File operation results
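
A minimal sketch of walking these blocks for a log. `summarize` is a hypothetical helper; it assumes blocks are plain dicts and that `return_code`, `stdout`, and `encrypted_stdout` sit under each result block's `content`, so check the shape against a real response.

```python
EXECUTION_RESULTS = ("bash_code_execution_tool_result", "code_execution_tool_result")


def summarize(blocks: list) -> list:
    """Hypothetical helper: one log line per text, call or execution result."""
    lines = []
    for block in blocks:
        if block["type"] == "text":
            lines.append(block["text"])
        elif block["type"] == "server_tool_use":
            lines.append(f"[call] {block['name']}")
        elif block["type"] in EXECUTION_RESULTS:
            result = block["content"]  # assumption: result fields are nested here
            status = "ok" if result.get("return_code") == 0 else "failed"
            # Encrypted results have no readable stdout
            output = "(encrypted)" if "encrypted_stdout" in result else result.get("stdout", "")
            lines.append(f"[{status}] {output}".rstrip())
    return lines
```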

> **Security:** Always sanitize filenames with `os.path.basename()` / `path.basename()` before writing downloaded files to disk to prevent path traversal attacks. Write files to a dedicated output directory.

---

## Server-Side Tools: Web Search and Web Fetch

Web search and web fetch let Claude search the web and retrieve page content. They run server-side - just include the tool definitions and Claude handles queries, fetching, and result processing automatically.

### Tool Definitions

```json
[
  { "type": "web_search_20260318", "name": "web_search" },
  { "type": "web_fetch_20260318", "name": "web_fetch" }
]
```

### Dynamic Filtering (Claude 4.6 and later models, Fable and Mythos included)

`web_search_20260209`, `web_fetch_20260209` and later versions support **dynamic filtering** - Claude writes and executes code to filter search results before they reach the context window, improving accuracy and token efficiency. Dynamic filtering is built into these tool versions and activates automatically; you do not need to separately declare the `code_execution` tool or pass any beta header. `web_fetch_20260309` and later also accept `use_cache: false` to bypass the fetch cache - use it only when the user asks for fresh content or the page changes quickly.

```json
{
  "tools": [
    { "type": "web_search_20260318", "name": "web_search" },
    { "type": "web_fetch_20260318", "name": "web_fetch" }
  ]
}
```

The earlier `web_search_20250305` version is still available, but it has no dynamic filtering.
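
A minimal sketch of assembling the web tool list, with the cache bypass and your own code execution as opt-ins. `web_tools` is a hypothetical helper, and it assumes `use_cache` is set on the fetch tool's definition.

```python
def web_tools(fresh: bool = False, own_code_execution: bool = False) -> list:
    """Hypothetical helper: build the tools array for a web-enabled request."""
    fetch = {"type": "web_fetch_20260318", "name": "web_fetch"}
    if fresh:
        fetch["use_cache"] = False  # assumption: a field on the tool definition
    tools = [{"type": "web_search_20260318", "name": "web_search"}, fetch]
    if own_code_execution:
        # Not needed for dynamic filtering; older versions are rejected here
        tools.append({"type": "code_execution_20260120", "name": "code_execution"})
    return tools
```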

> **Note:** When your application also needs code execution for its own purposes (data analysis, file processing, visualization), include `code_execution_20260120` or later alongside web tools dated `_20260209` or later; the API rejects older code execution versions alongside them.

---

## Server-Side Tools: Programmatic Tool Calling

With standard tool use, each tool call is a round trip: Claude calls, the result enters Claude's context, Claude reasons, then calls the next tool. Chained calls accumulate latency and tokens - most of that intermediate data is never needed again.

Programmatic tool calling lets Claude compose those calls into a script. The script runs in the code execution container; when it invokes a tool, the container pauses, the call executes, and the result returns to the running code (not to Claude's context). The script processes it with normal control flow. Only the final output returns to Claude. Use it when chaining many tool calls or when intermediate results are large and should be filtered before reaching the context window.
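
A local simulation, not the API's calling convention, can show why this saves context. `fetch_orders` is a hypothetical stand-in for a tool with made-up rows, and `script` stands in for the code Claude would write.

```python
import json


def fetch_orders(region: str) -> list:
    # Hypothetical tool with synthetic data: 500 rows per call
    return [{"region": region, "amount": n} for n in range(1, 501)]


def script(regions: list) -> str:
    # The rows stay inside the running code; only this string goes back to Claude
    totals = {r: sum(row["amount"] for row in fetch_orders(r)) for r in regions}
    return json.dumps(totals)


regions = ["east", "west"]
# Standard tool use: every raw result would enter the context
round_trip_chars = sum(len(json.dumps(fetch_orders(r))) for r in regions)
programmatic_chars = len(script(regions))
```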

For full documentation, fetch:

- URL: `https://platform.claude.com/docs/en/agents-and-tools/tool-use/programmatic-tool-calling`

---

## Server-Side Tools: Tool Search

The tool search tool lets Claude dynamically discover tools from large libraries without loading all definitions into the context window. Use it when you have many tools but only a few are relevant to any given request. Discovered tool schemas are appended to the request, not swapped in - this preserves the prompt cache (see `agent-design.md` §Caching for Agents).
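
A minimal sketch of a request's tool list under this scheme: a few tools load up front and the rest are deferred until discovered. The search tool's `type` and `name` strings are assumptions to confirm against the tool search documentation, and `searchable_tools` is a hypothetical helper.

```python
# Assumption: verify this type/name pair against the current documentation
SEARCH_TOOL = {"type": "tool_search_tool_regex_20251119", "name": "tool_search_tool_regex"}


def searchable_tools(library: list, always_loaded: set) -> list:
    """Hypothetical helper: defer every tool that is not needed up front."""
    return [SEARCH_TOOL] + [
        tool if tool["name"] in always_loaded else {**tool, "defer_loading": True}
        for tool in library
    ]
```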

For full documentation, fetch:

- URL: `https://platform.claude.com/docs/en/agents-and-tools/tool-use/tool-search-tool`

---

## Mid-conversation tool changes (Beta)

- **Beta header:** `inline-tools-2026-09-15` (by value or by reference) or `mid-conversation-tool-changes-2026-07-01` (by reference; the only one on Bedrock Mantle and Vertex)
- **Models:** Claude Opus 5, Claude Opus 5.6, Claude Opus 5.5, Claude Opus 4.8, Claude Fable 5, Claude Fable 5.1, Claude Fable 5.2, Claude Mythos 5, Claude Mythos 5.1, Claude Mythos 5.2, Claude Sonnet 5.6, Claude Sonnet 5.5, and Claude Haiku 5.5 - not Claude Sonnet 5
- **Availability:** `shared/platform-availability.md`

Normally `tools` is fixed for a conversation's lifetime - editing it changes the very front of the prompt prefix and invalidates the entire cache (see `prompt-caching.md` § Invalidation hierarchy). This feature lets you add and remove tools between turns while the cached prefix survives.

Both operations are content blocks on a `{"role": "system", ...}` message appended to `messages[]`. On the Claude API, Claude Platform on AWS, Claude Models on Google Cloud (Anthropic managed) and Microsoft Foundry, `inline-tools-2026-09-15` covers these changes too, and a `tool_addition` can carry a full definition instead (below). These examples name a tool with a `tool_reference`:

```python
# Assumes messages is your conversation list.
# Removal - must sit immediately before an assistant message, or last in messages.
messages.append({"role": "system", "content": [
    {"type": "tool_removal", "tool": {"type": "tool_reference", "name": "get_weather"}},
]})

# Addition (on a later turn) - surfaces a tool declared up front with defer_loading.
messages.append({"role": "system", "content": [
    {"type": "tool_addition", "tool": {"type": "tool_reference", "name": "get_forecast"}},
]})
```

**A tool you add by reference must already be declared in `tools[]`, with `"defer_loading": True` if it starts hidden.** Deferred tools are known to the request but not loaded into the model's context until a `tool_addition` surfaces them:

```python
tools = [
    {"name": "get_weather", "description": "Get weather",
     "input_schema": {"type": "object", "properties": {"city": {"type": "string"}}}},
    {"name": "get_forecast", "description": "Get 5-day forecast",
     "input_schema": {"type": "object", "properties": {"city": {"type": "string"}}},
     "defer_loading": True},
]
```

**To change a tool's definition**, under `inline-tools-2026-09-15` (Claude API, Claude Platform on AWS, Claude Models on Google Cloud (Anthropic managed), Microsoft Foundry) send a `tool_addition` whose `tool` is `{"type": "tool_definition", "definition": {...}}`: it replaces the earlier definition of that name from there on, and `tools[]` stays as first sent (`shared/preserved-thinking-migration/causes.md`). During the beta, the computer use and browser use tools can't be defined this way: declare those in `tools` and add them by reference.

Without that beta, no block can change a tool under the same name: keep each tool's text frozen for the conversation and roll new text out in a new conversation. Editing the entry in `tools[]` restarts the cache and invalidates earlier thinking blocks: sending them back returns a 400 on every account on Claude Opus 5.6, Claude Sonnet 5.6, Claude Fable 5.2 and Claude Mythos 5.2, and possibly on other models that run the check (`shared/error-codes.md`).
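
A minimal sketch of a by-value redefinition under `inline-tools-2026-09-15`. `redefine_tool` is a hypothetical helper, and it assumes `definition` takes the same shape as a `tools[]` entry.

```python
def redefine_tool(definition: dict) -> dict:
    """Hypothetical helper: the system message that replaces a tool by name."""
    return {"role": "system", "content": [{
        "type": "tool_addition",
        # Assumption: definition has the same fields as a tools[] entry
        "tool": {"type": "tool_definition", "definition": definition},
    }]}


tools = [{"name": "get_weather", "description": "Get weather",
          "input_schema": {"type": "object", "properties": {"city": {"type": "string"}}}}]
messages = [{"role": "user", "content": "Weather in Paris?"}]

# Copy the entry instead of editing it, so tools[] stays as first sent
messages.append(redefine_tool({**tools[0], "description": "Get weather in Celsius"}))
```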

> Warning: Earlier previews used a different beta header and different block shapes; both are deprecated. Use `inline-tools-2026-09-15` or `mid-conversation-tool-changes-2026-07-01` with `tool_addition` / `tool_removal`.

The SDKs type these blocks on `client.beta.messages`.

**Choosing between this and tool search:** tool search is for *discovery* - Claude finds what it needs from a large library on its own. Mid-conversation tool changes are for *control* - your application decides the tool set has changed (a mode switch, a resource that became available, a capability you want to revoke) and says so explicitly.

---

## Agent Skills (Messages API)

Agent Skills package task-specific instructions and files that Claude loads when relevant (e.g., the Anthropic pre-built `pptx`, `xlsx`, `pdf`, `docx` skills). On the **Messages API**, skills are enabled via the `container` parameter alongside the code-execution tool - this is **not** the Managed Agents surface and does **not** use `client.beta.agents` / `sessions` / `environments`. Availability: see `shared/platform-availability.md`.

Required on each request:

1. `client.messages.create(...)` - no beta header.
2. `container={"skills": [{"type": "anthropic", "skill_id": "<id>", "version": "latest"}]}` - the skills list selects which skills are available inside the execution container.
3. `tools=[{"type": "code_execution_20260521", "name": "code_execution"}]` - skills execute via code execution in the container.

```python
response = client.messages.create(
    model="claude-opus-5-6", max_tokens=16000,
    container={"skills": [{"type": "anthropic", "skill_id": "pptx", "version": "latest"}]},
    tools=[{"type": "code_execution_20260521", "name": "code_execution"}],
    messages=[{"role": "user", "content": "Create a 3-slide presentation on X"}],
)
```

Generated files (`.pptx`, `.xlsx`, ...) are written inside the container; the response carries a file ID for each. Download by passing that ID to the Files API (`client.files.download(file_id)` / `GET /v1/files/{id}/content`).
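
A minimal sketch of the steps around the download: collecting file IDs and choosing a safe local path. Both helpers are hypothetical. The nesting of `file_id` under a bash result's `content` is an assumption to check against a real response, and blocks are assumed to be plain dicts.

```python
import os


def generated_file_ids(blocks: list) -> list:
    """Hypothetical helper: file IDs reported by bash execution results."""
    ids = []
    for block in blocks:
        if block["type"] != "bash_code_execution_tool_result":
            continue
        # Assumption: output files are listed under content["content"]
        for item in block["content"].get("content", []):
            if "file_id" in item:
                ids.append(item["file_id"])
    return ids


def safe_output_path(output_dir: str, filename: str) -> str:
    """Hypothetical helper: drop directory parts to prevent path traversal."""
    name = os.path.basename(filename.replace("\\", "/"))  # handle both separators
    if name in ("", ".", ".."):  # basename alone lets these through
        raise ValueError(f"unsafe filename: {filename!r}")
    return os.path.join(output_dir, name)
```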

List available skills via `GET /v1/skills` (no beta header).

---

## MCP Connector (Beta)

The MCP connector lets Claude call tools hosted on a remote MCP server directly from the Messages API - Anthropic makes the MCP connection server-side. Requires beta flag `mcp-client-2025-11-20` on `client.beta.messages.create(...)`. Availability: see `shared/platform-availability.md`.

**Two parameters are required together:**

- `mcp_servers` - array of server connection definitions: `[{"type": "url", "url": "<server URL>", "name": "<server-name>", "authorization_token": "<optional>"}]`
- `tools` - must include an `mcp_toolset` entry that references the server by name: `[{"type": "mcp_toolset", "mcp_server_name": "<server-name>"}]`

The `mcp_server_name` in the toolset must match a `name` in `mcp_servers`. Keep names short and use only ASCII letters, digits, hyphens and underscores: other names can return a 400 on Claude Opus 5.6 and Claude Sonnet 5.6. Every server in `mcp_servers` must be referenced by exactly one toolset, so omitting the `mcp_toolset` entry is rejected as a validation error.

```python
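import anthropic

client = anthropic.Anthropic()
response = client.beta.messages.create(
    model="claude-opus-5-6", max_tokens=1024,
    betas=["mcp-client-2025-11-20"],
    mcp_servers=[{"type": "url", "url": "https://example/sse", "name": "example-mcp"}],  # placeholder URL
    tools=[{"type": "mcp_toolset", "mcp_server_name": "example-mcp"}],  # must match the server name
    messages=[...],  # replace with your conversation turns
)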
```
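
The pairing and naming rules can be checked locally before sending. A minimal sketch; `check_mcp_config` is a hypothetical helper, and it does not check name length because no limit is given here.

```python
import re
from collections import Counter

# ASCII letters, digits, hyphens and underscores only.
SAFE_NAME = re.compile(r"[A-Za-z0-9_-]+")


def check_mcp_config(mcp_servers: list[dict], tools: list[dict]) -> list[str]:
    """Hypothetical pre-flight check; returns a list of problems (empty if none)."""
    names = [server["name"] for server in mcp_servers]
    # Count how many toolsets point at each server name; other tools are ignored.
    refs = Counter(t["mcp_server_name"] for t in tools if t.get("type") == "mcp_toolset")
    problems = []
    for name in names:
        if not SAFE_NAME.fullmatch(name):
            problems.append(f"{name!r}: unsupported characters in name")
        if refs[name] != 1:
            problems.append(f"{name!r}: referenced by {refs[name]} toolsets, expected 1")
    for name in refs:
        if name not in names:
            problems.append(f"{name!r}: toolset has no matching server")
    return problems
```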

**In multi-turn code, pin the tool list.** On Claude Opus 5.6, Claude Sonnet 5.6, Claude Fable 5.2 and Claude Mythos 5.2, a change to a server's tools counts as a history edit, so the next request can return a 400. To avoid this, send beta `mcp-client-2026-09-15` instead of `mcp-client-2025-11-20` on every request, and pass each assistant message back unchanged, including its `mcp_tool_listing` blocks; code that reads `content[0]` must skip those blocks. That beta is available on the Claude API and Claude Models on Google Cloud (Anthropic managed). Elsewhere, set `thinking.block_binding.prefix_mismatch_behavior: "drop_block"` (beta `thinking-binding-controls-2026-08-01`, where the platform offers it), which drops the affected thinking blocks.
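
The history and the text you display need different handling. A minimal sketch, assuming content blocks are plain dicts; both helper names are hypothetical.

```python
def append_assistant_turn(messages: list[dict], content: list[dict]) -> None:
    """Hypothetical helper: store the turn as is, mcp_tool_listing blocks included."""
    messages.append({"role": "assistant", "content": content})


def first_text(content: list[dict]) -> str:
    """Hypothetical helper: select by block type rather than reading content[0]."""
    for block in content:
        if block["type"] == "text":
            return block["text"]
    return ""  # the turn held no text block
```

Filtering happens only when reading, so the history sent back is never edited.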

Go uses the typed constant `anthropic.AnthropicBetaMCPClient2025_11_20`; the older `...2025_04_04` constant is deprecated.

Optional toolset fields: `default_config` (defaults for all tools, e.g. `{"enabled": false}` for allowlist mode) and `configs` (per-tool overrides keyed by tool name).
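
Allowlist mode combines the two fields: everything off by default, named tools switched back on. A minimal sketch, assuming each `configs` value takes the same `{"enabled": ...}` shape as `default_config`; the helper and the tool names are hypothetical.

```python
def allowlist_toolset(server_name: str, allowed: list[str]) -> dict:
    """Hypothetical helper: expose only the named tools from one MCP server."""
    return {
        "type": "mcp_toolset",
        "mcp_server_name": server_name,
        "default_config": {"enabled": False},  # every tool starts disabled
        # Assumption: per-tool overrides use the same shape as default_config.
        "configs": {name: {"enabled": True} for name in allowed},
    }


# "search_issues" and "get_issue" are hypothetical tool names.
toolset = allowlist_toolset("example-mcp", ["search_issues", "get_issue"])
```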

---

## Tool Use Examples

Add `input_examples` to a tool definition to show Claude how to call it: when to include optional parameters, which formats to use, how to structure nested inputs. It is a plain field on the normal `tools` entry, so it needs no beta header and no beta namespace.

```json
{
  "name": "get_weather",
  "description": "Get the current weather for a location",
  "input_schema": {
    "type": "object",
    "properties": {"location": {"type": "string"}, "unit": {"type": "string", "enum": ["celsius", "fahrenheit"]}},
    "required": ["location"]
  },
  "input_examples": [{"location": "San Francisco, CA", "unit": "fahrenheit"}, {"location": "New York, NY"}]
}
```

Validate each example against `input_schema` yourself: the API usually returns a 400 for an invalid one, but not always (for example, it may not check when the schema uses `pattern`). Examples work on user-defined tools and Anthropic-defined client tools, but not on server tools or the computer use and browser use toolsets. They add to prompt tokens: about 100 for an example with a few flat values, about 200 for one with nested objects.
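
A minimal sketch of that check for flat schemas. `example_errors` is a hypothetical helper that covers only `required`, `type`, `enum` and `pattern` on top-level properties, and it assumes the pattern also works as a Python regex; a full JSON Schema validator is the better choice for nested inputs.

```python
import re

PY_TYPES = {"string": str, "integer": int, "number": (int, float),
            "boolean": bool, "object": dict, "array": list}


def example_errors(tool: dict) -> list[str]:
    """Hypothetical check of input_examples against a flat input_schema."""
    schema = tool["input_schema"]
    errors = []
    for i, example in enumerate(tool.get("input_examples", [])):
        for key in schema.get("required", []):
            if key not in example:
                errors.append(f"example {i}: missing {key!r}")
        for key, value in example.items():
            spec = schema.get("properties", {}).get(key, {})
            kind = spec.get("type")
            if isinstance(kind, str) and kind in PY_TYPES:
                # bool is a subclass of int, so exclude it from numeric types.
                bool_as_number = isinstance(value, bool) and kind in ("integer", "number")
                if bool_as_number or not isinstance(value, PY_TYPES[kind]):
                    errors.append(f"example {i}: {key!r} is not of type {kind}")
            if "enum" in spec and value not in spec["enum"]:
                errors.append(f"example {i}: {key!r} is not in the enum")
            # JSON Schema patterns are unanchored, hence re.search.
            # Assumption: the pattern is also valid Python regex syntax.
            if "pattern" in spec and isinstance(value, str):
                if not re.search(spec["pattern"], value):
                    errors.append(f"example {i}: {key!r} does not match the pattern")
    return errors
```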

For full documentation, fetch:

- URL: `https://platform.claude.com/docs/en/agents-and-tools/tool-use/define-tools.md`

---

## Client-Side Tools: Computer Use

Computer use lets Claude interact with a desktop environment (screenshots, mouse, keyboard). It is a client-side tool - your application provides the environment and executes the actions Claude requests; Anthropic processes the screenshots and action requests in real time but does not host the environment or retain the data.

Computer use requires a sandboxed computing environment, such as a dedicated virtual machine or container with minimal privileges (`https://platform.claude.com/docs/en/agents-and-tools/tool-use/computer-use-tool#security-considerations`).

In Python and TypeScript, start with the SDK's computer toolset class (beta), which parses each action and builds its result: `https://platform.claude.com/docs/en/agents-and-tools/tool-use/browser-use-sdk.md`.

**Two request shapes.** The current one is the **computer toolset** - GA, no beta header (models and platforms: the Computer Use row in `shared/live-sources.md`):

- **Declaration:** one `tools` entry `{"type": "computer_toolset_20260801"}` with **no `name`** and no display dimensions, plus an optional `configs` map to turn member tools off (`{"zoom": {"enabled": false}}`; all 17 members, `zoom` included, are on by default).
- **Calls:** `tool_use` blocks whose `name` is the member (`screenshot`, `left_click`, `type`, `zoom`, ...), each carrying `"toolset_name": "computer"`, often several per turn.
- **Results:** return one `tool_result` per call in the next `user` message, **each echoing `"toolset_name": "computer"`** (only `screenshot` / `zoom` need an image; `OK` suffices for the rest).
- **Coordinates:** always in the pixel space of the full screenshots you return, even after a `zoom`. Screenshots must already fit the model's image limits.

The earlier `computer_20251124` tool (beta `computer-use-2025-11-24`, a `name: "computer"` entry with `display_width_px` / `display_height_px`, actions in `input.action`) keeps working on the models and platforms that offer it. The two forms can't share a request.

- **Claude Opus 5.5 accepts only the toolset on the Claude API and Google Cloud**: `computer_20251124` returns a 400 there, while Amazon Bedrock still accepts it. `shared/model-migration.md` -> Migrating to Claude Opus 5.5 -> Breaking change 4 has the request and agent-loop changes; test them on Claude Opus 5, which accepts both.
- **Claude Sonnet 5.5 accepts only the toolset on the Claude API and Google Cloud**: `computer_20251124` returns a 400 there, Amazon Bedrock still accepts it, and no platform accepts `computer_20250124`. See `shared/model-migration.md` -> Migrating to Claude Sonnet 5.5 -> Breaking change 4.
- **Use the toolset on Claude Opus 5.6 and Claude Sonnet 5.6 too**: the earlier tools return a 400, including on Amazon Bedrock.

**Claude Fable 5.2 and Claude Mythos 5.2 reject `computer_20251124` everywhere except Amazon Bedrock, and `computer_20250124` everywhere.** Wherever computer use is offered, including Claude Platform on AWS for Claude Fable 5.2, they take the toolset.
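
If you handle toolset calls yourself, the reply can be built roughly as follows. This is a sketch without error handling: blocks are assumed to be plain dicts, and `perform` is a hypothetical executor that returns PNG bytes for `screenshot` and `zoom`. The second helper maps coordinates back to the real display when you downscale screenshots.

```python
import base64
from typing import Callable

IMAGE_MEMBERS = {"screenshot", "zoom"}  # the only members that need an image


def computer_reply(content: list[dict], perform: Callable) -> dict:
    """Run each computer call in order and build the next user message."""
    results = []
    for block in content:
        if block["type"] != "tool_use" or block.get("toolset_name") != "computer":
            continue
        output = perform(block["name"], block["input"])  # hypothetical executor
        if block["name"] in IMAGE_MEMBERS:
            # Assumption: the executor returned PNG bytes within the image limits.
            data = base64.b64encode(output).decode("ascii")
            body = [{"type": "image",
                     "source": {"type": "base64", "media_type": "image/png", "data": data}}]
        else:
            body = "OK"
        results.append({"type": "tool_result", "tool_use_id": block["id"],
                        "toolset_name": "computer", "content": body})
    return {"role": "user", "content": results}


def to_display(x: int, y: int, sent: tuple[int, int], real: tuple[int, int]) -> tuple[int, int]:
    """Scale a point from the returned screenshot's size to the display's size."""
    return round(x * real[0] / sent[0]), round(y * real[1] / sent[1])
```

Use the full screenshot's size for `sent` even after a `zoom`, since coordinates never switch to the zoomed image.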

For full documentation (member reference, batch actions, scaling, the `computer_20251124` migration steps), fetch:

- URL: `https://platform.claude.com/docs/en/agents-and-tools/tool-use/computer-use-tool.md`

---

## Client-Side Tools: Browser Use

The browser use tool lets Claude drive a browser your application runs. It runs on Claude Opus 4.8 and later, Sonnet 5 and later, Haiku 5.5, and Fable and Mythos models, and isn't available in Managed Agents. In Python and TypeScript, start with the SDK's browser toolset class (beta), which the tool runner can drive: `https://platform.claude.com/docs/en/agents-and-tools/tool-use/browser-use-sdk.md`. The rest of this section covers handling the calls yourself.

Declare the tool as one `tools` entry, `{"type": "browser_toolset_20260801"}`, with **no `name`** and no beta header. Claude calls the toolset's member tools (`navigate`, `read_page`, `left_click`, `type`, `screenshot`, ...), often several per turn. Each call is a `tool_use` block whose `name` is the member tool, with `"toolset_name": "browser"` and only that tool's parameters in `input`.

Run the calls in order and return one `tool_result` per call in the next `user` message, **each echoing `"toolset_name": "browser"`**; answer every call, or the next request is rejected. If a call fails, return `is_error: true` with a description for that block, run no further calls, and answer every later call in the turn with `is_error: true` and the exact text `Not executed: an earlier action in this turn failed.`
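
A minimal sketch of that stop-on-failure rule, assuming blocks are plain dicts and a hypothetical `execute` callable that returns the result content or raises on failure.

```python
from typing import Callable

SKIPPED = "Not executed: an earlier action in this turn failed."  # exact text


def browser_reply(content: list[dict], execute: Callable) -> dict:
    """Answer every browser call in the turn, running none after the first failure."""
    results, failed = [], False
    for block in content:
        if block["type"] != "tool_use" or block.get("toolset_name") != "browser":
            continue
        result = {"type": "tool_result", "tool_use_id": block["id"],
                  "toolset_name": "browser"}
        if failed:
            result.update(content=SKIPPED, is_error=True)
        else:
            try:
                # `execute` is hypothetical: it drives your browser.
                result["content"] = execute(block["name"], block["input"])
            except Exception as exc:  # any failure halts the rest of the turn
                failed = True
                result.update(content=f"{block['name']} failed: {exc}", is_error=True)
        results.append(result)
    return {"role": "user", "content": results}
```

The loop keeps going after a failure so that every call still gets its `tool_result`.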

`javascript_exec`, `file_upload`, `read_console` and `read_network` are off by default. Turn one on with `configs`, as in `{"type": "browser_toolset_20260801", "configs": {"javascript_exec": {"enabled": true}}}`, only when your executor implements it and the task needs it. `javascript_exec` runs with the page's full privileges, so use it only in sessions that hold no credentials.

For full documentation (member reference, batch actions, targets and coordinates, tab state), fetch:

- URL: `https://platform.claude.com/docs/en/agents-and-tools/tool-use/browser-use-tool.md`

---

## Context Editing

Context editing clears stale tool results and thinking blocks from the transcript as a long-running agent accumulates turns. Unlike compaction (which summarizes), context editing prunes - the cleared content is removed, not replaced. Use it when old tool outputs are no longer relevant and you want to keep the transcript lean without losing the conversation structure.

**Beta.** Use `client.beta.messages.*` with beta `context-management-2025-06-27`. Configure it via `context_management.edits`, using these strategy types:

- `clear_tool_uses_20250919` - clears old tool results; the optional `clear_tool_inputs: true` also clears the `tool_use` parameters.
- `clear_thinking_20251015` - clears thinking blocks.

Claude Opus 5.6 and Claude Sonnet 5.6 get no warning before tool results are cleared, so test that they save what they need to memory in time, or list the tool in `exclude_tools`. These two strategies are **not** compaction types - `compact_20260112` with beta `compact-2026-01-12` is the separate compaction feature.
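
A minimal sketch of the request parameters for clearing tool results. The helper and the `read_spec` tool name are hypothetical, and it assumes `clear_tool_inputs` and `exclude_tools` sit inside the strategy object.

```python
def context_editing_params(keep_tools: list[str]) -> dict:
    """Hypothetical helper: extra kwargs for client.beta.messages.create(...)."""
    return {
        "betas": ["context-management-2025-06-27"],
        "context_management": {
            "edits": [{
                "type": "clear_tool_uses_20250919",
                # Assumption: both options belong to the strategy object.
                "clear_tool_inputs": True,    # also clear the tool_use parameters
                "exclude_tools": keep_tools,  # results of these tools are kept
            }],
        },
    }


params = context_editing_params(["read_spec"])  # "read_spec" is a hypothetical tool
```

Unpack it into the call with `**params` alongside `model`, `max_tokens`, `tools` and `messages`.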

For full documentation, fetch:

- URL: `https://platform.claude.com/docs/en/build-with-claude/context-editing`

---

## Server-Side Tools: Advisor (Beta)

The advisor tool pairs a faster, lower-cost **executor** model (the top-level `model` on the request) with a higher-intelligence **advisor** model (the `model` field inside the tool definition) that provides strategic guidance mid-generation. The executor does most of the token generation; the advisor is consulted for planning. Availability: see `shared/platform-availability.md`.

### Tool Definition

```json
{
  "type": "advisor_20260301",
  "name": "advisor",
  "model": "claude-opus-5-6"
}
```

Optional fields on the tool definition:

- `max_uses` - cap on advisor consultations per request. Exceeding it makes the `advisor_tool_result` block's `content` the error object `{"type": "advisor_tool_result_error", "error_code": "max_uses_exceeded"}` - the third member of the content union in the payload-shape table below.
- `max_tokens` - bounds the advisor's total output (thinking + text) per call. At the cap, the result block carries `stop_reason: "max_tokens"` and a truncation note is appended to the advice the executor sees. The server also adds a remaining-tokens budget block to the advisor's prompt so the advisor can size its answer to the cap.
- `caching` - cache control for the advisor's own prompt, in the same shape as a cache breakpoint: `"caching": {"type": "ephemeral", "ttl": "5m"}` (`ttl` is `"5m"` or `"1h"`, default `"5m"`). Each call writes a cache entry at that TTL so later calls in the conversation read the stable prefix. If omitted, the advisor prompt is not cached.

**The advisor model must be at least as capable as the executor.** An invalid pairing returns `400 invalid_request_error`. So does an advisor that requires data retention, such as Claude Opus 5.6, when the organization doesn't meet that requirement: use `claude-opus-5-5` there. Valid pairs:

| Executor (request `model`) | Valid advisor (tool `model`) |
|---|---|
| `claude-haiku-4-5` / `claude-sonnet-4-6` | `claude-mythos-5-2`, `claude-fable-5-2`, `claude-mythos-5-1`, `claude-fable-5-1`, `claude-mythos-5`, `claude-fable-5`, `claude-opus-5-6`, `claude-sonnet-5-6`, `claude-opus-5-5`, `claude-opus-5`, `claude-opus-4-8`, `claude-opus-4-7`, `claude-opus-4-6`, `claude-sonnet-5-5`, `claude-sonnet-5`, `claude-haiku-5-5`, or `claude-sonnet-4-6` |
| `claude-sonnet-5` / `claude-haiku-5-5` | `claude-mythos-5-2`, `claude-fable-5-2`, `claude-mythos-5-1`, `claude-fable-5-1`, `claude-mythos-5`, `claude-fable-5`, `claude-opus-5-6`, `claude-sonnet-5-6`, `claude-opus-5-5`, `claude-opus-5`, `claude-opus-4-8`, `claude-opus-4-7`, `claude-sonnet-5-5`, `claude-sonnet-5`, or `claude-haiku-5-5` |
| `claude-opus-4-6` | `claude-mythos-5-2`, `claude-fable-5-2`, `claude-mythos-5-1`, `claude-fable-5-1`, `claude-mythos-5`, `claude-fable-5`, `claude-opus-5-6`, `claude-sonnet-5-6`, `claude-opus-5-5`, `claude-opus-5`, `claude-opus-4-8`, `claude-opus-4-7`, `claude-opus-4-6`, `claude-sonnet-5-5`, `claude-sonnet-5`, or `claude-haiku-5-5` |
| `claude-opus-4-7` / `claude-opus-4-8` | `claude-mythos-5-2`, `claude-fable-5-2`, `claude-mythos-5-1`, `claude-fable-5-1`, `claude-mythos-5`, `claude-fable-5`, `claude-opus-5-6`, `claude-sonnet-5-6`, `claude-opus-5-5`, `claude-opus-5`, `claude-opus-4-8`, `claude-opus-4-7`, or `claude-sonnet-5-5` |
| `claude-opus-5-6` / `claude-sonnet-5-6` / `claude-opus-5-5` / `claude-opus-5` / `claude-fable-5` / `claude-mythos-5` | `claude-mythos-5-2`, `claude-fable-5-2`, `claude-mythos-5-1`, `claude-fable-5-1`, `claude-mythos-5`, `claude-fable-5`, `claude-opus-5-6`, `claude-opus-5-5`, or `claude-opus-5`; a `claude-sonnet-5-6` executor also accepts itself |
| `claude-fable-5-1` / `claude-mythos-5-1` | `claude-mythos-5-2`, `claude-fable-5-2`, `claude-mythos-5-1`, or `claude-fable-5-1` - and these executors (like `claude-opus-5-6`, `claude-sonnet-5-6` and `claude-opus-5-5`) reject forced `tool_choice`, so nudge the advisor call from the prompt |
| `claude-fable-5-2` / `claude-mythos-5-2` | `claude-mythos-5-2` or `claude-fable-5-2` only - any other advisor, `claude-fable-5-1` and `claude-mythos-5-1` included, returns a 400; these executors reject forced `tool_choice` too |
| `claude-sonnet-5-5` | `claude-mythos-5-2`, `claude-fable-5-2`, `claude-mythos-5-1`, `claude-fable-5-1`, `claude-mythos-5`, `claude-fable-5`, `claude-opus-5-6`, `claude-sonnet-5-6`, `claude-opus-5-5`, `claude-opus-5`, or `claude-sonnet-5-5` - Claude Opus 4.8 / 4.7 / 4.6, Claude Sonnet 5, and Sonnet 4.6 advisors return a 400; every accepted advisor returns the encrypted `advisor_redacted_result`, and this executor rejects forced `tool_choice`, so nudge the advisor call from the prompt |

> Warning: **The advisor's payload shape differs by advisor model.** The response block is always `advisor_tool_result`; what varies is its **`content`**, a discriminated union:
>
> | `content` type | Fields | When |
> |---|---|---|
> | `advisor_result` | `text`, `stop_reason` | Advisor returns plaintext (e.g. Opus 4.8) |
> | `advisor_redacted_result` | `encrypted_content`, `stop_reason` | Advisor returns encrypted output - Claude Opus 5.6, Claude Opus 5.5, Claude Opus 5, Claude Fable 5.2, Claude Mythos 5.2, Claude Fable 5.1, Claude Mythos 5.1, Claude Fable 5, Claude Mythos 5, Claude Sonnet 5.6, Claude Sonnet 5.5, Claude Haiku 5.5 |
> | `advisor_tool_result_error` | `error_code` | Consultation failed - `max_uses_exceeded`, `prompt_too_long`, `too_many_requests`, `overloaded`, `unavailable`, `execution_time_exceeded`, or `model_not_found` |
>
> So switch on the type of `advisor_tool_result.content`, not on the block type. Code that reads `.text` unconditionally gets nothing back from an advisor such as Claude Opus 5.6, because the payload is under `encrypted_content` instead - and you cannot read that payload, only replay it.
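
A minimal sketch of that switch for logging, assuming the block is a plain dict whose `content` carries the discriminator in `type`; `describe_advice` is a hypothetical helper.

```python
def describe_advice(block: dict) -> str:
    """Hypothetical helper: summarize an advisor_tool_result block for a log line."""
    content = block["content"]
    kind = content["type"]  # the discriminator lives on content, not on the block
    if kind == "advisor_result":
        return content["text"]
    if kind == "advisor_redacted_result":
        # Opaque payload: leave it in the history, never try to decode it.
        return "[encrypted advice]"
    if kind == "advisor_tool_result_error":
        return f"[advisor failed: {content['error_code']}]"
    raise ValueError(f"unexpected advisor content type: {kind}")
```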

Call via `client.beta.messages.create(...)` with `betas=["advisor-tool-2026-03-01"]` (or the `anthropic-beta: advisor-tool-2026-03-01` header). In multi-turn conversations, append the full `response.content` - including any `advisor_tool_result` blocks - back to `messages` on the next turn.

You can remove the advisor tool from `tools` on a later turn while the history still contains `advisor_tool_result` blocks: those blocks cause no error (keep sending the `advisor-tool-2026-03-01` beta header so they are accepted), and the model cannot call the advisor on that turn. Two cases can still return a 400:

- **A pending advisor call.** While a call is pending (after `pause_turn`, or `tool_use` in the same turn), a request without the tool returns a 400.
- **An edit to `tools`.** Removing the tool, or changing its `model` or `caching`, invalidates the thinking blocks already in the history. Where the history-editing check is enforced (on Claude Opus 5.6, Claude Sonnet 5.6, Claude Fable 5.2 and Claude Mythos 5.2, every account), that request returns a 400 unless `thinking.block_binding.prefix_mismatch_behavior` is `"drop_block"` (beta `thinking-binding-controls-2026-08-01`) on it and on every later request.

So set `caching` once, and change or remove the advisor only in new conversations.
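
One way to follow those rules is to define the tool once and send the same definition on every request. A minimal sketch, assuming the advisor is the only tool and that a `pause_turn` is resumed by resending the history; `advisor_turn`, the `create` parameter, the token limit and the pause cap are illustrative choices.

```python
from typing import Callable

# Defined once: changing model or caching mid-conversation is an edit to `tools`.
ADVISOR_TOOL = {
    "type": "advisor_20260301",
    "name": "advisor",
    "model": "claude-opus-5-6",
    "caching": {"type": "ephemeral", "ttl": "5m"},
}


def advisor_turn(create: Callable, messages: list, user_text: str, max_pauses: int = 5):
    """Hypothetical helper; pass client.beta.messages.create as `create`."""
    messages.append({"role": "user", "content": user_text})
    for _ in range(max_pauses + 1):
        response = create(
            model="claude-sonnet-5-6",  # executor; a valid pair with the advisor above
            max_tokens=4096,            # illustrative limit
            betas=["advisor-tool-2026-03-01"],
            tools=[ADVISOR_TOOL],
            messages=list(messages),
        )
        # Keep the full content, advisor_tool_result blocks included.
        messages.append({"role": "assistant", "content": response.content})
        # Assumption: pause_turn is resumed by resending with the tool still present.
        if response.stop_reason != "pause_turn":
            return response
    raise RuntimeError("turn still paused after max_pauses continuations")
```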

> **Advisor on Managed Agents:** Managed Agents sessions support an advisor too, configured as the `advisor` member of the agent's `multiagent` block (`{"type": "enabled", "model": ...}`) rather than as a tool definition. There are no `max_uses`/`max_tokens`/`caching` options, and advice is delivered as thread events on the session's event stream rather than as `advisor_tool_result` blocks. See `shared/managed-agents-multiagent.md` -> Advisor.

---

## Client-Side Tools: Memory

The memory tool enables Claude to store and retrieve information across conversations through a memory file directory. Claude can create, read, update, and delete files that persist between sessions.

### Key Facts

- Client-side tool - you control storage via your implementation
- Supports commands: `view`, `create`, `str_replace`, `insert`, `delete`, `rename`
- Operates on files in a `/memories` directory
- The Python, TypeScript, Java, and C# SDKs provide helper classes/functions for implementing the memory backend

> **Security:** Never store API keys, passwords, tokens, or other secrets in memory files. Be cautious with personally identifiable information (PII) - check data privacy regulations (GDPR, CCPA) before persisting user data. The reference implementations have no built-in access control; in multi-user systems, implement per-user memory directories and authentication in your tool handlers.
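
A minimal sketch of per-user directories: it maps the `/memories` path Claude sends onto a folder owned by one user and rejects anything that escapes it. `memory_path`, the `base` layout and the user ID format are assumptions, and `user_id` must come from your own authentication, never from the model.

```python
import re
from pathlib import Path, PurePosixPath


def memory_path(base: Path, user_id: str, model_path: str) -> Path:
    """Hypothetical helper: resolve a /memories path inside one user's folder."""
    # Assumption: user IDs are plain tokens supplied by your auth layer.
    if not re.fullmatch(r"[A-Za-z0-9_-]+", user_id):
        raise ValueError("invalid user id")
    root = (base / user_id).resolve()
    # Raises ValueError when the path does not start with /memories.
    relative = PurePosixPath(model_path).relative_to("/memories")
    # resolve() collapses ".." and follows symlinks before the containment check.
    target = (root / relative).resolve()
    if not target.is_relative_to(root):
        raise ValueError("path escapes the user's memory directory")
    return target
```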

For full implementation examples, fetch:

- Docs: `https://platform.claude.com/docs/en/agents-and-tools/tool-use/memory-tool.md`

---

## Client-Side Tools: Bash and Text Editor

The bash and text editor tools are **Anthropic-defined, schema-less** tools. Declare them by `type` and `name` (plus the text editor's optional `max_characters`) - the input schema is built into the model and cannot be modified. **Do not pass an `input_schema`**, and do not define a custom tool that happens to be named `"bash"` - that creates a user-defined tool without the built-in behavior.

Both are **client-executed**: Claude returns a `tool_use` block, your code performs the action locally, and you send back a `tool_result`. The API is stateless; your application maintains the shell session or filesystem between turns.

Anthropic hosts no sandbox for client-side tools. Any sandbox is yours to host, such as a container or a virtual machine for the bash tool (`https://platform.claude.com/docs/en/agents-and-tools/tool-use/bash-tool#security`).

### Bash tool declaration

```json
{"type": "bash_20250124", "name": "bash"}
```

| Language | Declaration |
|---|---|
| Python / TypeScript / Ruby / cURL | plain object `{"type": "bash_20250124", "name": "bash"}` |
| Go | `anthropic.ToolUnionParam{OfBashTool20250124: &anthropic.ToolBash20250124Param{}}` |
| Java | `.addTool(ToolBash20250124.builder().build())` from `com.anthropic.models.messages` |
| C# | `Tools = [new ToolBash20250124()]` from `Anthropic.Models.Messages` |
| PHP | `tools: [new \Anthropic\Messages\ToolBash20250124()]` |

Claude's `tool_use.input` contains either `{"command": "<string>"}` or `{"restart": true}`. Check for `restart` first (reset the session, return a confirmation string); otherwise run `command` and return combined stdout + stderr.

> **Security - commands are untrusted model output.** Run in an isolated environment (container, VM, or restricted user); apply an **allowlist** of permitted executables and reject shell operators (`&&`, `|`, `;`, `` ` ``, `$()`); set timeouts and resource limits; log every command. A blocklist is not sufficient.
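
A minimal sketch of a handler that applies these checks. It runs each command without a shell, so there is no session state and `restart` only confirms; the allowlist contents, timeout and function name are assumptions. It sets no resource limits and does not replace isolation, since even `cat` can read any file the process can.

```python
import logging
import shlex
import subprocess

log = logging.getLogger("bash_tool")
ALLOWED = {"echo", "ls", "cat"}  # hypothetical allowlist
OPERATORS = ("&&", "|", ";", "`", "$(")


def handle_bash(tool_use_id: str, tool_input: dict, cwd: str, timeout: float = 10) -> dict:
    """Hypothetical handler: returns the tool_result block for one bash call."""
    def result(text: str, is_error: bool = False) -> dict:
        return {"type": "tool_result", "tool_use_id": tool_use_id,
                "content": text, "is_error": is_error}

    if tool_input.get("restart"):  # checked first; nothing to reset in this sketch
        return result("Session restarted.")
    command = tool_input["command"]
    log.info("bash command: %r", command)
    if any(op in command for op in OPERATORS):
        return result("Shell operators are not allowed.", True)
    try:
        argv = shlex.split(command)
    except ValueError as exc:  # e.g. unbalanced quotes
        return result(f"Could not parse command: {exc}", True)
    if not argv or argv[0] not in ALLOWED:
        return result("Executable is not on the allowlist.", True)
    try:
        # An argv list (no shell); stderr is merged into stdout.
        done = subprocess.run(argv, cwd=cwd, stdin=subprocess.DEVNULL,
                              stdout=subprocess.PIPE, stderr=subprocess.STDOUT,
                              text=True, timeout=timeout)
    except subprocess.TimeoutExpired:
        return result(f"Timed out after {timeout} seconds.", True)
    return result(done.stdout, done.returncode != 0)
```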

### Text editor tool declaration

```json
{"type": "text_editor_20250728", "name": "str_replace_based_edit_tool"}
```

Optional field: `max_characters` to cap `view` output. Java exposes a typed `ToolTextEditor20250728` builder (`com.anthropic.models.messages`); other statically-typed SDKs follow the same naming pattern - see the Anthropic-Defined Tools section in `{lang}/claude-api/tool-use.md` for the exact class.

> **Security - `path` is untrusted model output. Confine every file operation to a fixed project root.** Before executing any command, resolve the model-supplied `path` to its canonical form and verify it remains within your project root; reject the request if it escapes (`..`, symlinks, absolute paths outside the root, URL-encoded traversal like `%2e%2e%2f`). Use your language's built-in path utilities (e.g., Python `pathlib.Path.resolve()` then check `.is_relative_to(root)`). Never call `open()` / `writeFile` / `unlink` directly on the raw `path` value.

`tool_use.input.command` is one of:

| `command` | Other inputs | Action |
|---|---|---|
| `view` | `path`, optional `view_range` | Return file contents or directory listing |
| `create` | `path`, `file_text` | Create/overwrite file with `file_text`. Create a backup if the file already exists. |
| `str_replace` | `path`, `old_str`, `new_str` | Replace exactly one occurrence; error if 0 or >1 matches |
| `insert` | `path`, `insert_line`, `insert_text` | Insert `insert_text` after line `insert_line` (0 = beginning of file) |

For both tools, on error return `{"type": "tool_result", "tool_use_id": "...", "content": "<error text>", "is_error": true}` so Claude can recover.
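
The path rule, the command table and the error shape fit together roughly as follows. A minimal sketch for UTF-8 text files: the function names and the `.bak` suffix are hypothetical, and it assumes `view_range` is a 1-indexed inclusive pair where `-1` means end of file.

```python
import shutil
from pathlib import Path
from urllib.parse import unquote


def confine(root: Path, raw: str) -> Path:
    """Resolve an untrusted path and reject anything outside root."""
    if unquote(raw) != raw:
        raise ValueError("percent-encoded paths are rejected")
    target = (root / raw).resolve()  # collapses ".." and follows symlinks
    if not target.is_relative_to(root):
        raise ValueError("path escapes the project root")
    return target


def run_command(root: Path, args: dict) -> str:
    path, command = confine(root, args["path"]), args["command"]
    if command == "view":
        if path.is_dir():
            return "\n".join(sorted(p.name for p in path.iterdir()))
        lines = path.read_text(encoding="utf-8").splitlines()
        # Assumption: 1-indexed, inclusive, -1 meaning end of file.
        start, end = args.get("view_range", [1, -1])
        return "\n".join(lines[start - 1:len(lines) if end == -1 else end])
    if command == "create":
        if path.exists():  # hypothetical backup name, confined like any other path
            shutil.copy2(path, confine(root, args["path"] + ".bak"))
        path.parent.mkdir(parents=True, exist_ok=True)
        path.write_text(args["file_text"], encoding="utf-8")
        return "File written."
    if command == "str_replace":
        text = path.read_text(encoding="utf-8")
        matches = text.count(args["old_str"])
        if matches != 1:
            raise ValueError(f"expected exactly 1 match, found {matches}")
        path.write_text(text.replace(args["old_str"], args["new_str"]), encoding="utf-8")
        return "Replaced 1 occurrence."
    if command == "insert":
        lines = path.read_text(encoding="utf-8").splitlines()
        at = args["insert_line"]  # 0 inserts at the beginning of the file
        if not 0 <= at <= len(lines):
            raise ValueError(f"insert_line must be between 0 and {len(lines)}")
        lines[at:at] = args["insert_text"].splitlines()
        path.write_text("\n".join(lines) + "\n", encoding="utf-8")
        return "Text inserted."
    raise ValueError(f"unknown command: {command}")


def handle_editor(root: Path, tool_use_id: str, args: dict) -> dict:
    """Hypothetical handler: failures become is_error results Claude can act on."""
    result = {"type": "tool_result", "tool_use_id": tool_use_id}
    try:
        return {**result, "content": run_command(root.resolve(), args)}
    except (ValueError, KeyError, OSError) as exc:
        return {**result, "content": str(exc), "is_error": True}
```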

---

## Structured Outputs

Structured outputs hold Claude's responses to a specific JSON schema, so a response that finishes normally is valid and parseable. This is not a separate tool - it constrains the Messages API response format, tool inputs, or both.

Two features are available:

- **JSON outputs** (`output_config.format`): Control Claude's response format
- **Strict tool use** (`strict: true`): Hold tool inputs to their schemas

**Supported models:** Claude Fable 5, Claude Mythos 5, Claude Fable 5.1, Claude Mythos 5.1, Claude Fable 5.2, Claude Mythos 5.2, Claude Opus 5.6, Claude Opus 5.5, Claude Opus 5, Claude Opus 4.8, Claude Sonnet 5.6, Claude Sonnet 5.5, Claude Sonnet 5, Claude Haiku 5.5, and Claude Haiku 4.5. Earlier models (Claude Opus 4.7, Claude Opus 4.6, Claude Sonnet 4.6, and Claude Opus 4.5) also support structured outputs. In a CMEK organization, structured outputs (strict tool use and JSON outputs) are not available for Claude Fable or Claude Mythos models: leave out `strict` and `output_config.format` there and validate the output in code.

> **Recommended:** Use `client.messages.parse()`, which automatically validates responses against your schema. When calling `messages.create()` directly, pass `output_config: {format: {...}}`. Some SDK methods (e.g., `.parse()`) also accept the `output_format` convenience parameter, but `output_config.format` is the canonical API-level parameter.

### JSON Schema Limitations

**Supported:**

- Basic types: object, array, string, integer, number, boolean, null
- `enum`, `const`, `anyOf`, `allOf`, `$ref`/`$defs`
- String formats: `date-time`, `time`, `date`, `duration`, `email`, `hostname`, `uri`, `ipv4`, `ipv6`, `uuid`
- `additionalProperties: false` (required for all objects)

**Not supported:**

- Recursive schemas
- Numerical constraints (`minimum`, `maximum`, `multipleOf`)
- String constraints (`minLength`, `maxLength`)
- Complex array constraints
- `additionalProperties` set to anything other than `false`

The Python and TypeScript SDKs handle unsupported constraints automatically by removing them from the schema sent to the API and validating them client-side. This applies to Pydantic models and Zod schemas; a raw schema in `output_config` is sent unchanged. The SDKs send a dictionary field (`dict[str, float]`, `z.record()`) as an object with no keys, so it **comes back as `{}` with no error**. List its keys as explicit properties, or use an array of `{key, value}` items.
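
A minimal sketch of the array workaround with a raw schema. The `scores` field and `parse_scores` are hypothetical, and the `{"type": "json_schema", "schema": ...}` wrapper is assumed as the shape of `output_config.format`.

```python
import json

# Hypothetical schema standing in for a dict[str, float] field named "scores".
SCORES_SCHEMA = {
    "type": "object",
    "properties": {
        "scores": {
            "type": "array",
            "items": {
                "type": "object",
                "properties": {"key": {"type": "string"}, "value": {"type": "number"}},
                "required": ["key", "value"],
                "additionalProperties": False,  # required on every object
            },
        },
    },
    "required": ["scores"],
    "additionalProperties": False,
}

# Assumption: this is the wrapper output_config.format expects.
output_config = {"format": {"type": "json_schema", "schema": SCORES_SCHEMA}}


def parse_scores(text: str) -> dict[str, float]:
    """Rebuild the dictionary; a repeated key keeps its last value."""
    return {item["key"]: item["value"] for item in json.loads(text)["scores"]}
```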

On Claude Opus 5.6 and Claude Sonnet 5.6, a keyword that isn't part of JSON Schema, such as OpenAPI's `nullable` or a custom `x-order`, returns a 400. Write `"type": ["string", "null"]` in place of `nullable`; when the field also uses `enum`, `const` or `allOf`, use `anyOf` with `{"type": "null"}` instead. Such keywords can also come from Pydantic's `json_schema_extra`, Zod's `.meta()` or an MCP server's schema, and the SDKs leave them in strict tools and raw schemas. A request to these models can have up to 256 strict tools.
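
A minimal sketch of that cleanup. `clean_schema` is a hypothetical helper that rewrites `nullable` and drops `x-` keywords only; it assumes subschemas appear under `properties`, `$defs`, `anyOf`, `allOf` or `items`, and other non-standard keywords pass through untouched.

```python
def clean_schema(schema: dict) -> dict:
    """Hypothetical helper: rewrite `nullable` and drop `x-*` keywords, recursively."""
    out = {k: v for k, v in schema.items() if k != "nullable" and not k.startswith("x-")}
    # Recurse only where subschemas live (an assumption about which keywords are used),
    # so a property that happens to be named "nullable" survives.
    for key in ("properties", "$defs"):
        if key in out:
            out[key] = {name: clean_schema(sub) for name, sub in out[key].items()}
    for key in ("anyOf", "allOf"):
        if key in out:
            out[key] = [clean_schema(sub) for sub in out[key]]
    if isinstance(out.get("items"), dict):
        out["items"] = clean_schema(out["items"])
    if not schema.get("nullable"):
        return out
    # These keywords could still reject null, so widening `type` is not enough.
    restricted = out.keys() & {"enum", "const", "allOf", "anyOf", "$ref"}
    if isinstance(out.get("type"), str) and not restricted:
        out["type"] = [out["type"], "null"]
        return out
    return {"anyOf": [out, {"type": "null"}]}
```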

### Important Notes

- **First request latency**: New schemas incur a one-time compilation cost. Subsequent requests with the same schema use a 24-hour cache. Claude Opus 5.6 and Claude Sonnet 5.6 can recompile the same JSON output schema on a later request, and frequent compilation can return a 429 or 529 (`shared/error-codes.md`).
- **Refusals**: If Claude refuses for safety reasons (`stop_reason: "refusal"`), the output may not match your schema.
- **Token limits**: If `stop_reason: "max_tokens"`, output may be incomplete. Increase `max_tokens`.
- **Incompatible with**: Citations (returns 400 error), message prefilling. On Claude Opus 5.6 and Claude Sonnet 5.6, web search works, but the JSON carries no citations.
- **Works with**: Batches API, streaming, token counting, extended thinking.

### When output doesn't match the schema

On Claude Opus 5.6 and Claude Sonnet 5.6, if the output never matches the schema, the response is a billed **200 with `stop_reason: "schema_enforcement_failed"`** (`succeeded` in a batch), and the SDKs don't retry it or raise an API error.

- **Discard that response.** `content` can be empty, the JSON can be cut short, and tool calls in it must not run. Sending the request again (on a message thread, as a new thread) can succeed, though server tools can then run again. If it fails again, check that the prompt and the schema ask for the same keys and values.
- **On Amazon Bedrock it is a 400 instead,** or an `error` event on a stream. On a message thread, a stream that has already sent part of the tool call also ends with that event. The request itself is valid, so discard the output and handle it as you would `schema_enforcement_failed`.
- **Check `stop_reason` before parsing.** At `end_turn`, read the JSON from the **last** `text` block, and read values by key, since their order can vary. In Python and TypeScript, `messages.parse()` raises an error on cut-short JSON, and `parsed_output` is null when `content` is empty. It reads the first `text` block, so with server tools call `messages.create()` instead.
- **Run tools only when `stop_reason` is `tool_use`,** and on a stream only after `message_stop`. A stream helper's final message can end with a `tool_use` block whose input is incomplete. Older SDK tool runners can run that call, so update the SDK; `generate_tool_call_response()` / `generateToolResponse()` runs it in current releases too, as does adding the turn with `pushMessages()` or `setMessagesParams()`. With `run_tools_eagerly` / `runToolsEagerly`, a complete call can run before the stop. A successful response can also hold fewer calls than Claude made.
- **Leave room in `max_tokens` and idle timeouts.** Output that isn't returned can count toward the limit, so allow about twice the expected output. Structured outputs stream in larger pieces, and during a long pause pings can be 30 seconds apart.
- **Give every reply a place in the schema.** Allow `null` wherever the prompt allows a missing value. Resending rarely helps when the input lacks a required value or is a case the schema can't express, so log such a request or pass it to a person.
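
For a non-streaming JSON request with no client tools, the rules above can be sketched as follows. `send` is a hypothetical callable that issues the request and returns the response as a plain dict; the single retry is an illustrative choice, and the Amazon Bedrock 400 is not handled.

```python
import json
from typing import Any, Callable


class SchemaMismatch(Exception):
    """Hypothetical error: log the request or pass it to a person."""


def request_json(send: Callable[[], dict], retries: int = 1) -> Any:
    for _ in range(retries + 1):
        response = send()  # hypothetical callable; each attempt is billed
        reason = response["stop_reason"]
        if reason == "schema_enforcement_failed":
            continue  # discard without parsing: content can be empty or cut short
        if reason != "end_turn":
            # e.g. refusal or max_tokens: the output may not match the schema.
            raise RuntimeError(f"not parsing output, stop_reason={reason}")
        texts = [b["text"] for b in response["content"] if b["type"] == "text"]
        return json.loads(texts[-1])  # the JSON is in the last text block
    raise SchemaMismatch("check that the prompt and schema ask for the same keys and values")
```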

---

## Tips for Effective Tool Use

1. **Provide detailed descriptions**: Claude relies heavily on descriptions to understand when and how to use tools
2. **Use specific tool names**: `get_current_weather` is better than `weather`
3. **Validate inputs**: Always validate tool inputs before execution
4. **Handle errors gracefully**: Return informative error messages so Claude can adapt
5. **Limit tool count**: Too many tools can confuse the model - keep the set focused
6. **Test tool interactions**: Verify Claude uses tools correctly in various scenarios

For detailed tool use documentation, fetch:

- URL: `https://platform.claude.com/docs/en/agents-and-tools/tool-use/overview`
