# Image Coordinates and Resizing

Read this when code uses pixel coordinates Claude returns (bounding boxes, click points, UI elements), or needs the size Claude processes an image at.

Coordinates are pixel positions in the image Claude processes: your image after any resize, with the origin at the top left. An image within the model's limits is not resized, so coordinates match it directly. A larger one is downscaled first, so its coordinates need converting back.

| Tier | Models | Max long edge | Max visual tokens |
|---|---|---|---|
| High-resolution | Claude 4.7 and later models | 2576 px | 4784 |
| Standard | All other models | 1568 px | 1568 |

An image costs `ceil(width / 28) * ceil(height / 28)` visual tokens. Claude resizes to the largest aspect-preserving size that fits both limits, and for most photos and screenshots the token limit, not the edge limit, sets that size. So compute the size rather than scaling to the edge limit: on the standard tier a 1920x1080 screenshot becomes 1456x819, not 1568x882, and a 1075x1520 scan becomes 924x1307 even though both of its sides are under 1568 px.

```python
import math

def resized_size(width, height, max_edge, max_tokens):
    """The size Claude resizes an image to, before padding. When porting, keep
    Python's round(), which sends exact halves to the even neighbor, as the API does."""
    def fits(w, h):
        return (math.ceil(w / 28) * 28 <= max_edge and math.ceil(h / 28) * 28 <= max_edge
                and math.ceil(w / 28) * math.ceil(h / 28) <= max_tokens)
    if fits(width, height):
        return width, height
    if height > width:
        h, w = resized_size(height, width, max_edge, max_tokens)
        return w, h
    aspect = width / height
    lo, hi = 1, width  # lo always fits; hi never fits
    while lo + 1 < hi:
        mid = (lo + hi) // 2
        if fits(mid, max(round(mid / aspect), 1)):
            lo = mid
        else:
            hi = mid
    return lo, max(round(lo / aspect), 1)
```
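
To see which limit forces a resize, here is a minimal sketch that applies the token formula and the table's limits to the sizes above. `TIERS`, `visual_tokens`, and `exceeded_limits` are hypothetical names, not part of any SDK.

```python
import math

# Hypothetical lookup of the table's limits: (max long edge in px, max visual tokens).
TIERS = {"high-resolution": (2576, 4784), "standard": (1568, 1568)}

def visual_tokens(width, height):
    """Token cost: each side in units of 28 px, rounded up, multiplied together."""
    return math.ceil(width / 28) * math.ceil(height / 28)

def exceeded_limits(width, height, tier):
    """Names of the limits an image breaks; an empty list means no resize."""
    max_edge, max_tokens = TIERS[tier]
    exceeded = []
    if math.ceil(max(width, height) / 28) * 28 > max_edge:
        exceeded.append("edge")
    if visual_tokens(width, height) > max_tokens:
        exceeded.append("tokens")
    return exceeded

print(visual_tokens(1568, 882), exceeded_limits(1568, 882, "standard"))    # 1792 ['tokens']
print(visual_tokens(1456, 819), exceeded_limits(1456, 819, "standard"))    # 1560 []
print(visual_tokens(1075, 1520), exceeded_limits(1075, 1520, "standard"))  # 2145 ['tokens']
print(exceeded_limits(1920, 1080, "high-resolution"))                      # []
```

Scaling 1920x1080 to the edge limit still leaves it 224 tokens over on the standard tier, while the high-resolution tier takes the same screenshot (2691 tokens) without resizing.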

- **Resize before sending (most reliable).** Send the image at the size `resized_size` returns, then use the coordinates as they are on that resized image. To mark the original, scale them as in the next bullet.
- **Or rescale what comes back.** Clamp x and y to the resized width and height, then compute `x_original = x * original_width / resized_width`, and the same for y. Use the limits of the model you called: when the two tiers size an image differently, the wrong tier's limits silently shift every coordinate.
- **Padding.** Claude pads every image up to a multiple of 28 on the bottom and right. The origin doesn't move; never divide by the padded size, and don't pad it yourself.
- **Ask for pixels.** Request absolute pixel coordinates in the prompt. Claude does poorly with normalized coordinates, such as a 0 to 1000 scale; normalize in your own code.
- **Turn a silent resize into an error.** Set `"transformations": {"oversized_image": "error"}` on the image block. An image that would be resized then gets a 400 error naming the size that fits.
- **Computer use and browser use.** With `computer_toolset_20260801` or `browser_toolset_20260801`, a screenshot over the limits is rejected, not resized, when returned as a `tool_result`. With earlier computer tool versions, it is downscaled like any other image. Either way, resize it first, then scale coordinates back to your screen.
- **PDFs.** Pages are rasterized server-side at sizes you don't control, so coordinates can't be reliably mapped back. Rasterize pages to images yourself.
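
The rescaling and padding rules above can be sketched as follows, using the 1920x1080 screenshot on the standard tier. `to_original` and `box_to_original` are hypothetical helpers, and the `(x1, y1, x2, y2)` box layout is an assumption; match whatever format your prompt asks for.

```python
def to_original(x, y, resized, original):
    """Hypothetical helper: map a point on the resized image back to the original."""
    resized_w, resized_h = resized  # the size before padding, never the padded size
    original_w, original_h = original
    # Clamp first so points in the padding or off the image land on its edge.
    x = min(max(x, 0), resized_w)
    y = min(max(y, 0), resized_h)
    return x * original_w / resized_w, y * original_h / resized_h

def box_to_original(box, resized, original):
    """Assumes an (x1, y1, x2, y2) box; maps both corners."""
    x1, y1, x2, y2 = box
    return to_original(x1, y1, resized, original) + to_original(x2, y2, resized, original)

original, resized = (1920, 1080), (1456, 819)
print(to_original(728, 273, resized, original))   # (960.0, 360.0)
print(to_original(1456, 830, resized, original))  # (1920.0, 1080.0): y=830 was in the padding

# The mistake to avoid: 819 pads up to 840, and dividing by 840 misses by 9 px.
print(to_original(728, 273, (1456, 840), original))  # (960.0, 351.0)
```

The results are floats. For a click target you would likely round them and cap them at `original_width - 1` and `original_height - 1`, since a clamped point maps to the image's outer edge.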
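
A minimal sketch of a user message that asks for pixel coordinates and opts into the oversize error, assuming a base64-encoded PNG you have already resized. `locate_message` and the prompt wording are hypothetical; the block only builds the message and does not call the API.

```python
import base64

def locate_message(png_bytes, width, height, target):
    """Hypothetical helper: build a user message asking where `target` is."""
    image_block = {
        "type": "image",
        "source": {
            "type": "base64",
            "media_type": "image/png",  # assumption: the image is a PNG
            "data": base64.b64encode(png_bytes).decode("ascii"),
        },
        # Reject an oversized image with a 400 instead of silently resizing it.
        "transformations": {"oversized_image": "error"},
    }
    # Assumed wording: the point is to ask for absolute pixels, not a normalized scale.
    prompt = (
        f"The image is {width}x{height} pixels. Give the bounding box of {target} "
        "as [x1, y1, x2, y2] in absolute pixel coordinates, origin at the top left."
    )
    return {"role": "user", "content": [image_block, {"type": "text", "text": prompt}]}

# Placeholder bytes stand in for a real, already-resized PNG.
message = locate_message(b"placeholder", 1456, 819, "the Submit button")
```

With the error enabled, a size miscalculation shows up as a failed request rather than as coordinates that are slightly off.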

Full guide: `https://platform.claude.com/docs/en/build-with-claude/vision-coordinates.md`
