# Message Batches API - TypeScript

The Batches API (`POST /v1/messages/batches`) processes Messages API requests asynchronously at 50% of standard prices.

## Key Facts

- Up to 100,000 requests or 256 MB per batch
- Most batches complete within 1 hour; requests still unprocessed after 24 hours expire
- Results are available for 29 days after batch creation
- 50% cost reduction on all token usage
- Most Messages API features are supported (vision, tools, caching, etc.), but a batch request can't:
  - set `stream`, `speed`, `fallbacks`, or `max_tokens: 0`
  - use async tools (the wait tool, or `status` on a `tool_result`)
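
The parameter restrictions above can be checked locally before a batch is submitted. This is a minimal sketch: `findBatchViolations` is a hypothetical helper (not part of the SDK), and it does not check for async tools.

```typescript
// Top-level params that a batch request can't set.
const UNSUPPORTED_FIELDS = ["stream", "speed", "fallbacks"];

// Hypothetical helper, not part of @anthropic-ai/sdk.
// Returns one message per violation; an empty array means none were found.
function findBatchViolations(params: Record<string, unknown>): string[] {
  const violations = UNSUPPORTED_FIELDS.filter(
    (field) => params[field] !== undefined,
  ).map((field) => `${field} is not allowed`);

  if (params["max_tokens"] === 0) {
    violations.push("max_tokens must not be 0");
  }
  return violations;
}

const problems = findBatchViolations({ max_tokens: 0, stream: true });
console.log(problems.join("; ")); // stream is not allowed; max_tokens must not be 0
```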

---

## Create a Batch

```typescript
import Anthropic from "@anthropic-ai/sdk";

const client = new Anthropic();

// Each request pairs a custom_id (unique within the batch) with Messages API params
const messageBatch = await client.messages.batches.create({
  requests: [
    {
      custom_id: "request-1",
      params: {
        model: "claude-opus-5-6",
        max_tokens: 16000,
        messages: [
          { role: "user", content: "Summarize climate change impacts" },
        ],
      },
    },
    {
      custom_id: "request-2",
      params: {
        model: "claude-opus-5-6",
        max_tokens: 16000,
        messages: [
          { role: "user", content: "Explain quantum computing basics" },
        ],
      },
    },
  ],
});

console.log(`Batch ID: ${messageBatch.id}`);
console.log(`Status: ${messageBatch.processing_status}`);
```
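
Workloads larger than 100,000 requests or 256 MB have to be split across several batches. One way to do that is sketched here; `chunkRequests` and `BatchRequest` are hypothetical names, and both the 250,000,000-byte budget and the use of serialized JSON size as the measure are assumptions meant to leave headroom under the limit.

```typescript
// Hypothetical, simplified shape of one entry in `requests`.
interface BatchRequest {
  custom_id: string;
  params: Record<string, unknown>;
}

// Hypothetical helper: greedily packs requests into chunks, preserving order.
function chunkRequests(
  requests: BatchRequest[],
  maxRequests = 100_000,
  maxBytes = 250_000_000, // Assumption: headroom below the 256 MB limit
): BatchRequest[][] {
  const encoder = new TextEncoder();
  const chunks: BatchRequest[][] = [];
  let current: BatchRequest[] = [];
  let currentBytes = 0;

  for (const request of requests) {
    // UTF-8 size of the serialized request, plus one byte for the comma.
    const bytes = encoder.encode(JSON.stringify(request)).length + 1;
    if (bytes > maxBytes) {
      throw new Error(`${request.custom_id} exceeds the byte budget`);
    }
    // Start a new chunk when either limit would be exceeded.
    if (current.length === maxRequests || currentBytes + bytes > maxBytes) {
      chunks.push(current);
      current = [];
      currentBytes = 0;
    }
    current.push(request);
    currentBytes += bytes;
  }
  if (current.length > 0) chunks.push(current);
  return chunks;
}

const sample = Array.from({ length: 5 }, (_, i) => ({
  custom_id: `request-${i + 1}`,
  params: {},
}));
const sizes = chunkRequests(sample, 2).map((chunk) => chunk.length);
console.log(sizes.join(",")); // 2,2,1
```

Each chunk then becomes the `requests` array of its own `create` call.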

---

## Poll for Completion

```typescript
// Reuses `client` and `messageBatch` from "Create a Batch"; polls once a minute
let batch;
while (true) {
  batch = await client.messages.batches.retrieve(messageBatch.id);
  if (batch.processing_status === "ended") break;
  console.log(
    `Status: ${batch.processing_status}, processing: ${batch.request_counts.processing}`,
  );
  await new Promise((resolve) => setTimeout(resolve, 60_000));
}

console.log("Batch complete!");
console.log(`Succeeded: ${batch.request_counts.succeeded}`);
console.log(`Errored: ${batch.request_counts.errored}`);
```
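
The loop above waits a fixed 60 seconds and has no upper bound. A possible variant, sketched here, uses capped exponential backoff and a deadline. `waitForBatch` is a hypothetical helper, and the default timings (5 s initial delay, 60 s cap, 25 h timeout) are assumptions rather than API requirements.

```typescript
// Hypothetical helper, not part of @anthropic-ai/sdk.
// Calls `retrieve` until the batch has ended or the deadline would be passed.
async function waitForBatch<T extends { processing_status: string }>(
  retrieve: () => Promise<T>,
  initialMs = 5_000, // Assumption: short first wait for small batches
  maxMs = 60_000, // Assumption: cap on the delay between polls
  timeoutMs = 25 * 60 * 60 * 1000, // Assumption: 24 h limit plus a margin
): Promise<T> {
  const deadline = Date.now() + timeoutMs;
  let delay = initialMs;

  while (true) {
    const current = await retrieve();
    if (current.processing_status === "ended") return current;

    // Give up if the next wait would run past the deadline.
    if (Date.now() + delay > deadline) {
      throw new Error(`Timed out in status ${current.processing_status}`);
    }
    await new Promise((resolve) => setTimeout(resolve, delay));
    delay = Math.min(delay * 2, maxMs);
  }
}
```

Pass the SDK call as the callback: `await waitForBatch(() => client.messages.batches.retrieve(messageBatch.id))`. A timeout only stops the local wait; the batch itself keeps running.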

---

## Retrieve Results

```typescript
// Result order isn't guaranteed to match request order; match on custom_id
for await (const result of await client.messages.batches.results(
  messageBatch.id,
)) {
  switch (result.result.type) {
    case "succeeded":
      for (const block of result.result.message.content) {
        if (block.type === "text") {
          console.log(`[${result.custom_id}] ${block.text.slice(0, 100)}`);
        }
      }
      break;
    case "errored": {
      const apiError = result.result.error.error;
      if (apiError.type === "invalid_request_error") {
        console.log(`[${result.custom_id}] Validation error - fix and retry`);
      } else {
        console.log(`[${result.custom_id}] Server error - safe to retry`);
      }
      break;
    }
    case "canceled":
      console.log(`[${result.custom_id}] Canceled`);
      break;
    case "expired":
      console.log(`[${result.custom_id}] Expired - resubmit`);
      break;
  }
}
```
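
To act on these outcomes, results can be joined back to the original requests by `custom_id`. This is a minimal sketch: `selectRetries` is a hypothetical helper, the types are simplified stand-ins for the SDK's, and the policy (resubmit expired requests and non-validation errors, leave canceled ones alone) is an assumption to adjust for your workload.

```typescript
// Simplified stand-in for the SDK's result union (assumption: only these fields matter here).
type Outcome =
  | { type: "succeeded" | "canceled" | "expired" }
  | { type: "errored"; error: { error: { type: string } } };

interface BatchResult {
  custom_id: string;
  result: Outcome;
}

// Hypothetical helper: splits failed requests into "resubmit" and "fix first".
function selectRetries<R extends { custom_id: string }>(
  requests: R[],
  results: BatchResult[],
): { retry: R[]; needsFix: R[] } {
  const byId = new Map(requests.map((r): [string, R] => [r.custom_id, r]));
  const retry: R[] = [];
  const needsFix: R[] = [];

  for (const { custom_id, result } of results) {
    const request = byId.get(custom_id);
    if (!request) continue; // Result doesn't belong to this request list
    if (result.type === "expired") {
      retry.push(request);
    } else if (result.type === "errored") {
      // Assumption: anything other than a validation error is worth one retry.
      const invalid = result.error.error.type === "invalid_request_error";
      (invalid ? needsFix : retry).push(request);
    }
  }
  return { retry, needsFix };
}

const { retry, needsFix } = selectRetries(
  [{ custom_id: "request-1" }, { custom_id: "request-2" }],
  [
    { custom_id: "request-2", result: { type: "expired" } },
    { custom_id: "request-1", result: { type: "succeeded" } },
  ],
);
console.log(retry.length, needsFix.length); // 1 0
```

The `retry` list can be submitted as a new batch; `needsFix` entries would fail the same way until their `params` change.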

---

## Cancel a Batch

```typescript
const cancelled = await client.messages.batches.cancel(messageBatch.id);
console.log(`Status: ${cancelled.processing_status}`); // "canceling"
```
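
Requests processed before the cancellation took effect may still have results, so it can be useful to wait for `ended` before reading them. A minimal sketch follows; `cancelAndWait`, `BatchesApi`, and `BatchSnapshot` are hypothetical names covering only the calls and fields used here, and the 10-second poll interval is an assumption.

```typescript
// Hypothetical, narrowed view of a batch object.
interface BatchSnapshot {
  processing_status: string;
  request_counts: { succeeded: number; canceled: number };
}

// Hypothetical, narrowed view of client.messages.batches.
interface BatchesApi {
  cancel(id: string): PromiseLike<BatchSnapshot>;
  retrieve(id: string): PromiseLike<BatchSnapshot>;
}

// Hypothetical helper: requests cancellation, then polls until the batch has ended.
async function cancelAndWait(
  batches: BatchesApi,
  id: string,
  pollMs = 10_000, // Assumption: not an API requirement
): Promise<BatchSnapshot> {
  let snapshot = await batches.cancel(id);
  while (snapshot.processing_status !== "ended") {
    await new Promise((resolve) => setTimeout(resolve, pollMs));
    snapshot = await batches.retrieve(id);
  }
  return snapshot;
}
```

Call it as `await cancelAndWait(client.messages.batches, messageBatch.id)`, then read the results as usual; `request_counts` shows how many requests succeeded and how many were canceled.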
