# Files API - TypeScript

The Files API uploads files for use in Messages API requests. Reference files via `file_id` in content blocks, avoiding re-uploads across multiple API calls.

The Files API is out of beta: use `client.files` with no beta header. This requires SDK 0.119.0 or later. `shared/beta-header-migration.md` explains how to migrate older code off `files-api-2025-04-14`.

## Key Facts

- Maximum file size: 500 MB
- Total storage: 1 TB per organization
- Files persist until deleted or until their optional expiry
- File operations (upload, list, delete) are free; content used in messages is billed as input tokens
- Not available on Amazon Bedrock or Google Vertex AI
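
A local size check can catch an oversized file before you start a long upload. A minimal sketch: `fitsUploadLimit` is a hypothetical helper (not part of the SDK), and it assumes 500 MB means 500,000,000 bytes, the stricter reading.

```typescript
// Assumption: 500 MB is read as decimal megabytes (500 * 1000 * 1000 bytes).
const MAX_FILE_BYTES = 500 * 1000 * 1000;

// Hypothetical helper: true if a file of this size is within the per-file limit.
function fitsUploadLimit(sizeBytes: number): boolean {
  return sizeBytes <= MAX_FILE_BYTES;
}

console.log(fitsUploadLimit(2_000_000)); // true
console.log(fitsUploadLimit(600_000_000)); // false
```

To get the size of a file on disk, use `(await fs.promises.stat("report.pdf")).size`.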

---

## Upload a File

```typescript
import Anthropic, { toFile } from "@anthropic-ai/sdk";
import fs from "fs";

const client = new Anthropic();

const uploaded = await client.files.upload({
  // The second argument is the filename; `undefined` infers it from the stream's path.
  file: await toFile(fs.createReadStream("report.pdf"), undefined, {
    type: "application/pdf",
  }),
});

console.log(`File ID: ${uploaded.id}`);
console.log(`Size: ${uploaded.size_bytes} bytes`);
```

### Set an Expiry

`expires_in_seconds` sets when a file expires: a whole number of seconds from 3,600 (1 hour) to 7,776,000 (90 days), counted from the upload. The expiry can't be changed after upload.

```typescript
const temporary = await client.files.upload({
  file: await toFile(fs.createReadStream("report.pdf"), undefined, {
    type: "application/pdf",
  }),
  expires_in_seconds: 86400, // 24 hours
});
console.log(`Expires at: ${temporary.expires_at}`);
```
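
Since the value is fixed at upload, it can be worth computing and range-checking it first. A small sketch: `expirySeconds` is a hypothetical helper (not part of the SDK), and it assumes both bounds are inclusive.

```typescript
const MIN_EXPIRY_SECONDS = 3_600; // 1 hour
const MAX_EXPIRY_SECONDS = 7_776_000; // 90 days

// Hypothetical helper: converts hours to a whole number of seconds.
// Assumption: both bounds are inclusive.
function expirySeconds(hours: number): number {
  const seconds = Math.round(hours * 3_600);
  // Written as a negated range check so NaN is rejected too.
  if (!(seconds >= MIN_EXPIRY_SECONDS && seconds <= MAX_EXPIRY_SECONDS)) {
    throw new RangeError(`expires_in_seconds out of range: ${seconds}`);
  }
  return seconds;
}

console.log(expirySeconds(24)); // 86400
```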

With `client.files` and no beta header, as here, `expires_at` is `null` for a file with no expiry. Requests that send `files-api-2025-04-14` get the field back only when an expiry is set. A message that references an expired file fails. Expiry isn't a guaranteed-deletion control: before relying on it for data handling, read the File expiration section of `https://platform.claude.com/docs/en/build-with-claude/files.md`.
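
If you store file IDs for reuse, one option is to check `expires_at` before sending a message and re-upload when the file has expired. A minimal sketch: `isExpired` is a hypothetical helper (not part of the SDK), and it assumes `expires_at` is an ISO 8601 timestamp string.

```typescript
// Hypothetical helper. Assumption: expires_at is an ISO 8601 timestamp string.
function isExpired(
  file: { expires_at?: string | null },
  now: Date = new Date(),
): boolean {
  // `== null` covers both null (no beta header) and a missing field (beta header).
  if (file.expires_at == null) return false;
  return new Date(file.expires_at).getTime() <= now.getTime();
}

console.log(isExpired({ expires_at: null })); // false
console.log(isExpired({ expires_at: "2020-01-01T00:00:00Z" })); // true
```

The check uses the local clock, and a file can expire between the check and the request, so still handle the request error.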

---

## Use a File in Messages

### PDF / Text Document

```typescript
const response = await client.messages.create({
  model: "claude-opus-5-6",
  max_tokens: 16000,
  messages: [
    {
      role: "user",
      content: [
        { type: "text", text: "Summarize the key findings in this report." },
        {
          type: "document",
          source: { type: "file", file_id: uploaded.id }, // ID returned by the upload
          title: "Q4 Report", // optional
          citations: { enabled: true }, // optional
        },
      ],
    },
  ],
});

for (const block of response.content) {
  if (block.type === "text") console.log(block.text);
}
```
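
The loop above prints only the text. With citations enabled, text blocks can also carry the passages they cite. A minimal sketch of collecting them: `citedPassages` and `BlockLike` are hypothetical names (not part of the SDK), and the type assumes each citation has a `cited_text` string.

```typescript
// Hypothetical, trimmed-down shape of a response content block.
// Assumption: each citation exposes the quoted passage as `cited_text`.
type BlockLike = {
  type: string;
  citations?: { cited_text: string }[] | null;
};

// Hypothetical helper: returns the cited passages in response order.
function citedPassages(content: BlockLike[]): string[] {
  const passages: string[] = [];
  for (const block of content) {
    if (block.type !== "text") continue;
    // Text blocks that cite nothing have no citations to add.
    for (const citation of block.citations ?? []) {
      passages.push(citation.cited_text);
    }
  }
  return passages;
}
```

Call it as `citedPassages(response.content)`.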

---

## Manage Files

### List Files

```typescript
for await (const f of client.files.list()) {
  console.log(`${f.id}: ${f.filename} (${f.size_bytes} bytes)`);
}
```
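
The same iteration can give a rough view of usage against the 1 TB limit. A sketch: `storageUsed` is a hypothetical helper (not part of the SDK), it assumes 1 TB means 10^12 bytes, and the listing may not include every file that counts toward the organization's total.

```typescript
// Assumption: 1 TB is read as 10^12 bytes.
const STORAGE_LIMIT_BYTES = 1_000_000_000_000;

// Hypothetical helper: sums size_bytes over every listed file.
async function storageUsed(
  files: AsyncIterable<{ size_bytes: number }>,
): Promise<{ bytes: number; fraction: number }> {
  let bytes = 0;
  for await (const f of files) bytes += f.size_bytes;
  return { bytes, fraction: bytes / STORAGE_LIMIT_BYTES };
}
```

Call it as `await storageUsed(client.files.list())`.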

### Get File Metadata

```typescript
const meta = await client.files.retrieveMetadata("file_011CNha8iCJcU1wXNR6q4V8w");
console.log(meta.filename, meta.size_bytes);
```

### Delete a File

```typescript
await client.files.delete("file_011CNha8iCJcU1wXNR6q4V8w");
```
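
Files persist until deleted or expired, so a file needed for a single task is easy to leave behind when a request throws. One way to handle that is to delete in a `finally` block. In this sketch, `withTemporaryFile` and its three callbacks are hypothetical names (not part of the SDK).

```typescript
// Hypothetical helper: uploads a file, runs `use` with its ID, then deletes it.
async function withTemporaryFile<T>(
  upload: () => Promise<{ id: string }>,
  remove: (id: string) => Promise<unknown>,
  use: (id: string) => Promise<T>,
): Promise<T> {
  const { id } = await upload();
  try {
    // `await` here so the delete runs only after `use` has settled.
    return await use(id);
  } finally {
    await remove(id); // runs whether `use` resolved or threw
  }
}
```

Wrap `client.files.upload(...)` for `upload` and pass `(id) => client.files.delete(id)` for `remove`. A process crash skips the `finally` block, so setting `expires_in_seconds` as well can serve as a fallback.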

### Download a File

```typescript
const response = await client.files.download("file_011CNha8iCJcU1wXNR6q4V8w");
const content = Buffer.from(await response.arrayBuffer());
await fs.promises.writeFile("output.txt", content);
```
