# OpenTelemetry Tracing - TypeScript

Code for the steps in `shared/opentelemetry.md`. Read that file first: it covers what to check before adding tracing, the install table, the option table, content modes, API tracing and its destinations, and the span reference.

## Register a tracer provider

This example prints each span to the console. Register the tracer provider before the first call that should be traced.

```typescript
import Anthropic from "@anthropic-ai/sdk";
import { context, propagation, trace } from "@opentelemetry/api";
import { AsyncLocalStorageContextManager } from "@opentelemetry/context-async-hooks";
import {
  CompositePropagator,
  W3CBaggagePropagator,
  W3CTraceContextPropagator,
} from "@opentelemetry/core";
import {
  ConsoleSpanExporter,
  SimpleSpanProcessor,
  TracerProvider,
} from "@opentelemetry/sdk-trace";

const provider = new TracerProvider({
  spanProcessors: [new SimpleSpanProcessor({ exporter: new ConsoleSpanExporter() })],
});
trace.setGlobalTracerProvider(provider);
// The context manager lets SDK spans nest under your spans.
context.setGlobalContextManager(new AsyncLocalStorageContextManager());
// TracerProvider registers no propagator. The SDK uses the one registered here
// to send the traceparent and baggage headers.
propagation.setGlobalPropagator(
  new CompositePropagator({
    propagators: [new W3CTraceContextPropagator(), new W3CBaggagePropagator()],
  }),
);

const client = new Anthropic();
const message = await client.messages.create({
  model: "claude-opus-5-6",
  max_tokens: 1024,
  messages: [{ role: "user", content: "Hello, Claude" }],
});
```
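
To check that the propagator took effect, one option is to log the trace headers on each outgoing request. This is a minimal sketch: `logTraceHeaders` and the `Fetch` alias are hypothetical names, and it assumes the SDK passes its headers in the `init` argument of a custom `fetch`.

```typescript
// Hypothetical alias for the standard fetch signature.
type Fetch = (input: string | URL | Request, init?: RequestInit) => Promise<Response>;

// Hypothetical helper: logs the trace headers, then forwards the request unchanged.
// Assumption: the headers arrive in `init.headers`, not on a Request object.
function logTraceHeaders(inner: Fetch, log: (line: string) => void = console.log): Fetch {
  return (input, init) => {
    // Headers accepts a plain object, an array of pairs, or another Headers instance.
    const headers = new Headers(init?.headers);
    for (const name of ["traceparent", "baggage"]) {
      log(`${name}: ${headers.get(name) ?? "(not set)"}`);
    }
    return inner(input, init);
  };
}
```

Pass it as `new Anthropic({ fetch: logTraceHeaders(fetch) })` while debugging. A missing `traceparent` suggests that no propagator is registered; `baggage` is normally absent until the active context carries baggage entries.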

## Configure the SDK

```typescript
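import Anthropic from "@anthropic-ai/sdk";

// `provider` is the TracerProvider from "Register a tracer provider".
const client = new Anthropic({
  openTelemetry: { tracerProvider: provider, traces: { contentMode: "content" } },
});
const quietClient = new Anthropic({ openTelemetry: false });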

// Conversation ID in the request options of one call.
const message = await client.messages.create(
  { model: "claude-opus-5-6", max_tokens: 1024, messages: [{ role: "user", content: "Hello, Claude" }] },
  { openTelemetry: { conversationId: "conv_42" } },
);
```
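
The conversation ID above is set per call, so each turn of a multi-turn exchange has to pass it again. A small helper can keep that consistent. In this sketch, `conversationOptions` and `BaseOptions` are hypothetical names, and `BaseOptions` lists only two request options as an example.

```typescript
// Hypothetical subset of the per-request options; extend it as needed.
interface BaseOptions {
  timeout?: number;
  maxRetries?: number;
}

// Hypothetical helper: copies `base` and adds the conversation ID without mutating the input.
function conversationOptions(conversationId: string, base: BaseOptions = {}) {
  return { ...base, openTelemetry: { conversationId } };
}

// Build the options once and reuse them for every turn of the conversation.
const turnOptions = conversationOptions("conv_42", { maxRetries: 2 });
```

Pass `turnOptions` as the second argument of each `client.messages.create` call in that conversation.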

## Connect API spans to your own traces

Call the SDK from inside one of your own spans so that your span contains the SDK span, which in turn contains the API span. The nesting requires a registered context manager.

```typescript
import { trace } from "@opentelemetry/api";

const tracer = trace.getTracer("my-service");

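// `client` is an Anthropic client and `session` is an existing session.
await tracer.startActiveSpan("summarize_issues", async (span) => {
  try {
    await client.beta.sessions.events.send(session.id, {
      events: [{ type: "user.message", content: [{ type: "text", text: "Summarize the open issues" }] }],
    });
  } finally {
    // startActiveSpan does not end the span, so end it even if the call throws.
    span.end();
  }
});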
```
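
The nesting works because the active span is kept in async-local storage, which survives `await`. The toy model below sketches that idea with Node's `AsyncLocalStorage`. It is not the OpenTelemetry implementation: `ToySpan`, `withToySpan`, and the `sdk_request` span name are hypothetical.

```typescript
import { AsyncLocalStorage } from "node:async_hooks";

// Hypothetical stand-in for a span: only a name and its parent's name.
interface ToySpan {
  name: string;
  parent?: string;
}

const activeSpan = new AsyncLocalStorage<ToySpan>();
const started: ToySpan[] = [];

// Hypothetical helper: uses the active span as the parent, then makes the new span active inside `fn`.
function withToySpan<T>(name: string, fn: () => T): T {
  const span: ToySpan = { name, parent: activeSpan.getStore()?.name };
  started.push(span);
  return activeSpan.run(span, fn);
}

const done = withToySpan("summarize_issues", async () => {
  await Promise.resolve();
  // The outer span is still active after the await, so it becomes the parent.
  withToySpan("sdk_request", () => undefined);
});
```

A span started outside the callback finds no active span and has no parent.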

Without the SDK (raw HTTP or another client), inject the active span's trace context into the request headers:

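`new W3CTraceContextPropagator().inject(context.active(), headers, defaultTextMapSetter)`

`W3CTraceContextPropagator` comes from `@opentelemetry/core`; `context` and `defaultTextMapSetter` come from `@opentelemetry/api`. `headers` must be a plain object, because `defaultTextMapSetter` assigns each header as a property.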
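
The injected `traceparent` value follows the W3C Trace Context format `version-traceid-parentid-flags`. This dependency-free sketch builds that value to show its shape; `formatTraceparent` is a hypothetical name and the IDs are sample values. Prefer the propagator in real code, since it also writes `tracestate` when the span context has one.

```typescript
// Hypothetical helper: builds a version 00 traceparent value, or undefined for invalid IDs.
function formatTraceparent(traceId: string, spanId: string, sampled: boolean): string | undefined {
  // IDs are lowercase hex (32 and 16 characters) and must not be all zeros.
  const validTraceId = /^[0-9a-f]{32}$/.test(traceId) && !/^0+$/.test(traceId);
  const validSpanId = /^[0-9a-f]{16}$/.test(spanId) && !/^0+$/.test(spanId);
  if (!validTraceId || !validSpanId) return undefined;
  // The lowest bit of the flags byte is the sampled flag.
  return `00-${traceId}-${spanId}-${sampled ? "01" : "00"}`;
}

// Sample IDs; real ones come from the active span's context.
const requestHeaders: Record<string, string> = { "content-type": "application/json" };
const traceparent = formatTraceparent("4bf92f3577b34da6a3ce929d0e0e4736", "00f067aa0ba902b7", true);
if (traceparent) requestHeaders["traceparent"] = traceparent;
// traceparent: 00-4bf92f3577b34da6a3ce929d0e0e4736-00f067aa0ba902b7-01
```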

After the SDK setup, offer to set up Claude API tracing when `shared/opentelemetry.md` -> SDK tracing vs API tracing calls for it, unless you have already offered.
