# Streaming - TypeScript

## Quick Start

```typescript
import Anthropic from "@anthropic-ai/sdk";

const client = new Anthropic();

const stream = client.messages.stream({
  model: "claude-opus-5-6",
  max_tokens: 64000,
  messages: [{ role: "user", content: "Write a story" }],
});

for await (const event of stream) {
  if (
    event.type === "content_block_delta" &&
    event.delta.type === "text_delta"
  ) {
    process.stdout.write(event.delta.text);
  }
}
```

---

## Handling Different Content Types

> **Fable / Mythos 5/5.1/5.2 / Opus 4.6+ / Sonnet 4.6+:** Use `thinking: {type: "adaptive"}`. On Opus 5+ and Sonnet 5+, omitting `thinking` entirely also gives you adaptive thinking. Claude Opus 5.6, Claude Sonnet 5.6, and Claude Opus 5.5 accept no other setting: `disabled` and `budget_tokens` both return a 400 error. On Claude Opus 5.6 and Claude Sonnet 5.6, a thinking summary arrives only when its thinking block finishes. On older models, use `thinking: {type: "enabled", budget_tokens: N}` instead.

```typescript
import Anthropic from "@anthropic-ai/sdk";

const client = new Anthropic();

const stream = client.messages.stream({
  model: "claude-opus-5-6",
  max_tokens: 64000,
  // Summaries are opt-in: display defaults to omitted (empty thinking text) on
  // Fable 5/5.1/5.2, Mythos 5/5.1/5.2, Opus 4.7+, and Sonnet 5+.
  thinking: { type: "adaptive", display: "summarized" },
  messages: [{ role: "user", content: "Analyze this problem" }],
});

for await (const event of stream) {
  switch (event.type) {
    case "content_block_start":
      switch (event.content_block.type) {
        case "thinking":
          console.log("\n[Thinking...]");
          break;
        case "text":
          console.log("\n[Response:]");
          break;
      }
      break;
    case "content_block_delta":
      switch (event.delta.type) {
        case "thinking_delta":
          process.stdout.write(event.delta.thinking);
          break;
        case "text_delta":
          process.stdout.write(event.delta.text);
          break;
      }
      break;
  }
}
```
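
If one code path serves both newer and older models, the `thinking` choice can live in a single helper. This is a minimal sketch: `thinkingConfig` and `supportsAdaptive` are hypothetical names, spending half of `max_tokens` on thinking is an arbitrary choice, and it assumes your adaptive models accept `display: "summarized"`.

```typescript
type ThinkingConfig =
  | { type: "adaptive"; display: "summarized" }
  | { type: "enabled"; budget_tokens: number };

// Hypothetical helper: the caller decides supportsAdaptive from its model list.
function thinkingConfig(supportsAdaptive: boolean, maxTokens: number): ThinkingConfig {
  if (supportsAdaptive) {
    // Assumption: the model accepts display: "summarized".
    return { type: "adaptive", display: "summarized" };
  }
  // Assumption: half of max_tokens goes to thinking, which also keeps the
  // budget below max_tokens.
  const budget = Math.floor(maxTokens / 2);
  if (budget < 1024) {
    throw new RangeError("budget_tokens must be at least 1024; raise max_tokens");
  }
  return { type: "enabled", budget_tokens: budget };
}
```

Pass the result as the request's `thinking` field; the event loop is the same for both settings.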

---

## Streaming with Tool Use (Tool Runner)

Use the tool runner with `stream: true`. The outer loop iterates over the runner's turns (one message each); the inner loop processes the stream events for that turn. Set `eager_input_streaming: true` on the tool. Without it, the API buffers each tool-input parameter and `input_json_delta` arrives in one burst at the end (default rule: `shared/tool-use-concepts.md` -> Eager input streaming). Before `@anthropic-ai/sdk` 0.136.0, spread the flag onto the returned tool: `{ ...betaZodTool({...}), eager_input_streaming: true }`. On 0.136.0 and later, pass it as an option:

```typescript
import Anthropic from "@anthropic-ai/sdk";
import { betaZodTool } from "@anthropic-ai/sdk/helpers/beta/zod";
import { z } from "zod";

const client = new Anthropic();

const getWeather = betaZodTool({
  name: "get_weather",
  description: "Get current weather for a location",
  inputSchema: z.object({
    location: z.string().describe("City and state, e.g., San Francisco, CA"),
  }),
  run: async ({ location }) => `72°F and sunny in ${location}`,
  eager_input_streaming: true, // stream tool input as it is generated
});

let runner = client.beta.messages.toolRunner({
  model: "claude-opus-5-6",
  max_tokens: 64000,
  tools: [getWeather],
  messages: [
    { role: "user", content: "What's the weather in Paris and London?" },
  ],
  stream: true,
});

// With eager input streaming, the SDK parses each tool input when its block
// closes. The runner validates it against the Zod schema and never calls
// run() on input that fails; JSON it cannot parse at all rejects the
// iteration.
//
// Re-issue the turn for unparseable JSON and for a connection dropped
// mid-stream (neither is an APIError), with a cap on consecutive failures.
// API errors are rethrown. A consumed runner cannot be iterated again, so the
// retry builds a new one from runner.params. That holds the conversation so
// far (the failed turn was never appended), so completed tool calls are not
// re-run.
//
// Check stop_reason after each turn (max_tokens with a tool_use, refusal,
// schema_enforcement_failed); releases before 0.121.0 run that turn's tools
// regardless of stop_reason.
class TruncatedToolInput extends Error {}

for (let attempt = 0; ; attempt++) {
  try {
    // Outer loop: each tool runner iteration
    for await (const messageStream of runner) {
      // Inner loop: stream events for this iteration
      for await (const event of messageStream) {
        switch (event.type) {
          case "content_block_delta":
            switch (event.delta.type) {
              case "text_delta":
                process.stdout.write(event.delta.text);
                break;
              case "input_json_delta":
                // Tool input fragment - arrives immediately with eager streaming
                process.stdout.write(event.delta.partial_json);
                break;
            }
            break;
        }
      }
      const message = await messageStream.finalMessage();
      attempt = 0; // the turn completed; the cap is on consecutive failures
      // A truncated tool input can still pass schema validation, so stop
      // before the runner executes it; a refusal can cut a tool_use off
      // mid-input, so never run that turn's tools. From 0.121.0 the runner
      // resumes pause_turn itself: see tool-use.md -> Server tools.
      const hasToolUse = message.content.some((b) => b.type === "tool_use");
      if (message.stop_reason === "refusal") break;
      // After a fallback, an end_turn can still hold the refused model's call.
      if (hasToolUse && message.stop_reason === "end_turn") break;
      if (hasToolUse && message.stop_reason !== "tool_use" && message.stop_reason !== "pause_turn") {
        throw new TruncatedToolInput(`tool input cut off by ${message.stop_reason}`);
      }
      if ((message.stop_reason as string) === "schema_enforcement_failed") {
        throw new TruncatedToolInput("output never matched the schema");
      }
      // max_tokens on a plain text answer just ends the loop with the
      // truncated text; the runner returns it as the final message.
    }
    break;
  } catch (err) {
    if (err instanceof Anthropic.APIError || err instanceof TruncatedToolInput || attempt >= 2) {
      throw err;
    }
    console.error("tool input unparseable or connection dropped, re-issuing the turn");
    runner = client.beta.messages.toolRunner({ ...runner.params });
  }
}
```
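
The `stop_reason` checks in the loop above depend only on the stop reason and on whether the turn holds a `tool_use` block, so they can be pulled into a pure function and unit-tested without the API. A minimal sketch, with `classifyTurn` and `TurnAction` as hypothetical names:

```typescript
// Hypothetical labels: "continue" lets the runner proceed, "stop" ends the
// loop without running the turn's tools, "fail" means throw.
type TurnAction = "continue" | "stop" | "fail";

function classifyTurn(stopReason: string | null, hasToolUse: boolean): TurnAction {
  // A refusal can cut a tool_use off mid-input.
  if (stopReason === "refusal") return "stop";
  // After a fallback, an end_turn can still hold the refused model's call.
  if (hasToolUse && stopReason === "end_turn") return "stop";
  // Any other stop on a tool call (e.g. max_tokens) may have truncated its input.
  if (hasToolUse && stopReason !== "tool_use" && stopReason !== "pause_turn") return "fail";
  if (stopReason === "schema_enforcement_failed") return "fail";
  // Includes max_tokens on plain text: the runner returns the truncated answer.
  return "continue";
}
```

Order matters: the `end_turn` case must come before the general tool-call check, or it would be reported as a truncated input.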

With `betaZodTool`, the runner validates each tool input against the Zod schema before calling `run`. This catches malformed input (missing or mistyped fields) that the tolerant parser let through. A `betaTool()` JSON-Schema tool is not validated at runtime, so validate inside `run`.

JSON the SDK cannot parse at all rejects the `for await` loop. The `tool_use` block never completed, so there is no `tool_use_id` to answer with an `is_error` result. Instead, wrap the loop, rethrow API errors, and re-issue the turn with a new runner built from `runner.params`, capping consecutive failures.

Check each turn's `stop_reason` after `finalMessage()` (`shared/tool-use-concepts.md` -> Eager input streaming). When the turn carries a tool call, stop on anything but `tool_use` or `pause_turn`: a truncated input can pass schema validation, and releases before 0.121.0 run that turn's tools anyway. Always stop on `refusal` or `schema_enforcement_failed`. A truncated text answer is simply returned. From 0.121.0 the runner resumes `pause_turn` itself (`tool-use.md` -> Server tools with the tool runner).
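
For the unvalidated `betaTool()` case, the check inside `run` can be as small as the sketch below. `parseWeatherInput` and `runGetWeather` are hypothetical names, and it assumes the runner reports an error thrown from `run` back to the model rather than crashing the loop.

```typescript
interface WeatherInput {
  location: string;
}

// Hypothetical hand-written check mirroring the get_weather schema.
function parseWeatherInput(input: unknown): WeatherInput {
  if (typeof input !== "object" || input === null) {
    throw new TypeError("input must be an object");
  }
  const { location } = input as Record<string, unknown>;
  if (typeof location !== "string" || location === "") {
    throw new TypeError("location must be a non-empty string");
  }
  return { location };
}

// Validate first, so no side effect runs on missing or mistyped fields.
// Assumption: the runner turns the thrown error into an error tool result.
async function runGetWeather(input: unknown): Promise<string> {
  const { location } = parseWeatherInput(input);
  return `72°F and sunny in ${location}`;
}
```

A shape check like this cannot detect a string cut short by `max_tokens`, so the `stop_reason` check is still needed.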

---

## Getting the Final Message

```typescript
import Anthropic from "@anthropic-ai/sdk";

const client = new Anthropic();

const stream = client.messages.stream({
  model: "claude-opus-5-6",
  max_tokens: 64000,
  messages: [{ role: "user", content: "Hello" }],
});

for await (const event of stream) {
  // Process events...
}

const finalMessage = await stream.finalMessage();
console.log(`Tokens used: ${finalMessage.usage.output_tokens}`);
```

---

## Streaming to a Browser

The SDK can relay a stream, so you don't need your own wire format. On the server, return `new Response(stream.toReadableStream())`. In the browser, `MessageStream.fromReadableStream(res.body!)` (from `@anthropic-ai/sdk/lib/MessageStream`) rebuilds a stream with `.on("text")` and `finalMessage()`, and needs no API key. The relay forwards every event, including thinking and tool calls; if users shouldn't see those, send only the text.
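
One way to send only the text is to filter the events on the server into a plain byte stream. A minimal sketch for a runtime with the web `ReadableStream` and `TextEncoder` globals (e.g. Node 20+); `textOnlyBody` and `isTextDelta` are hypothetical helpers, not SDK exports.

```typescript
type TextDelta = {
  type: "content_block_delta";
  delta: { type: "text_delta"; text: string };
};

// Hypothetical guard: true only for text deltas, not thinking or tool input.
function isTextDelta(event: { type: string }): event is TextDelta {
  return event.type === "content_block_delta" && (event as TextDelta).delta.type === "text_delta";
}

// Hypothetical helper: turns any event stream into a UTF-8 text body.
function textOnlyBody(events: AsyncIterable<{ type: string }>): ReadableStream<Uint8Array> {
  const encoder = new TextEncoder();
  const iterator = events[Symbol.asyncIterator]();
  return new ReadableStream<Uint8Array>({
    async pull(controller) {
      // Skip events until there is text to enqueue or the source ends.
      for (;;) {
        const result = await iterator.next();
        if (result.done) {
          controller.close();
          return;
        }
        if (isTextDelta(result.value)) {
          controller.enqueue(encoder.encode(result.value.delta.text));
          return;
        }
      }
    },
    async cancel() {
      // The reader cancelled: end iteration so the source can clean up.
      await iterator.return?.();
    },
  });
}
```

Return `new Response(textOnlyBody(stream))` from the handler. The body is now raw text rather than SDK events, so the browser reads `res.body` directly instead of using `MessageStream.fromReadableStream`.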

---

## Stream Event Types

| Event Type            | Description                                  | When it fires                                     |
| --------------------- | -------------------------------------------- | ------------------------------------------------- |
| `message_start`       | Contains message metadata                    | Once at the beginning                             |
| `content_block_start` | New content block beginning                  | When a block (text, thinking, tool_use) starts    |
| `content_block_delta` | Incremental content update                   | For each chunk of a block                         |
| `content_block_stop`  | Content block complete                       | When a block finishes                             |
| `message_delta`       | Message-level updates (`stop_reason`, usage) | After the content blocks, before `message_stop`   |
| `message_stop`        | Message complete                             | Once at the end                                   |
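
To show how these events fit together, here is a simplified sketch that folds them into a result by block `index`. The types are trimmed assumptions covering only text and tool input, and `accumulate` is a hypothetical name; with the SDK, `finalMessage()` already does this job.

```typescript
// Assumption: trimmed event shapes, text and tool input only.
type StreamEvent =
  | { type: "message_start" | "message_stop" }
  | { type: "content_block_start"; index: number; content_block: { type: string } }
  | {
      type: "content_block_delta";
      index: number;
      delta:
        | { type: "text_delta"; text: string }
        | { type: "input_json_delta"; partial_json: string };
    }
  | { type: "content_block_stop"; index: number }
  | { type: "message_delta"; delta: { stop_reason: string | null }; usage: { output_tokens: number } };

interface Block {
  type: string;
  raw: string; // concatenated text or JSON fragments
  input?: unknown; // parsed tool input, set when the block stops
}

// Hypothetical helper: rebuilds blocks, stop reason, and output tokens.
function accumulate(events: StreamEvent[]) {
  const blocks: Block[] = [];
  let stopReason: string | null = null;
  let outputTokens = 0;
  for (const event of events) {
    switch (event.type) {
      case "content_block_start":
        blocks[event.index] = { type: event.content_block.type, raw: "" };
        break;
      case "content_block_delta":
        blocks[event.index].raw +=
          event.delta.type === "text_delta" ? event.delta.text : event.delta.partial_json;
        break;
      case "content_block_stop": {
        // Fragments are not valid JSON on their own; parse once the block closes.
        const block = blocks[event.index];
        if (block.type === "tool_use") block.input = JSON.parse(block.raw || "{}");
        break;
      }
      case "message_delta":
        stopReason = event.delta.stop_reason;
        outputTokens = event.usage.output_tokens; // cumulative, so overwrite
        break;
    }
  }
  return { blocks, stopReason, outputTokens };
}
```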

## Best Practices

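1. **Write deltas immediately** - Use `process.stdout.write()`, which prints each delta as it arrives without the trailing newline `console.log()` adds
2. **Handle partial responses** - If the stream is interrupted, the content received so far is incomplete; catch the error and decide whether to keep the partial text or retry
3. **Track token usage** - The `message_delta` event carries `usage`, including `output_tokens`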
4. **Use `finalMessage()`** - Get the complete `Anthropic.Message` object even when streaming. Don't wrap `.on()` events in `new Promise()` - `finalMessage()` handles all completion/error/abort states internally
5. **Buffer for web UIs** - Consider buffering a few tokens before rendering to avoid excessive DOM updates
6. **Use `stream.on("text", ...)` for deltas** - The `text` event provides just the delta string, simpler than manually filtering `content_block_delta` events
7. **For agentic loops with streaming** - See the [Streaming Manual Loop](./tool-use.md#streaming-manual-loop) section in tool-use.md for combining `stream()` + `finalMessage()` with a tool-use loop
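
Several of these practices (text events, buffering, `finalMessage()`, partial output) can be combined in one small wrapper. A minimal sketch: `renderBuffered`, the `TextStream` interface, and the 40-character threshold are assumptions for illustration, with `TextStream` describing only the two stream methods it uses.

```typescript
// Assumption: the subset of the SDK stream this sketch relies on.
interface TextStream<M> {
  on(event: "text", listener: (delta: string) => void): unknown;
  finalMessage(): Promise<M>;
}

// Hypothetical helper: batches text deltas into fewer render calls.
async function renderBuffered<M>(
  stream: TextStream<M>,
  render: (chunk: string) => void,
  minChars = 40, // arbitrary threshold; tune for your UI
): Promise<M> {
  let pending = "";
  const flush = (): void => {
    if (pending !== "") {
      render(pending);
      pending = "";
    }
  };
  stream.on("text", (delta) => {
    pending += delta;
    if (pending.length >= minChars) flush();
  });
  try {
    return await stream.finalMessage();
  } finally {
    // Runs on success and on error, so buffered partial text is not lost.
    flush();
  }
}
```

A size threshold keeps the sketch deterministic; a browser UI might flush once per animation frame instead.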

## Raw SSE Format

If you call the API over raw HTTP instead of an SDK, the response is a stream of Server-Sent Events (SSE):

```
event: message_start
data: {"type":"message_start","message":{"id":"msg_...","type":"message",...}}

event: content_block_start
data: {"type":"content_block_start","index":0,"content_block":{"type":"text","text":""}}

event: content_block_delta
data: {"type":"content_block_delta","index":0,"delta":{"type":"text_delta","text":"Hello"}}

event: content_block_stop
data: {"type":"content_block_stop","index":0}

event: message_delta
data: {"type":"message_delta","delta":{"stop_reason":"end_turn"},"usage":{"output_tokens":12}}

event: message_stop
data: {"type":"message_stop"}
```
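
Network chunks do not line up with event boundaries, so a raw client has to buffer until it sees the blank line that ends each event. A minimal sketch, not a full SSE implementation: `createSseParser` is a hypothetical name, and it assumes `\n` line endings, already-decoded text, and JSON in every `data:` field.

```typescript
// Hypothetical incremental parser: feed it decoded text chunks in order.
function createSseParser(onEvent: (name: string, data: unknown) => void) {
  let buffer = "";
  return (chunk: string): void => {
    buffer += chunk;
    let end: number;
    // A blank line terminates an event; an incomplete tail stays buffered.
    // Assumption: "\n" line endings only.
    while ((end = buffer.indexOf("\n\n")) !== -1) {
      const frame = buffer.slice(0, end);
      buffer = buffer.slice(end + 2);
      let name = "message"; // SSE default when there is no event: line
      const data: string[] = [];
      for (const line of frame.split("\n")) {
        if (line.startsWith("event:")) name = line.slice("event:".length).trim();
        else if (line.startsWith("data:")) data.push(line.slice("data:".length).trimStart());
      }
      // Assumption: every data payload is JSON.
      if (data.length > 0) onEvent(name, JSON.parse(data.join("\n")));
    }
  };
}
```

Decode the response bytes with a streaming decoder (e.g. `decoder.decode(bytes, { stream: true })`) so a multi-byte character split across chunks survives, and have `onEvent` ignore event names it does not recognize.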
