# Managed Agents - TypeScript

> **Bindings not shown here:** This README covers the most common managed-agents flows for TypeScript. If you need a class, method, namespace, field, or behavior that isn't shown, fetch the TypeScript SDK repo **or the relevant docs page** from `shared/live-sources.md` rather than guess. Do not extrapolate from cURL shapes or another language's SDK.

> **Agents are persistent - create once, reference by ID.** Store the agent ID returned by `agents.create` and pass it to every subsequent `sessions.create`; do not call `agents.create` in the request path. **Recommended:** define agents and environments as version-controlled files synced with `ant apply` - see `shared/anthropic-cli.md` (its live-docs URL is in `shared/live-sources.md`). The CLI owns the control plane (create/update); your code owns the data plane (sessions with the stored ID). The examples below show in-code creation for when you must provision programmatically; in production the create call belongs in setup, not in the request path.

## Installation

```bash
npm install @anthropic-ai/sdk
```

## Client Initialization

```typescript
import Anthropic from "@anthropic-ai/sdk";

// Default - resolves credentials from the environment:
// ANTHROPIC_API_KEY, or ANTHROPIC_AUTH_TOKEN, or an `ant auth login` profile.
// Prefer this for local dev; don't hardcode a key.
const client = new Anthropic();

// Explicit API key (only when you must inject a specific key)
const client = new Anthropic({ apiKey: "your-api-key" });
```

---

## Create an Environment

```typescript
const environment = await client.beta.environments.create(
  {
    name: "my-dev-env",
    config: {
      type: "cloud",
      networking: { type: "limited", allow_package_managers: true, allow_mcp_servers: true },
    },
  },
);
console.log(environment.id); // env_...
```

---

## Create an Agent (required first step)

> Warning: **A session needs an agent that already exists.** `model`/`system`/`tools` are set on the agent object; a session can override them for that session only, with the `agent_with_overrides` form of `agent` (`shared/managed-agents-core.md` § Override agent configuration for a session). Always start with `agents.create()` - the session takes `agent: agent.id` or `agent: { type: "agent", id: agent.id, version: agent.version }`.

### Minimal

The examples on this page turn both web tools off. Set `enabled` to true on `web_fetch` / `web_search` only when the job as described needs the web (for a general-purpose or open-ended job, leave them off and tell the user how to switch them on) - see `shared/managed-agents-tools.md` § Agent Toolset.

The examples also set the `auto` permission policy, under which a call can pause for your approval - the event loop under Stream Events answers it. When nobody is watching the run, answer `deny`; never answer `allow` to every paused call.

```typescript
// 1. Create the agent (reusable, versioned)
const agent = await client.beta.agents.create(
  {
    name: "Coding Assistant",
    model: "claude-opus-5-6",
    tools: [
      {
        type: "agent_toolset_20260401",
        default_config: { enabled: true, permission_policy: { type: "auto" } },
        configs: [
          { name: "web_fetch", enabled: false },
          { name: "web_search", enabled: false },
        ],
      },
    ],
  },
);

// 2. Start a session
const session = await client.beta.sessions.create(
  {
    agent: { type: "agent", id: agent.id, version: agent.version },
    environment_id: environment.id,
    async_tools: { type: "enabled" },
  },
);
console.log(session.id, session.status);
console.log(`Trace: https://platform.claude.com/workspaces/default/agents/sessions/${session.id}`); // swap 'default' for your workspace ID if the API key is not in the Default workspace
```
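
Because the `auto` policy can pause a call, the event loop under Stream Events needs an `approve()` function that you write. A minimal sketch of one that denies when unattended, assuming a hypothetical `makeApprove` factory and `AskPerson` hook (neither is part of the SDK) and a simplified `PausedCall` type in place of the SDK's event types:

```typescript
// Simplified stand-in for a tool-use event: only the fields a reviewer needs.
type PausedCall = { id: string; name: string; input: unknown };

// Hypothetical hook: shows the call to a person and resolves to their answer.
type AskPerson = (call: PausedCall) => Promise<boolean>;

// Hypothetical factory for approve(). With nobody to ask, every paused call is denied.
function makeApprove(askPerson?: AskPerson) {
  return async (call: PausedCall): Promise<boolean> => {
    if (!askPerson) return false; // unattended run: deny
    try {
      return await askPerson(call);
    } catch {
      return false; // a prompt that failed is not consent
    }
  };
}

const approve = makeApprove(); // unattended; pass a prompt function when someone is watching
```

Denying is the fallback on every path, so a missing or broken prompt never turns into an `allow`.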

### With system prompt and custom tools

```typescript
const agent = await client.beta.agents.create(
  {
    name: "Code Reviewer",
    model: "claude-opus-5-6",
    system: "You are a senior code reviewer.",
    tools: [
      {
        type: "agent_toolset_20260401",
        default_config: { enabled: true, permission_policy: { type: "auto" } },
        configs: [
          { name: "web_fetch", enabled: false },
          { name: "web_search", enabled: false },
        ],
      },
      {
        type: "custom",
        name: "run_tests",
        description: "Run the test suite",
        input_schema: {
          type: "object",
          properties: {
            test_path: { type: "string", description: "Path to test file" },
          },
          required: ["test_path"],
        },
        permission_policy: { type: "auto" },
      },
    ],
  },
);

const session = await client.beta.sessions.create(
  {
    agent: { type: "agent", id: agent.id, version: agent.version },
    environment_id: environment.id,
    async_tools: { type: "enabled" },
    title: "Code review session",
    resources: [
      {
        type: "github_repository",
        url: "https://github.com/owner/repo",
        mount_path: "/workspace/repo",
        authorization_token: process.env.GITHUB_TOKEN,
        checkout: { type: "branch", name: "main" },
      },
    ],
  },
);
```
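
In production, `agents.create` runs once in setup and the request path only loads the stored IDs. One way to sketch that, assuming the hypothetical environment variables `AGENT_ID`, `AGENT_VERSION` and `ENVIRONMENT_ID`, a hypothetical `sessionTarget` helper, and that `agent.version` is an integer (check the SDK type):

```typescript
// Hypothetical helper: builds the agent and environment fields of sessions.create
// from IDs your setup step stored. The variable names are assumptions.
function sessionTarget(env: Record<string, string | undefined>) {
  const need = (key: string): string => {
    const value = env[key];
    if (!value) throw new Error(`${key} is not set; run the setup step first`);
    return value;
  };
  // Assumption: the agent version is an integer.
  const version = Number(need("AGENT_VERSION"));
  if (!Number.isInteger(version)) throw new Error("AGENT_VERSION must be an integer");
  return {
    agent: { type: "agent" as const, id: need("AGENT_ID"), version },
    environment_id: need("ENVIRONMENT_ID"),
  };
}
```

A request handler could then call `client.beta.sessions.create({ ...sessionTarget(process.env), async_tools: { type: "enabled" } })`. Throwing on a missing ID, rather than creating an agent on the spot, keeps `agents.create` out of the request path.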

---

## Send a User Message

```typescript
await client.beta.sessions.events.send(
  session.id,
  {
    events: [
      {
        type: "user.message",
        content: [{ type: "text", text: "Review the auth module" }],
      },
    ],
  },
);
```

> Tip: **Stream-first:** Open the stream *before* sending the message. The stream only delivers events that occur after it opens. See [Steering Patterns](../../shared/managed-agents-events.md#steering-patterns).

---

## Define an Outcome (default kickoff for one deliverable)

When the session's job is one checkable deliverable - an artifact, a report, a PR - kick off with `user.define_outcome` instead of `user.message`: the harness grades each iteration against your rubric and the agent revises until it passes. Send one or the other, never both. See [Outcomes](../../shared/managed-agents-outcomes.md) for the event reference and rubric-writing guidance.

The job below reads live prices, so its agent needs `web_search` and `web_fetch` set to `enabled: true`. Under the `limited` networking created above, those tools reach only the hosts in `allowed_hosts`, and with none listed they return no page or search result. Add the sites the job reads to `allowed_hosts` (a listed host is also open to the sandbox).

When the sites can't be listed in advance, the other mode is `unrestricted`, which gives the whole sandbox full egress, not only the web tools. Offer it to the user with that warning and do not choose it for them; if they take it, keep secrets and sensitive files out of the sandbox (see [Environments](../../shared/managed-agents-environments.md)).

```typescript
const STARTER_RUBRIC = `# Report rubric - starter, tune the criteria
- Output is a single \`report.md\` in /mnt/session/outputs/
- Every claim cites a source URL
- Includes a summary table with one row per competitor
- Prices are current as of the run date and each row says where it was read from
- No placeholder text, TODOs, or empty sections remain
`;

await client.beta.sessions.events.send(
  session.id,
  {
    events: [
      {
        type: "user.define_outcome",
        description: "Write a competitor-pricing report as report.md",
        rubric: { type: "text", content: STARTER_RUBRIC },
        max_iterations: 5, // optional; default 3, max 20
      },
    ],
  },
);
```
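
The agent toolset and environment for this job could look like the sketch below. The vendor URLs, the environment name and the `limitedNetworking` helper are hypothetical, and it assumes `allowed_hosts` sits inside `networking` and takes bare hostnames - confirm both in [Environments](../../shared/managed-agents-environments.md).

```typescript
// Hypothetical pages; replace with the sites the job actually reads.
const pricingPages = [
  "https://vendor-a.example.com/pricing",
  "https://vendor-a.example.com/plans",
  "https://vendor-b.example.com/pricing",
];

// Hypothetical helper: one allowed_hosts entry per distinct hostname.
// Assumption: allowed_hosts lives in `networking` and takes bare hostnames.
function limitedNetworking(urls: string[]) {
  const hosts = new Set(urls.map((url) => new URL(url).hostname));
  return { type: "limited" as const, allowed_hosts: Array.from(hosts) };
}

// Pass to client.beta.environments.create
const environmentParams = {
  name: "pricing-report-env", // hypothetical name
  config: { type: "cloud" as const, networking: limitedNetworking(pricingPages) },
};

// Put in the agent's `tools`: both web tools on, since this job reads the web
const webToolset = {
  type: "agent_toolset_20260401" as const,
  default_config: { enabled: true, permission_policy: { type: "auto" as const } },
  configs: [
    { name: "web_fetch" as const, enabled: true },
    { name: "web_search" as const, enabled: true },
  ],
};
```

Deriving the hosts from the page list keeps the allowlist no wider than the job, which matters because each listed host is also open to the sandbox.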

---

## Stream Events (SSE)

A stream can fail, or end with no error before the turn is over, so reconnect until you read the status that ends the turn (`shared/managed-agents-client-patterns.md` Pattern 1).

```typescript
// Stream-first: open stream, then send while stream is live
const stream = await client.beta.sessions.events.stream(session.id);
await client.beta.sessions.events.send(session.id, {
  events: [{ type: "user.message", content: [{ type: "text", text: "..." }] }],
});

loop: for await (const event of stream) {
  switch (event.type) {
    case "agent.message":
      for (const block of event.content) {
        if (block.type === "text") {
          process.stdout.write(block.text);
        }
      }
      break;
    case "agent.custom_tool_use":
      // Custom tool invocation
      console.log(`\nCustom tool call: ${event.name}`);
      console.log(`Input: ${JSON.stringify(event.input)}`);
      // evaluated_permission decides whether you run it (full loop below)
      break;
    case "agent.tool_use":
    case "agent.mcp_tool_use":
      if (event.evaluated_permission === "ask") {
        // Paused for your decision (always_ask, or auto with no determination)
        await client.beta.sessions.events.send(session.id, {
          events: [
            {
              type: "user.tool_confirmation",
              tool_use_id: event.id,
              // you write approve(): ask a person or apply your own rule; deny when unattended
              result: (await approve(event)) ? "allow" : "deny",
            },
          ],
        });
      }
      break;
    case "session.status_idle":
      console.log("\n--- Agent idle ---");
      if (event.stop_reason.type !== "requires_action") break loop; // requires_action: waiting on you, keep streaming
      break;
    case "session.status_terminated":
      console.log("\n--- Session terminated ---");
      break loop;
  }
}
```
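
The loop above stops if the stream drops. A minimal sketch of reconnecting until the turn ends, written as an async generator the `switch` can consume. `turnEvents`, `SessionFeed` and the simplified event types are hypothetical. It skips events that have no `id`, as the reference loop further down does, and it assumes the session is idle when you call it:

```typescript
// Simplified stand-ins for the SDK's types; a stream event may have no id.
type SessionEvent = { id?: string; type: string; stop_reason?: { type: string } };
type EventStream = AsyncIterable<SessionEvent> & { controller: AbortController };

// Hypothetical wrapper around events.stream and events.list for one session.
type SessionFeed = {
  open: () => Promise<EventStream>;
  list: () => AsyncIterable<SessionEvent>;
};

function endsTurn(event: SessionEvent): boolean {
  if (event.type === "session.status_terminated") return true;
  return event.type === "session.status_idle" && event.stop_reason?.type !== "requires_action";
}

// Yields each event of one turn once, reconnecting until the turn is over.
async function* turnEvents(feed: SessionFeed, send: () => Promise<unknown>, retryMs = 1000) {
  const seen = new Set<string>();
  // Events already in the history belong to earlier turns.
  for await (const event of feed.list()) if (event.id) seen.add(event.id);

  let stream: EventStream | undefined = await feed.open(); // stream-first
  try {
    await send();
  } catch (error) {
    stream.controller.abort();
    throw error;
  }

  while (true) {
    try {
      if (!stream) stream = await feed.open();
      // Read the history first to fill any gap, then follow the live stream.
      const sources: AsyncIterable<SessionEvent>[] = [feed.list(), stream];
      for (const events of sources) {
        for await (const event of events) {
          if (!event.id || seen.has(event.id)) continue;
          seen.add(event.id);
          yield event;
          if (endsTurn(event)) return;
        }
      }
    } catch (error) {
      console.log(`Stream failed, reconnecting: ${error}`);
    } finally {
      stream?.controller.abort();
      stream = undefined;
    }
    await new Promise((resolve) => setTimeout(resolve, retryMs));
  }
}
```

An error thrown in your own loop body closes the generator instead of being retried. The sketch retries every connection failure alike; the reference loop further down separates retryable statuses from permanent ones.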

---

## Run Custom Tools with the Session Tool Runner

The SDK's tool runner runs allowed custom tool calls for you, sends their results and reconnects. It doesn't send confirmations or show you the agent's messages, so run it beside your event loop. Here that loop is `followSession`, which you write from Stream Events above. `followSession` sends the `user.message` and must reconnect until the turn is over (`shared/managed-agents-client-patterns.md` Pattern 1), because the runner stops when `followSession` returns. **Extend its `ask` branch to `agent.custom_tool_use`**, and leave running the tool to the runner.

Use the latest SDK: an older runner can run a denied call. For its limits, and when to write the loop yourself, see `shared/managed-agents-tools.md` -> Custom Tools.

```typescript
import { betaZodTool } from "@anthropic-ai/sdk/helpers/beta/zod";
import { z } from "zod/v4";

const runTests = betaZodTool({
  name: "run_tests", // named as on the agent
  description: "Run the test suite",
  inputSchema: z.object({ test_path: z.string() }),
  run: async () => "All 42 tests passed.",
});

// maxIdleMs: 0 means no idle timeout.
const runner = client.beta.sessions.events.toolRunner(session.id, { tools: [runTests], maxIdleMs: 0 });
async function runTools() {
  for await (const call of runner) if (call.isError) console.error(`${call.name} failed`);
}
const stop = new AbortController(); // followSession passes the signal to its requests
try {
  await Promise.all([runTools(), followSession(stop.signal).finally(() => runner.abort())]);
} finally {
  stop.abort();
}
```
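
The extended `ask` branch of `followSession` can be sketched as a function that maps an event to the confirmation to send, if any. `confirmationFor` and the simplified `ToolUseEvent` type are hypothetical; the event type strings and confirmation fields are the ones used on this page.

```typescript
// Simplified stand-in for the SDK's tool-use events.
type ToolUseEvent = { id: string; type: string; evaluated_permission?: string };

// Custom calls are confirmed the same way as built-in and MCP calls.
const TOOL_USE_TYPES = new Set(["agent.tool_use", "agent.mcp_tool_use", "agent.custom_tool_use"]);

// Hypothetical helper: the confirmation to send, or undefined when the call isn't paused.
async function confirmationFor(
  event: ToolUseEvent,
  approve: (event: ToolUseEvent) => Promise<boolean>
) {
  if (!TOOL_USE_TYPES.has(event.type) || event.evaluated_permission !== "ask") return undefined;
  return {
    type: "user.tool_confirmation" as const,
    tool_use_id: event.id,
    result: (await approve(event)) ? ("allow" as const) : ("deny" as const),
  };
}
```

It never produces a `user.custom_tool_result`: with the runner in place, sending results is the runner's job.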

---

## Provide Custom Tool Result

```typescript
await client.beta.sessions.events.send(
  session.id,
  {
    events: [
      {
        type: "user.custom_tool_result",
        custom_tool_use_id: "sevt_abc123",
        content: [{ type: "text", text: "All 42 tests passed." }],
      },
    ],
  },
);
```

---

## Poll Events

```typescript
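// Awaiting list() returns the first page only.
// To read every page, use: for await (const event of client.beta.sessions.events.list(session.id))
const events = await client.beta.sessions.events.list(
  session.id,
);
for (const event of events.data) {
  console.log(`${event.type}: ${event.id}`);
}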
```

---

## Full Streaming Loop with Custom Tools

This example handles each custom tool call by its `evaluated_permission`. You write `callTool(name, input)` and `approvedByUser(name, input)`. Open the stream before you send the `user.message`.

```typescript
const stream = await client.beta.sessions.events.stream(session.id);
// Send the user.message here, while the stream is open (see Send a User Message)

loop: for await (const event of stream) {
  switch (event.type) {
    case "agent.custom_tool_use":
      switch (event.evaluated_permission) {
        case "allow": {
          await client.beta.sessions.events.send(session.id, {
            events: [
              {
                type: "user.custom_tool_result",
                custom_tool_use_id: event.id,
                content: [{ type: "text", text: await callTool(event.name, event.input) }]
              }
            ]
          });
          break;
        }
        case "ask": {
          const approved = await approvedByUser(event.name, event.input);
          await client.beta.sessions.events.send(session.id, {
            events: [
              {
                type: "user.tool_confirmation",
                tool_use_id: event.id,
                result: approved ? "allow" : "deny"
              }
            ]
          });
          if (approved) {
            await client.beta.sessions.events.send(session.id, {
              events: [
                {
                  type: "user.custom_tool_result",
                  custom_tool_use_id: event.id,
                  content: [{ type: "text", text: await callTool(event.name, event.input) }]
                }
              ]
            });
          }
          break;
        }
      }
      // On deny, do nothing: the server answers the call itself.
      break;
    case "session.status_idle":
      if (event.stop_reason.type !== "requires_action") {
        break loop;
      }
      break;
    case "session.status_terminated":
      break loop;
  }
}
```

This example doesn't handle dropped streams or restarts, and it stops on a tool error or a failed send. If an interrupt closes a call before the tool starts, for example while someone is approving it, the tool still runs. The reference loop below handles all of these. For built-in and MCP tools, add the `ask` branch from Stream Events above.
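
One possible shape for `callTool` in this simple loop is a lookup table keyed by the tool names declared on the agent. The `handlers` table and its placeholder `run_tests` body are hypothetical, and the sketch assumes tool input arrives as a plain object:

```typescript
// Assumption: tool input is a plain JSON object.
type ToolInput = Record<string, unknown>;

// Hypothetical table; keys match the custom tool names on the agent.
const handlers = new Map<string, (input: ToolInput) => Promise<string>>([
  [
    "run_tests",
    async (input) => {
      const testPath = input.test_path;
      if (typeof testPath !== "string") throw new Error("test_path must be a string");
      return `Ran ${testPath}`; // placeholder: run the real test suite here
    },
  ],
]);

// Returns failures as text, so a tool error doesn't end the loop.
async function callTool(name: string, input: ToolInput): Promise<string> {
  const handler = handlers.get(name);
  if (!handler) return `Unknown tool: ${name}`;
  try {
    return await handler(input);
  } catch (error) {
    return `Tool failed: ${error}`;
  }
}
```

For the reference loop, let errors throw instead: its `run` function catches them and sets `is_error` on the result.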

---

## Reference: Custom Tool Loop

Start from this loop for a client that real users depend on, if a call can need approval or take over 325 seconds. It keeps each call's state from the session's own events, so it can reconnect or restart, answers calls side by side, and retries failed sends.

It takes the first processed `user.tool_confirmation` for a call as the decision, whoever sent it, so another client or an earlier run of this process can approve, and an allow ends a prompt that is still open. A script that can use an API key, a Claude API access token or a self-hosted worker's cloud credentials can approve its own call this way, so keep those out of its reach (`shared/managed-agents-async-tools.md` -> Scripts can answer calls too). If you can't, record your user's answer before you send it, and run an `ask` call only if that record allows it.

A tool that was running when the process died runs again, so make your tools safe to repeat.
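
Recording your user's answer could look like this minimal sketch. `answers`, `decide` and `mayRun` are hypothetical names, and the in-memory `Map` only keeps the example self-contained: a real record has to survive a restart and sit where the agent's scripts can't write to it.

```typescript
// Hypothetical record of your user's answers, keyed by call ID.
// Assumption: in production this is durable storage the sandbox can't reach.
const answers = new Map<string, boolean>();

// Ask once, record the answer, and only then send the confirmation.
async function decide(
  callId: string,
  ask: () => Promise<boolean>,
  sendConfirmation: (result: "allow" | "deny") => Promise<void>
) {
  let approved = answers.get(callId);
  if (approved === undefined) {
    approved = await ask();
    answers.set(callId, approved);
  }
  await sendConfirmation(approved ? "allow" : "deny");
}

// An ask call runs only on your own record, not on a confirmation someone else sent.
function mayRun(call: { id: string; evaluated_permission?: string }): boolean {
  if (call.evaluated_permission === "ask") return answers.get(call.id) === true;
  return call.evaluated_permission === "allow";
}
```

In the reference loop, `confirm` would go through `decide`, and `run` would check `mayRun` before `callTool`, sending an error result when it returns false.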

In the reference loop, `callTool` and `approvedByUser` also take an `AbortSignal`, and should stop when it aborts. The loop needs `@anthropic-ai/sdk` 1.19.0 or later, the first version with permission policies on custom tools. Send the `user.message` before you start the loop: on start it reads the history, and it ends at once if the last turn there is over.

```typescript
import { setTimeout as sleep } from "node:timers/promises";

const sessions = client.withOptions({ maxRetries: 10 }).beta.sessions;

type ToolCall =
  | Anthropic.Beta.Sessions.BetaManagedAgentsAgentCustomToolUseEvent
  | Anthropic.Beta.Sessions.BetaManagedAgentsAgentToolUseEvent
  | Anthropic.Beta.Sessions.BetaManagedAgentsAgentMCPToolUseEvent;

const seen = new Set<string>();
const calls = new Map<string, ToolCall>();
const states = new Map<string, string>();
const tasks = new Map<string, AbortController>();
let done = false;

async function send(
  event: Anthropic.Beta.Sessions.BetaManagedAgentsEventParams,
  signal: AbortSignal
) {
  while (true) {
    try {
      await sessions.events.send(session.id, { events: [event] }, { signal });
      return;
    } catch (error) {
      if (signal.aborted || !(error instanceof Anthropic.APIError)) throw error;
      const status = error.status ?? 500;
      if (status === 401 || status === 403) throw error;
      if (status < 500 && ![408, 409, 429].includes(status)) {
        // A retry can't change this answer. For example, the session was archived.
        console.log(`Send refused, so dropping it: ${error}`);
        return;
      }
      console.log(`Send failed, retrying in 10 seconds: ${error}`);
      await sleep(10_000, undefined, { signal });
    }
  }
}

async function confirm(call: ToolCall, signal: AbortSignal) {
  const approved = await approvedByUser(call.name, call.input, signal);
  await send(
    {
      type: "user.tool_confirmation",
      tool_use_id: call.id,
      result: approved ? "allow" : "deny"
    },
    signal
  );
}

async function run(call: ToolCall, signal: AbortSignal) {
  let text: string;
  let isError = false;
  try {
    text = await callTool(call.name, call.input, signal);
  } catch (error) {
    text = `Tool failed: ${error}`;
    isError = true;
  }
  await send(
    {
      type: "user.custom_tool_result",
      custom_tool_use_id: call.id,
      content: [{ type: "text", text: text || "(no output)" }],
      is_error: isError
    },
    signal
  );
}

function track(event: Anthropic.Beta.Sessions.BetaManagedAgentsStreamSessionEvents) {
  if (!("id" in event) || seen.has(event.id)) return;
  if (event.processed_at) {
    seen.add(event.id);
  } else if (event.type === "user.tool_confirmation") {
    // This confirmation is only queued, and the server can still drop it.
    return;
  }
  switch (event.type) {
    case "agent.custom_tool_use":
    case "agent.tool_use":
    case "agent.mcp_tool_use":
      calls.set(event.id, event);
      break;
    case "user.tool_confirmation":
      if (!states.has(event.tool_use_id)) states.set(event.tool_use_id, event.result);
      break;
    case "user.custom_tool_result":
      states.set(event.custom_tool_use_id, "closed");
      break;
    case "agent.tool_result":
      states.set(event.tool_use_id, "closed");
      break;
    case "agent.mcp_tool_result":
      states.set(event.mcp_tool_use_id, "closed");
      break;
    case "session.thread_status_idle":
      if (event.stop_reason.type !== "requires_action") dropThread(event.session_thread_id);
      break;
    case "session.thread_status_terminated":
      dropThread(event.session_thread_id);
      break;
    case "session.status_idle":
      done = event.stop_reason.type !== "requires_action";
      if (done) calls.clear();
      break;
    case "session.status_running":
    case "user.message":
    case "user.define_outcome":
      done = false;
      break;
    case "session.status_terminated":
    case "session.deleted":
      calls.clear();
      break;
  }
}

// When the server closes a subagent's call, this stream can show only the thread's status.
function dropThread(threadId: string) {
  for (const call of calls.values()) {
    if (call.session_thread_id === threadId) calls.delete(call.id);
  }
}

function nextStep(call: ToolCall) {
  const state = states.get(call.id) ?? call.evaluated_permission;
  if (state === "ask") return confirm;
  if (call.type !== "agent.custom_tool_use" || state === "deny" || state === "closed") return;
  if (state === "allow") return run;
  return () => Promise.reject(new Error(`Not running ${call.id}: its permission is ${state}`));
}

function updateTasks() {
  const steps = new Map<string, (signal: AbortSignal) => Promise<void>>();
  for (const call of calls.values()) {
    const step = nextStep(call);
    if (step) steps.set(`${step.name} ${call.id}`, (signal) => step(call, signal));
  }
  for (const [key, task] of tasks) {
    if (!steps.has(key)) task.abort();
  }
  for (const [key, start] of steps) {
    if (tasks.has(key)) continue;
    const task = new AbortController();
    tasks.set(key, task);
    start(task.signal).catch((error) => {
      if (task.signal.aborted) return;
      console.error(error);
      process.exit(1);
    });
  }
}

while (true) {
  let stream;
  try {
    // Open the stream before listing history, so no event falls between them.
    stream = await sessions.events.stream(session.id);
    if ((await sessions.retrieve(session.id)).status === "terminated") break;
    // Rebuild from the whole history, so nothing depends on what an earlier stream delivered.
    seen.clear();
    calls.clear();
    states.clear();
    done = false;
    for await (const event of sessions.events.list(session.id)) track(event);
    updateTasks();
    if (done) break;
    try {
      for await (const event of stream) {
        track(event);
        updateTasks();
        // Leaves only the stream; the next pass rereads the history and exits if the turn is still over.
        if (done) break;
      }
    } catch (error) {
      // Some runtimes raise their own error when an open stream times out, so every failure here reconnects.
      console.log(`Stream failed, reconnecting: ${error}`);
    }
  } catch (error) {
    if (!(error instanceof Anthropic.APIError)) throw error;
    const status = error.status ?? 500;
    if (status < 500 && ![408, 409, 429].includes(status)) throw error;
    console.log(`Connecting failed, retrying: ${error}`);
  } finally {
    stream?.controller.abort();
  }
  await sleep(1000);
}
for (const task of tasks.values()) task.abort();
```
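
A `callTool` that fits this loop stops when its signal aborts and is safe to repeat after a restart. A sketch using check-before-act, where the `create_branch` tool, its `branch` input, the `BranchApi` interface and `makeCallTool` are all hypothetical:

```typescript
// Hypothetical backend; both calls should pass the signal on to their requests.
interface BranchApi {
  exists(branch: string, signal: AbortSignal): Promise<boolean>;
  create(branch: string, signal: AbortSignal): Promise<void>;
}

// Hypothetical factory for a callTool that serves one tool, create_branch.
function makeCallTool(api: BranchApi) {
  return async (name: string, input: Record<string, unknown>, signal: AbortSignal) => {
    if (name !== "create_branch") throw new Error(`Unknown tool: ${name}`);
    const branch = input.branch;
    if (typeof branch !== "string") throw new Error("branch must be a string");
    // A rerun after a crash finds the branch and reports it instead of creating it twice.
    if (await api.exists(branch, signal)) return `Branch ${branch} already exists`;
    // The call may have been closed during the check; don't start the side effect.
    if (signal.aborted) throw new Error("Call was closed before it ran");
    await api.create(branch, signal);
    return `Created branch ${branch}`;
  };
}
```

Check-before-act still leaves a gap if two clients run the same call at once; where the backend accepts an idempotency key, that is likely the safer choice.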

---

## Upload a File

```typescript
import fs from "fs";

const file = await client.beta.files.upload({
  file: fs.createReadStream("data.csv"),
});

// Use in a session
const session = await client.beta.sessions.create(
  {
    agent: { type: "agent", id: agent.id, version: agent.version },
    environment_id: environment.id,
    async_tools: { type: "enabled" },
    resources: [{ type: "file", file_id: file.id, mount_path: "/data.csv" }],
  },
);
```

---

## List and Download Session Files

List files the agent wrote to `/mnt/session/outputs/` during a session, then download them.

```typescript
import fs from "fs";

const outDir = `session_files/${session.id}`;
fs.mkdirSync(outDir, { recursive: true });

// List files associated with a session
const files = await client.beta.files.list({
  scope_id: session.id,
  betas: ["managed-agents-2026-04-01"],
});
for (const f of files.data) {
  if (!f.downloadable) continue; // the list also holds the files you mounted
  const resp = await client.beta.files.download(f.id);
  const buffer = Buffer.from(await resp.arrayBuffer());
  // f.filename is untrusted, so don't use it as a path
  const outPath = `${outDir}/${f.id}`;
  fs.writeFileSync(outPath, buffer);
  console.log(`Saved ${f.filename} to ${outPath}`);
}
```

> Tip: There's a brief indexing lag (~1-3s) between `session.status_idle` and output files appearing in `files.list`. Retry once or twice if the list is empty.
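
That retry can be sketched as below. `listOutputs` is a hypothetical helper, and the three attempts and 1.5-second delay are assumptions chosen to cover the lag. It counts only downloadable files, since mounted files can fill the list before any output is indexed.

```typescript
// Hypothetical helper; attempts and delayMs are assumed defaults, tune them.
async function listOutputs<T extends { downloadable?: boolean }>(
  list: () => PromiseLike<{ data: T[] }>,
  attempts = 3,
  delayMs = 1500
): Promise<T[]> {
  for (let attempt = 1; ; attempt++) {
    const outputs = (await list()).data.filter((f) => f.downloadable);
    // Stop on the first hit, or after the last attempt: the agent may have written nothing.
    if (outputs.length > 0 || attempt >= attempts) return outputs;
    await new Promise((resolve) => setTimeout(resolve, delayMs));
  }
}
```

Pass it the same call as above: `listOutputs(() => client.beta.files.list({ scope_id: session.id, betas: ["managed-agents-2026-04-01"] }))`.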

---

## Session Management

```typescript
// Get session details
const session = await client.beta.sessions.retrieve("sesn_011CZxAbc123Def456");
console.log(session.status, session.usage);

// List sessions
const sessions = await client.beta.sessions.list();

// Delete a session
await client.beta.sessions.delete("sesn_011CZxAbc123Def456");

// Archive a session
await client.beta.sessions.archive("sesn_011CZxAbc123Def456");
```

---

## MCP Server Integration

```typescript
// Agent declares MCP server (no auth here - auth goes in a vault)
const agent = await client.beta.agents.create({
  name: "MCP Agent",
  model: "claude-opus-5-6",
  mcp_servers: [
    { type: "url", name: "my-tools", url: "https://my-mcp-server.example.com/sse" },
  ],
  tools: [
    {
      type: "agent_toolset_20260401",
      default_config: { enabled: true, permission_policy: { type: "auto" } },
      configs: [
        { name: "web_fetch", enabled: false },
        { name: "web_search", enabled: false },
      ],
    },
    { type: "mcp_toolset", mcp_server_name: "my-tools" },
  ],
});

// Session attaches vault(s) containing credentials for those MCP server URLs
const session = await client.beta.sessions.create({
  agent: agent.id,
  environment_id: environment.id,
  async_tools: { type: "enabled" },
  vault_ids: [vault.id], // vault: created beforehand, holds the MCP server's credentials
});
```

See `shared/managed-agents-tools.md` § Vaults for creating vaults and adding credentials.
